---
title: App Attest for iOS and macOS apps
url: https://platform.claude.com/docs/en/manage-claude/app-attest
description: Let genuine installations of your iOS or macOS app call the Claude API directly from the device, using Apple's App Attest service.
---

App Attest authenticates iOS and macOS apps that call the Claude API directly from the device, with usage billed to your workspace. This page explains how App Attest works, how to register your app in the Claude Console, which models and data retention rules apply, and how to revoke an app integration.

Apps use App Attest through the [Claude for Foundation Models](https://github.com/anthropics/ClaudeForFoundationModels) Swift package. The package is in beta: it requires the OS 27 betas, and its APIs might change. For the Swift configuration, see [Apple Foundation Models](https://platform.claude.com/docs/en/cli-sdks-libraries/libraries/apple-foundation-models#app-attest-production).

## How App Attest works

Each installation of your app uses Apple’s [App Attest](https://developer.apple.com/documentation/devicecheck/establishing-your-app-s-integrity) service to prove that it is a genuine, unmodified build of the app you registered. Anthropic then issues the device a short-lived access token that bills usage to your workspace. The app ships no API key, and there is no proxy for you to operate.

App Attest authentication is available only when your app sends its requests to the Claude API at `api.anthropic.com`.

The first time your app uses Claude on a device, the app requests a challenge from Anthropic, attests the device with Apple’s `DCAppAttestService`, and exchanges the verified attestation for an access token. The Claude for Foundation Models package runs this flow automatically and requests new tokens as they expire; there is no attestation code for you to write.
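
For orientation only, the following is a minimal sketch of that three-step sequence, not the package’s implementation. `TokenService`, `Attester`, and `obtainAccessToken` are hypothetical names, and the challenge, attestation, and exchange calls are left abstract because their details aren’t described here.

```swift
import Foundation

/// Hypothetical stand-in for the server side of the flow.
protocol TokenService {
    func requestChallenge() async throws -> Data
    func exchange(attestation: Data) async throws -> String
}

/// Hypothetical stand-in for the component that produces an attestation.
protocol Attester {
    func attest(challenge: Data) async throws -> Data
}

/// Hypothetical helper: challenge, then attestation, then token exchange.
func obtainAccessToken(
    service: some TokenService,
    attester: some Attester
) async throws -> String {
    let challenge = try await service.requestChallenge()
    let attestation = try await attester.attest(challenge: challenge)
    return try await service.exchange(attestation: attestation)
}
```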

Access tokens are scoped to your workspace, expire after 1 hour, and authorize only two operations: [sending messages](https://platform.claude.com/docs/en/api/messages/create) and [counting tokens](https://platform.claude.com/docs/en/api/messages/count_tokens). They carry no end-user identity: App Attest identifies your app, not the person using it, so handle any per-user logic in your app.
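
As one example of per-user logic, the following minimal sketch caps how many requests each user can make per day before the app calls Claude. `DailyRequestLimiter` is a hypothetical type, and the sketch assumes your app already has its own user identifier, such as one from your sign-in flow.

```swift
import Foundation

/// Hypothetical per-user daily cap, checked before each request to Claude.
struct DailyRequestLimiter {
    let limit: Int
    private var counts: [String: (day: Date, used: Int)] = [:]
    private let calendar = Calendar(identifier: .gregorian)

    init(limit: Int) {
        self.limit = limit
    }

    /// Records one request and returns true if `userID` is still under the cap.
    /// Assumption: `userID` comes from your app's own account system.
    mutating func allowRequest(for userID: String, at now: Date = Date()) -> Bool {
        let today = calendar.startOfDay(for: now)
        var entry = counts[userID] ?? (day: today, used: 0)
        // Start a fresh count when the calendar day changes.
        if entry.day != today {
            entry = (day: today, used: 0)
        }
        guard entry.used < limit else { return false }
        entry.used += 1
        counts[userID] = entry
        return true
    }
}
```

The counts here live in memory, so they reset when the app relaunches and aren’t shared across a user’s devices. Persist or sync them if the cap needs to hold in those cases.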

## Set up App Attest

<Note>
  App Attest requires a physical device. The Simulator, and hardware without a Secure Enclave, cannot perform App Attest. While developing in the Simulator, authenticate with an [API key](https://platform.claude.com/docs/en/manage-claude/authentication#api-keys) instead.
</Note>
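
One way to switch between the two methods is sketched here. `AuthChoice`, `chooseAuth`, and `chooseAuthForThisBuild` are hypothetical names that you would map onto the package’s own authentication options. The sketch assumes the development key is supplied through an `ANTHROPIC_API_KEY` environment variable set in your Xcode scheme.

```swift
import Foundation
#if canImport(DeviceCheck)
import DeviceCheck
#endif

/// Hypothetical app-side type, not part of the package.
enum AuthChoice: Equatable {
    case appAttest(clientID: String)
    case developmentAPIKey(String)
    case unavailable
}

/// Uses an API key only in the Simulator, and App Attest only where supported.
func chooseAuth(
    isSimulator: Bool,
    attestSupported: Bool,
    clientID: String,
    developmentKey: String?
) -> AuthChoice {
    if isSimulator {
        return developmentKey.map(AuthChoice.developmentAPIKey) ?? .unavailable
    }
    return attestSupported ? .appAttest(clientID: clientID) : .unavailable
}

/// Gathers the inputs for the current build and device.
func chooseAuthForThisBuild(clientID: String) -> AuthChoice {
    #if targetEnvironment(simulator)
    let isSimulator = true
    #else
    let isSimulator = false
    #endif

    #if canImport(DeviceCheck)
    let supported = DCAppAttestService.shared.isSupported
    #else
    let supported = false
    #endif

    // Assumption: the variable is set in the Xcode scheme for Simulator runs.
    let key = ProcessInfo.processInfo.environment["ANTHROPIC_API_KEY"]
    return chooseAuth(
        isSimulator: isSimulator,
        attestSupported: supported,
        clientID: clientID,
        developmentKey: key
    )
}
```

Reading the key from the environment keeps it out of the compiled app, and unsupported hardware gets `.unavailable` rather than falling back to a key.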

To set up App Attest, you need your Apple Developer Team ID and the admin role in your Claude Console organization. Configure your Xcode project and register your app in the [Claude Console](https://platform.claude.com/):

1. In Xcode, add the **App Attest** capability to your app target under **Signing & Capabilities**.
2. In the Claude Console, go to the [App integrations](https://platform.claude.com/keys/app-integrations) page (`platform.claude.com/keys/app-integrations`) and click **Create app integration**.
3. Enter a name. From the **Workspace** dropdown menu, select the workspace to bill for the app’s usage. App Attest doesn’t work in a workspace with [Anthropic Human Review](https://platform.claude.com/docs/en/manage-claude/enterprise-frontier-safeguards/human-review-and-access-transparency#turn-off-anthropic-human-review) turned off. Each app integration belongs to one workspace, which you can’t change later.
4. Enter your Apple Developer Team ID and one or more bundle IDs (up to 32), then click **Create app integration**.
5. Copy the client ID (`clid_...`) from the integration’s **Overview** tab.
6. In your app, pass the client ID to [`.appAttest(clientID:)`](https://platform.claude.com/docs/en/cli-sdks-libraries/libraries/apple-foundation-models#app-attest-production).
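
To keep the client ID in one place, you can store it in your app’s `Info.plist` and check it at launch. The following minimal sketch assumes a custom key named `ClaudeClientID`; that key, `claudeClientID(from:)`, and `ClientIDError` are hypothetical, and the only format check is the `clid_` prefix.

```swift
import Foundation

/// Hypothetical errors for a missing or mistyped client ID.
enum ClientIDError: Error, Equatable {
    case missing
    case malformed(String)
}

/// Reads the client ID from an Info.plist dictionary and checks its prefix.
func claudeClientID(from info: [String: Any]) throws -> String {
    // Assumption: "ClaudeClientID" is a custom key you add to Info.plist.
    guard let value = info["ClaudeClientID"] as? String, !value.isEmpty else {
        throw ClientIDError.missing
    }
    guard value.hasPrefix("clid_") else {
        throw ClientIDError.malformed(value)
    }
    return value
}
```

In the app, call `try claudeClientID(from: Bundle.main.infoDictionary ?? [:])` and pass the result to `.appAttest(clientID:)`.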

## Models and data retention

Your app can call any Claude model that’s available to all customers. It can’t use relaxed safeguards or models that need special access, such as Claude Mythos models. Because anyone can install your app, these restrictions apply even if your organization has that access through the [Cyber Verification Program](https://support.claude.com/en/articles/14604842) or a similar program.

[Covered Models](https://platform.claude.com/docs/en/manage-claude/api-and-data-retention#model-specific-data-retention-requirements), such as Claude Opus 5.6 and Claude Fable 5.2, require 30-day data retention. When your app calls one, Anthropic retains the request, including the earlier messages it contains, and the response. Declare this in your [App Store privacy details](https://developer.apple.com/app-store/app-privacy-details/) and your privacy policy.

If your organization has legacy zero data retention (Legacy ZDR), your app’s requests to Covered Models return a 400 error, even if your Developer API keys can call those models under Legacy ZDR. To allow your app’s requests, [enable 30-day retention for the app’s workspace](https://platform.claude.com/docs/en/manage-claude/api-and-data-retention#enable-30-day-retention-for-a-workspace). This setting also applies to requests made with the workspace’s Developer API keys.
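
The rules in this section can be summarized as a small decision function. This is a sketch of the behavior described above, not how the API evaluates requests; `ModelCategory`, `AppRequestOutcome`, and `appRequestOutcome` are hypothetical names, and retention for models that aren’t Covered Models is not modeled.

```swift
/// Hypothetical grouping of models as described in this section.
enum ModelCategory {
    case general        // available to all customers, not a Covered Model
    case covered        // Covered Model: requires 30-day retention
    case specialAccess  // needs special access
}

/// Hypothetical summary of what happens to an app's request.
enum AppRequestOutcome {
    case allowed
    case allowedWith30DayRetention
    case rejectedWith400
    case unavailable
}

func appRequestOutcome(
    model: ModelCategory,
    hasLegacyZDR: Bool,
    workspaceHas30DayRetention: Bool
) -> AppRequestOutcome {
    switch model {
    case .specialAccess:
        // Unavailable to apps regardless of the organization's access.
        return .unavailable
    case .general:
        return .allowed
    case .covered:
        // Legacy ZDR blocks Covered Models until the workspace enables retention.
        if hasLegacyZDR && !workspaceHas30DayRetention {
            return .rejectedWith400
        }
        return .allowedWith30DayRetention
    }
}
```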

## Revoke an app integration

To stop a compromised or retired app from calling the Claude API, revoke its integration. Revocation is permanent and covers every bundle ID in the integration. It invalidates the integration’s outstanding tokens, and devices can no longer request new ones.

1. In the Claude Console, go to the [App integrations](https://platform.claude.com/keys/app-integrations) page (`platform.claude.com/keys/app-integrations`).
2. Find the integration. The list covers every workspace in your organization, and the **Workspace** column shows which one each integration belongs to. To narrow the list to one workspace, select it in the **Workspace** filter.
3. At the end of the integration’s row, open the **More actions** menu (three dots) and select **Revoke**, then confirm.

To restore access, create a new app integration and update your app to use its client ID.
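
Installed builds that still use a revoked client ID can’t recover by retrying, so it can help to prompt users to update. The following minimal sketch does so after repeated authentication failures. All names and the threshold of 3 are hypothetical, and it assumes your app can tell authentication failures from network failures; repeated failures suggest revocation but don’t prove it.

```swift
/// Hypothetical classification of a request's result, supplied by your app.
enum RequestResult {
    case success
    case networkFailure
    case authenticationFailure
}

/// Hypothetical next step for the app's UI.
enum NextAction {
    case proceed
    case retryLater
    case promptForUpdate
}

/// Hypothetical tracker of authentication failures since the last success.
struct AuthFailureMonitor {
    let threshold: Int
    private(set) var authFailures = 0

    // Assumption: 3 failures is an arbitrary, illustrative threshold.
    init(threshold: Int = 3) {
        self.threshold = threshold
    }

    mutating func record(_ result: RequestResult) -> NextAction {
        switch result {
        case .success:
            authFailures = 0
            return .proceed
        case .networkFailure:
            // Says nothing about the integration, so the count is unchanged.
            return .retryLater
        case .authenticationFailure:
            authFailures += 1
            return authFailures >= threshold ? .promptForUpdate : .retryLater
        }
    }
}
```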

## Next steps

<CardGroup cols={2}>
  <Card title="Apple Foundation Models" icon="code" href="https://platform.claude.com/docs/en/cli-sdks-libraries/libraries/apple-foundation-models#app-attest-production">
    Configure App Attest in the Claude for Foundation Models Swift package
  </Card>

  <Card title="Authentication" icon="lock" href="https://platform.claude.com/docs/en/manage-claude/authentication">
    Compare CLI sign-in, Workload Identity Federation, App Attest, and API keys
  </Card>
</CardGroup>