---
title: Authentication
url: https://platform.claude.com/docs/en/manage-claude/authentication
description: "Choose how your code authenticates to call Claude: CLI sign-in, Workload Identity Federation, App Attest, or a Developer API key."
---

Every request to the Claude API carries a credential, which tells the API who is calling, such as you or a service account in your organization. This page helps you choose the credential your code uses to call Claude, for example to send a message. The methods on this page are for accounts and organizations in the Claude Console (`platform.claude.com`).

To manage an organization instead, such as inviting members or reading usage, see [Admin API keys and tokens](https://platform.claude.com/docs/en/manage-claude/admin-api-keys).

## Choose your path

Choose by where your code runs:

<CardGroup cols={2}>
  <Card title="CLI sign-in" icon="terminal" href="https://platform.claude.com/docs/en/manage-claude/authentication#sign-in-with-the-cli">
    On your own computer, as you work

    Scoped to one workspace, as you
  </Card>

  <Card title="Workload Identity Federation" icon="cloud" href="https://platform.claude.com/docs/en/manage-claude/workload-identity-federation">
    In CI or on a server or cluster with an identity provider

    Scoped to one workspace, as a service account
  </Card>

  <Card title="App Attest" icon="verified" href="https://platform.claude.com/docs/en/manage-claude/app-attest">
    In an iOS or macOS app

    Reaches Messages and token counting in one workspace
  </Card>

  <Card title="Developer API key" icon="key" href="https://platform.claude.com/docs/en/manage-claude/api-keys">
    On a server with no identity provider or in a tool that asks for a key

    Reaches one workspace or several
  </Card>
</CardGroup>

CLI sign-in, Workload Identity Federation, and App Attest give your code a short-lived access token for one workspace in your organization (see [Workspaces](https://platform.claude.com/docs/en/manage-claude/workspaces)). There’s no key to create, copy, or rotate.

With Workload Identity Federation, your code acts as a service account: a named identity in your organization that isn’t a person. For more, see [Service accounts](https://platform.claude.com/docs/en/manage-claude/workload-identity-federation#service-accounts) on the Workload Identity Federation page.

For a web app, see [Browser-based applications](https://platform.claude.com/docs/en/manage-claude/authentication#browser-based-applications) on this page.

If you call Claude through a cloud platform, use that platform’s credentials instead:

* [Claude Platform on AWS](https://platform.claude.com/docs/en/build-with-claude/claude-platform-on-aws)
* [Claude Models on Google Cloud](https://platform.claude.com/docs/en/build-with-claude/claude-models-on-google-cloud/overview)
* [Claude in Microsoft Foundry](https://platform.claude.com/docs/en/build-with-claude/claude-in-microsoft-foundry)
* [Claude in Amazon Bedrock (`bedrock-mantle`)](https://platform.claude.com/docs/en/build-with-claude/claude-in-amazon-bedrock), for the Messages API at `/anthropic/v1/messages`
* [Claude on Amazon Bedrock (`bedrock-runtime`)](https://platform.claude.com/docs/en/build-with-claude/claude-on-amazon-bedrock-legacy), for the `InvokeModel` and `Converse` APIs and for SDK clients such as `AnthropicBedrock`

## Sign in with the CLI

On your own computer, sign in with the `ant` CLI.

<Steps>
  <Step title="Install the CLI">
    <Tabs noDeepLinks>
      <Tab title="curl (macOS, Linux, WSL)">
        ```bash
        curl -fsSL https://platform.claude.com/install/ant.sh | sh
        ```
      </Tab>

      <Tab title="Homebrew (macOS)">
        ```bash
        brew install anthropics/tap/ant
        ```
      </Tab>

      <Tab title="go install">
        You can also install the CLI from source with `go install`, which requires Go 1.26.11 or later.

        ```bash
        go install github.com/anthropics/anthropic-cli/v2/cmd/ant@latest
        ```

        `go install` places the binary in `$(go env GOPATH)/bin`. Add that directory to your `PATH` if it isn’t already there:

        ```bash
        export PATH="$PATH:$(go env GOPATH)/bin"
        ```
      </Tab>
    </Tabs>

    On Windows, you can install the CLI inside [Windows Subsystem for Linux (WSL)](https://learn.microsoft.com/windows/wsl/install) with the curl command. If you sign in with the CLI inside WSL, also run your code there so that it finds your sign-in.
  </Step>

  <Step title="Sign in">
    ```bash CLI
    ant auth login
    ```

    Your browser opens. The first time you sign in, select an organization if you belong to more than one, and then a workspace.
  </Step>
</Steps>
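
If you set up several computers, the steps above can be scripted. This is a minimal sketch: `add_to_path` and `sign_in` are hypothetical helper names, and the script assumes you already installed the CLI with one of the methods above.

```bash
# Hypothetical helper: append a directory to PATH only if it is not listed yet.
add_to_path() {
  case ":$PATH:" in
    *":$1:"*) ;; # already on PATH, nothing to do
    *) export PATH="$PATH:$1" ;;
  esac
}

# Hypothetical helper: make sure ant can be found, then start the sign-in.
sign_in() {
  # go install places the binary in $(go env GOPATH)/bin.
  if command -v go >/dev/null 2>&1; then
    add_to_path "$(go env GOPATH)/bin"
  fi
  if ! command -v ant >/dev/null 2>&1; then
    echo "ant is not on PATH. Install the CLI first." >&2
    return 1
  fi
  ant auth login
}
```

Run `sign_in` in the shell you work in. The `PATH` change lasts only for that shell session.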

After you sign in, the CLI stores an access token on your computer for the workspace you selected. How your code sends the token depends on the tool:

* **SDK and CLI:** They find the token on their own. A client created with no arguments uses it (in Java, with `fromEnv()`).
* **cURL:** Add `-H "Authorization: Bearer $(ant auth print-credentials --access-token)"` to each request. Each time it runs, `ant auth print-credentials` renews the token first if it has expired or is about to. For an example, see [Authenticate curl requests with CLI credentials](https://platform.claude.com/docs/en/cli-sdks-libraries/cli/scripting#authenticate-curl-requests-with-cli-credentials) on the CLI scripting and automation page.
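
A cURL request with the CLI token might look like the following sketch. The `send_hello` name is hypothetical.

```bash
# Hypothetical helper: send one message using the CLI sign-in.
# $1 is the ID of a model that your workspace can use.
send_hello() {
  local model="$1"
  # The token is fetched on every call, so the CLI can renew it when needed.
  curl -sS https://api.anthropic.com/v1/messages \
    -H "Authorization: Bearer $(ant auth print-credentials --access-token)" \
    -H "anthropic-version: 2026-10-21" \
    -H "content-type: application/json" \
    -d '{"model":"'"$model"'","max_tokens":256,"messages":[{"role":"user","content":"Hello"}]}'
}
```

Because the token is short-lived, fetching it inside each request is safer than saving it once in a variable at the start of a long script.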

If `ant auth print-credentials` warns that it couldn’t renew the token, run `ant auth login` again.
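
A script can stop at that warning instead of sending a stale token. This sketch uses a hypothetical `fresh_token` helper and reads the warning from standard error.

```bash
# Hypothetical helper: print the access token, or fail with a hint.
fresh_token() {
  local warnings token
  warnings=$(mktemp)
  # Capture standard error to catch the renewal warning.
  token=$(ant auth print-credentials --access-token 2>"$warnings") || token=""
  if [ -z "$token" ] || [ -s "$warnings" ]; then
    cat "$warnings" >&2
    echo "Run 'ant auth login' again." >&2
    rm -f "$warnings"
    return 1
  fi
  rm -f "$warnings"
  printf '%s\n' "$token"
}
```

The check is deliberately strict: any output on standard error counts as a failure.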

If another credential is also set, see [Which credential is used](https://platform.claude.com/docs/en/manage-claude/authentication#which-credential-is-used).

To switch workspaces or organizations, see [CLI authentication options](https://platform.claude.com/docs/en/cli-sdks-libraries/cli/authentication). That page also covers signing in on a computer with no browser.

## Workload Identity Federation

Workload Identity Federation (WIF) lets code in CI, on a server, or in a cluster call the API with short-lived tokens. WIF needs an identity provider: a service that gives your workload a signed token that identifies the workload. GitHub Actions, AWS, Google Cloud, and Kubernetes all issue such tokens, which many platforms call OIDC tokens. For how WIF uses these tokens, see the [Workload Identity Federation](https://platform.claude.com/docs/en/manage-claude/workload-identity-federation) page.
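
To see what such a token says about a workload, you can request one and read its claims. This sketch assumes a GitHub Actions job with the `id-token: write` permission, which sets the two `ACTIONS_ID_TOKEN_REQUEST_*` variables. The helper names are hypothetical, and the audience value depends on your WIF setup. The sketch covers only the identity provider’s side, not the exchange for a Claude access token.

```bash
# Hypothetical helper: request an OIDC token inside a GitHub Actions job.
# $1 is a URL-encoded audience (assumption: take the value from your WIF setup).
github_oidc_token() {
  curl -sS -H "Authorization: Bearer $ACTIONS_ID_TOKEN_REQUEST_TOKEN" \
    "${ACTIONS_ID_TOKEN_REQUEST_URL}&audience=$1" |
    sed -n 's/.*"value" *: *"\([^"]*\)".*/\1/p' # keep the "value" field
}

# Hypothetical helper: print the claims of a JWT. It does not verify the signature.
jwt_claims() {
  local payload
  # The claims are the second dot-separated part, encoded as base64url.
  payload=$(printf '%s' "$1" | cut -d. -f2 | tr '_-' '/+')
  # Restore the padding that base64url leaves out.
  case $((${#payload} % 4)) in
    2) payload="$payload==" ;;
    3) payload="$payload=" ;;
  esac
  printf '%s' "$payload" | base64 -d
}
```

For example, `jwt_claims "$(github_oidc_token my-audience)"` prints the claims, including `iss` (who issued the token) and `sub` (which workload it identifies). Keep the token itself out of logs.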

If your host gives your code no such token, use a [Developer API key](https://platform.claude.com/docs/en/manage-claude/api-keys).
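
A rough way to check a host is to look for common token sources. The `oidc_source` helper below is hypothetical, and the variable and file path it checks are platform defaults, not Claude settings. It doesn’t check AWS, Google Cloud, or other providers, so `none` isn’t conclusive.

```bash
# Hypothetical helper: report a likely source of workload identity tokens.
# $1 optionally overrides the Kubernetes token path.
oidc_source() {
  # The default mount path for a pod's service account token.
  local k8s_token="${1:-/var/run/secrets/kubernetes.io/serviceaccount/token}"
  if [ -n "${ACTIONS_ID_TOKEN_REQUEST_URL:-}" ]; then
    echo "github-actions" # set when the job may request an OIDC token
  elif [ -r "$k8s_token" ]; then
    echo "kubernetes"
  else
    echo "none"
  fi
}
```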

An organization admin sets up WIF in the Claude Console. Follow the guide for your identity provider, such as [Use WIF with GitHub Actions](https://platform.claude.com/docs/en/manage-claude/wif-providers/github-actions). For the other providers, see [Identity providers](https://platform.claude.com/docs/en/manage-claude/workload-identity-federation#identity-providers). For what each part of the setup does, see [Set up federation](https://platform.claude.com/docs/en/manage-claude/workload-identity-federation#set-up-federation).

## App Attest

App Attest lets an iOS or macOS app call Claude directly from the device.

To register your app and learn how App Attest works, see [App Attest for iOS and macOS apps](https://platform.claude.com/docs/en/manage-claude/app-attest).

## API keys

An API key is a secret that you create and send with each request.

There are two kinds of API key, each named for its main job:

| Key | What it works with |
| ----- | ----- |
| **Developer API key** | The APIs that call Claude, such as Messages, Files, and Managed Agents |
| **Admin API key** | The APIs that manage and report on an organization, such as the [Admin API](https://platform.claude.com/docs/en/manage-claude/admin-api) and the [Compliance API](https://platform.claude.com/docs/en/manage-claude/compliance-api) |

An Admin API key can’t call Claude. The Claude Console calls a Developer API key an “API key” and lists these keys on its **API keys** page.

To create a Developer API key, see [Get your Claude API key](https://platform.claude.com/docs/en/get-api-key). For the types of Developer API key, such as personal and service account keys, and how to send one, see [Developer API keys](https://platform.claude.com/docs/en/manage-claude/api-keys).
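
A request with a Developer API key might look like this sketch. The `send_hello_with_key` name is hypothetical.

```bash
# Hypothetical helper: send one message using a Developer API key.
# $1 is the ID of a model that the key's workspace can use.
send_hello_with_key() {
  local model="$1"
  # Read the key from the environment so that it stays out of the script.
  if [ -z "${ANTHROPIC_API_KEY:-}" ]; then
    echo "Set ANTHROPIC_API_KEY first." >&2
    return 1
  fi
  curl -sS https://api.anthropic.com/v1/messages \
    -H "x-api-key: $ANTHROPIC_API_KEY" \
    -H "anthropic-version: 2026-10-21" \
    -H "content-type: application/json" \
    -d '{"model":"'"$model"'","max_tokens":256,"messages":[{"role":"user","content":"Hello"}]}'
}
```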

## Which credential is used

If `ANTHROPIC_API_KEY` is set, the SDK and the CLI use it and don’t look for a CLI sign-in or Workload Identity Federation. A credential that your code passes to the SDK takes precedence over that variable.
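
These two rules can be sketched as an ordered check. The `credential_source` helper is hypothetical and isn’t the SDK’s code. It leaves out `ANTHROPIC_AUTH_TOKEN`.

```bash
# Hypothetical model of the order described on this page, not SDK code.
# $1 is a credential passed in code. Omit it if there is none.
credential_source() {
  if [ "$#" -gt 0 ]; then
    echo "credential passed in code"
  elif [ -n "${ANTHROPIC_API_KEY+set}" ]; then
    echo "ANTHROPIC_API_KEY"
  else
    echo "CLI sign-in or Workload Identity Federation"
  fi
}
```

In this order, a leftover `ANTHROPIC_API_KEY` hides a working CLI sign-in.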

To stop using a key, follow these steps:

1. Unset `ANTHROPIC_API_KEY` everywhere your code runs.
2. To check which credential the CLI now uses, run `ant auth status` (see [Check authentication status](https://platform.claude.com/docs/en/cli-sdks-libraries/cli/authentication#check-authentication-status) on the CLI authentication options page).
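
On your own computer, these steps might look like the following sketch. The `stop_using_key` name is hypothetical, and the files you pass to it are your own guess at where the variable is set.

```bash
# Hypothetical helper: find, unset, and check.
# The arguments are files that might set the variable.
stop_using_key() {
  if [ "$#" -gt 0 ]; then
    # Print only file:line so that the key itself is not shown.
    grep -Hns 'ANTHROPIC_API_KEY' "$@" | cut -d: -f1,2 || true
  fi
  # This affects only the current shell and the programs it starts.
  unset ANTHROPIC_API_KEY
  ant auth status
}
```

For example, run `stop_using_key ~/.bashrc ~/.zshrc .env`, then remove the lines it lists so that new shells don’t set the key again.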

For the order of every credential, including `ANTHROPIC_AUTH_TOKEN` and credentials passed in code, see [Credential precedence](https://platform.claude.com/docs/en/manage-claude/wif-reference#credential-precedence) on the WIF reference page.

## Browser-based applications

Call the Claude API from your own back end, not from code that runs in your users’ browsers. Anyone who uses a webpage can read a credential in that page’s code. Typically, your web front end calls your back end, which holds the credential and calls the Claude API.

### Requests sent from a browser

A request sent directly from a browser is a cross-origin (CORS) request. The API accepts one only when it includes the `anthropic-dangerous-direct-browser-access: true` header. The TypeScript SDK sends this header when you set `dangerouslyAllowBrowser` to `true`. For the cases where exposing a key this way is acceptable, see [Runtime support](https://platform.claude.com/docs/en/cli-sdks-libraries/sdks/typescript#runtime-support) in the TypeScript SDK guide.

Some organization and workspace settings block browser requests, even with that header. These settings include the following:

* [Legacy zero data retention (Legacy ZDR)](https://platform.claude.com/docs/en/manage-claude/api-and-data-retention#zero-data-retention-zdr-scope)
* [HIPAA readiness](https://platform.claude.com/docs/en/manage-claude/api-and-data-retention#hipaa-readiness)

No Claude Console setting overrides the block. For a blocked request, the API returns a 401 `authentication_error`, even though the credential is valid. The error’s message begins `CORS requests are not allowed for this Organization`.
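
Because an invalid credential can also produce a 401, the message is what tells the two cases apart. This sketch uses a hypothetical `is_cors_block` helper and assumes that the response body is JSON with a `message` field.

```bash
# Hypothetical helper: succeed only when a response is the browser block.
# $1 is the HTTP status code and $2 is the response body.
is_cors_block() {
  [ "$1" = "401" ] || return 1
  # Assumption: the error text is in a JSON field named "message".
  printf '%s' "$2" |
    grep -E '"message" *: *"CORS requests are not allowed for this Organization' >/dev/null
}
```

When the check succeeds, a new key won’t help. Move the call to your back end instead.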

Both the `anthropic-dangerous-direct-browser-access` header rule and the block apply only to requests that include an `Origin` header. Browsers add that header, and server-side HTTP clients normally don’t.
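
It follows that adding an `Origin` header by hand should let you test from a terminal how the API treats browser requests. In this sketch, `probe_as_browser` and the origin are hypothetical.

```bash
# Hypothetical helper: send a request that looks like it came from a browser.
# $1 is a model ID. Prints the response body, then the HTTP status code.
probe_as_browser() {
  local model="$1"
  # The Origin value is a placeholder.
  curl -sS -w '\n%{http_code}\n' https://api.anthropic.com/v1/messages \
    -H "Origin: https://app.example.com" \
    -H "anthropic-dangerous-direct-browser-access: true" \
    -H "x-api-key: $ANTHROPIC_API_KEY" \
    -H "anthropic-version: 2026-10-21" \
    -H "content-type: application/json" \
    -d '{"model":"'"$model"'","max_tokens":16,"messages":[{"role":"user","content":"Hello"}]}'
}
```

If this request is blocked and the same request succeeds without the `Origin` header, an organization or workspace setting is the likely cause.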

If your back end relays requests that start in a browser, have it create a new request to the Claude API. A request forwarded unchanged keeps the browser’s `Origin` header, so the API treats it as a request from a browser.
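
The idea can be sketched in a few lines: take only the body from the browser’s request and set every header on the server. The `relay_to_claude` name is hypothetical, and the body is assumed to arrive on standard input.

```bash
# Hypothetical back-end step: build a new request from the body alone.
# Assumption: the browser's request body arrives on standard input.
relay_to_claude() {
  # No browser header is copied, so no Origin header is sent.
  curl -sS https://api.anthropic.com/v1/messages \
    -H "x-api-key: $ANTHROPIC_API_KEY" \
    -H "anthropic-version: 2026-10-21" \
    -H "content-type: application/json" \
    --data-binary @-
}
```

A real back end would also authenticate its users and validate the body first, because anyone who can reach this step can call Claude with your credential.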
