---
title: Manage WIF with the Admin API
url: https://platform.claude.com/docs/en/manage-claude/wif-admin-api
description: Create and manage Workload Identity Federation service accounts, issuers, and rules programmatically for infrastructure-as-code and CI workflows.
---

The Admin API lets you create and manage [Workload Identity Federation](https://platform.claude.com/docs/en/manage-claude/workload-identity-federation) (WIF) resources programmatically: service accounts, federation issuers, and federation rules. Use it to keep your federation configuration in infrastructure as code, provision it from CI, and reproduce it across organizations instead of clicking through the Claude Console. These endpoints share the `/v1/organizations` path prefix with the rest of the [Admin API](https://platform.claude.com/docs/en/manage-claude/admin-api).

## Prerequisites

Every request on this page authenticates with an OAuth bearer token that carries the `org:admin` scope. Anthropic grants this scope only to users and service accounts with the admin role. It gives access to the whole organization, and these endpoints ignore any workspace binding.

There are two ways to obtain a token, and they carry different permissions. A token from your own login acts as a user. A federated token acts as a service account and cannot perform every operation on this page.

### Interactive (your terminal)

You need the [latest version of the `ant` CLI](https://platform.claude.com/docs/en/cli-sdks-libraries/cli/quickstart#installation). Use the same shell to sign in and to make the requests on this page.

Unlike a standard sign-in, which works in one workspace, an admin sign-in can make changes across your organization.

The following commands change environment variables, so run them in a shell that you reserve for administration. They list your profiles, unset `ANTHROPIC_API_KEY`, sign in under a separate profile with the `org:admin` scope, and export the token. The `--admin` flag on `ant auth login` adds the `org:admin` scope to the scopes that a sign-in already requests.

The sign-in also makes `admin` the CLI’s active profile, and that change applies to your other shells too. Until you switch back, any client in those shells that uses the active profile, such as the `ant` CLI, can run as an admin.

```bash CLI
# List your profiles. An asterisk marks the active one.
# Note it, so that you can switch back later:
ant profile list

# Unset the API key variable.
# While that variable is set, the SDK and the CLI use the key and not the token:
unset ANTHROPIC_API_KEY

ant auth login --profile admin --admin
export ANTHROPIC_AUTH_TOKEN=$(ant auth print-credentials \
  --profile admin --access-token)
```

In this shell, the SDK and the `ant` CLI send the exported token on every call, whichever profile is active.

If the sign-in fails with `This organization doesn't allow signing in without an API key`, rerun the commands with `--scope "org:admin"` in place of `--admin`. The resulting token can manage your organization but can’t call Claude.

Organization webhooks need a different sign-in. See [Sign in for organization webhooks](https://platform.claude.com/docs/en/manage-claude/admin-api-keys#sign-in-for-organization-webhooks).

Interactive tokens are short-lived. If requests start returning 401, rerun the `export` command to refresh the token. If they still return 401, rerun the `ant auth login` command that you used, and then rerun the `export` command.
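
If you script admin work from your terminal, this recovery order can be automated up to the point where a new sign-in is needed. The following is a minimal sketch: `print_admin_token` runs the same `ant` command as the `export` line, while `call_with_refresh` and its `send` callback (which makes one request and returns the HTTP status) are hypothetical helpers, not part of the SDK or the CLI.

```python
import subprocess
from typing import Callable


def print_admin_token() -> str:
    """Run the same command that the `export` line uses and return the token."""
    result = subprocess.run(
        ["ant", "auth", "print-credentials", "--profile", "admin", "--access-token"],
        check=True,
        capture_output=True,
        text=True,
    )
    return result.stdout.strip()


# Hypothetical helper: `send` makes one request and returns its HTTP status code.
def call_with_refresh(
    send: Callable[[str], int],
    token: str,
    refresh: Callable[[], str] = print_admin_token,
) -> tuple[int, str]:
    """Return the final status and the token that produced it."""
    status = send(token)
    if status != 401:
        return status, token

    # First 401: fetch a new token and retry once.
    token = refresh()
    status = send(token)
    if status == 401:
        # Second 401: stop and leave the new sign-in to the user.
        raise RuntimeError("Still 401 after refresh: rerun `ant auth login`.")
    return status, token
```

The sketch retries only once, so a session that needs a new sign-in fails fast instead of looping.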

When you finish your admin work, follow the cleanup steps in [Renew the access token and clean up](https://platform.claude.com/docs/en/manage-claude/admin-api-keys#renew-the-access-token-and-clean-up) on the Admin API keys and tokens page. Those steps undo what the sign-in commands changed, including the active profile.

### Workload (CI and automation)

Create a federation rule with `oauth_scope: org:admin` that targets a service account whose `organization_role` is `admin`. You must create the rule itself in the Claude Console. Granting a workload organization-admin access is a deliberate human action, not something automation can bootstrap for itself. The next section walks through this setup, which you do once for each organization.

## Bootstrap a workload to manage WIF

One Console-created rule is enough to put the rest of your federation configuration under infrastructure as code. Grant a single trusted workload the `org:admin` scope, and let that workload manage federation issuers and every workspace-scoped federation rule through this API.
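
Because rules with any scope other than `workspace:developer` or `workspace:inference` (such as `org:admin`) must be created in the Console, your automation may want to set them aside before it applies a configuration. A minimal sketch, assuming your desired state is a list of dictionaries with `name` and `oauth_scope` keys. The `split_rules` helper and the rule names are hypothetical.

```python
def split_rules(rules: list[dict]) -> tuple[list[dict], list[dict]]:
    """Return (rules to create in the Console, rules to send to the API)."""
    # OAuth callers can only create or modify rules with these two scopes.
    api_scopes = {"workspace:developer", "workspace:inference"}
    console_only = [r for r in rules if r.get("oauth_scope") not in api_scopes]
    api_managed = [r for r in rules if r.get("oauth_scope") in api_scopes]
    return console_only, api_managed


# Hypothetical desired state.
desired_rules = [
    {"name": "infra-admin", "oauth_scope": "org:admin"},
    {"name": "inference-worker", "oauth_scope": "workspace:developer"},
]

console_only, api_managed = split_rules(desired_rules)
print([r["name"] for r in console_only])  # ['infra-admin']
print([r["name"] for r in api_managed])  # ['inference-worker']
```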

<Steps>
  <Step title="Create the org:admin rule in the Console">
    In the Claude Console, go to the [Workload identity](https://platform.claude.com/keys/workload-identity) page (`platform.claude.com/keys/workload-identity`) and select **Connect workload**. Create one federation rule for your automation workload, for example a GitHub Actions workflow in your infrastructure repository. Under **Advanced rule options**, set the rule’s OAuth scope to `org:admin`. The wizard then creates the new service account with the Admin organization role, or asks you to pick an existing admin service account as the target.

    <Warning>
      Match the rule to one exact workload identity, not a broad pattern. `subject_prefix` is an exact match unless it ends in `*`. For GitHub Actions, pin the subject to a protected branch, such as `repo:my-org/my-repo:ref:refs/heads/main`. A trailing wildcard such as `repo:my-org/my-repo:*` also matches `pull_request` runs, including runs triggered from forks. With that pattern, anyone who can open a pull request against the repository can mint an `org:admin` token. See [Restrict which workflows can authenticate](https://platform.claude.com/docs/en/manage-claude/wif-providers/github-actions#restrict-which-workflows-can-authenticate).
    </Warning>
  </Step>

  <Step title="Exchange the workload’s identity token">
    A workload that uses the SDK or the `ant` CLI does not perform the exchange itself. The client exchanges the identity token on the first request. Before the resulting access token expires, it reads the identity token again and repeats the exchange. Construct the client with no arguments, exactly as for inference in [Construct the SDK client](https://platform.claude.com/docs/en/manage-claude/workload-identity-federation#construct-the-sdk-client), and point it at the rule with the federation environment variables:

    ```bash
    export ANTHROPIC_FEDERATION_RULE_ID=fdrl_...        # the org:admin rule from step 1
    export ANTHROPIC_ORGANIZATION_ID=00000000-0000-0000-0000-000000000000
    export ANTHROPIC_SERVICE_ACCOUNT_ID=svac_...       # the rule's target service account
    export ANTHROPIC_IDENTITY_TOKEN_FILE=/path/to/jwt  # or ANTHROPIC_IDENTITY_TOKEN
    # ANTHROPIC_WORKSPACE_ID is required only if the rule is enabled for all
    # workspaces or more than one; the org:admin endpoints ignore the binding.
    unset ANTHROPIC_API_KEY ANTHROPIC_AUTH_TOKEN       # both take precedence over federation
    ```

    The SDK also accepts these settings as explicit constructor arguments, shown in [Construct the SDK client](https://platform.claude.com/docs/en/manage-claude/workload-identity-federation#construct-the-sdk-client). The `ant` CLI reads these variables too, or takes `--federation-rule`, `--organization-id`, `--service-account-id`, and `--identity-token-file` flags. See [Environment variables](https://platform.claude.com/docs/en/manage-claude/wif-reference#environment-variables) and [Credential precedence](https://platform.claude.com/docs/en/manage-claude/wif-reference#credential-precedence) for the full list of variables and their order.

    For a workload that runs more than one `ant` command, use a [federation profile](https://platform.claude.com/docs/en/manage-claude/wif-reference#profile-configuration-file) rather than flags or environment variables. A profile caches the access token between commands, whereas with flags or variables every command exchanges the identity token again. By default, Anthropic accepts an identity token with a `jti` claim only once, and GitHub Actions tokens carry that claim. A second command that presents the same identity token is therefore rejected.

    When the rule is enabled for all workspaces or for more than one workspace, give the `ant` CLI a federation profile that sets `workspace_id`, and set `ANTHROPIC_PROFILE` to that profile’s name. Unlike the SDK, the CLI passes `ANTHROPIC_WORKSPACE_ID` into the exchange only through a federation profile, and `--workspace-id` never reaches the exchange.

    A workload that calls the API with curl exchanges the JWT for a short-lived `org:admin` bearer token itself. It uses the same [token exchange](https://platform.claude.com/docs/en/manage-claude/workload-identity-federation#authenticate-from-your-workload) as any other federated workload, and sends the token in the `authorization: Bearer` header.
  </Step>

  <Step title="Manage issuers and workspace-scoped rules through the API">
    With the client configured (or, for curl, the minted token in `ANTHROPIC_AUTH_TOKEN`), the workload creates and manages your federation configuration using the endpoints on this page.
  </Step>
</Steps>
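
The checks in these steps can be approximated in a local preflight before the job calls the API. The following is a minimal sketch, assuming `subject_prefix` is compared with the identity token’s `sub` claim as step 1 describes. The helper names are hypothetical, and preferring the token file over the inline variable is this sketch’s choice. It decodes the JWT without verifying the signature, so use it for diagnostics only.

```python
import base64
import json
from pathlib import Path
from typing import Mapping

REQUIRED = (
    "ANTHROPIC_FEDERATION_RULE_ID",
    "ANTHROPIC_ORGANIZATION_ID",
    "ANTHROPIC_SERVICE_ACCOUNT_ID",
)
# Both variables take precedence over federation when they are set.
OVERRIDES = ("ANTHROPIC_API_KEY", "ANTHROPIC_AUTH_TOKEN")


def subject_matches(subject_prefix: str, subject: str) -> bool:
    """Exact match, unless the pattern ends in `*` (then a prefix match)."""
    if subject_prefix.endswith("*"):
        return subject.startswith(subject_prefix[:-1])
    return subject == subject_prefix


def unverified_claims(jwt: str) -> dict:
    """Decode the JWT payload. This does NOT verify the signature."""
    payload = jwt.strip().split(".")[1]
    payload += "=" * (-len(payload) % 4)  # restore the stripped base64 padding
    return json.loads(base64.urlsafe_b64decode(payload))


# Hypothetical helper: returns a list of problems, empty when the checks pass.
def preflight(env: Mapping[str, str], subject_prefix: str) -> list[str]:
    problems = [f"{name} is not set" for name in REQUIRED if not env.get(name)]
    problems += [f"{name} overrides federation" for name in OVERRIDES if name in env]
    if subject_prefix.endswith("*"):
        problems.append("wildcard subject_prefix on an org:admin rule")

    # Assumption: read the token file first, then fall back to the inline token.
    token_file = env.get("ANTHROPIC_IDENTITY_TOKEN_FILE")
    if token_file:
        jwt = Path(token_file).read_text()
    else:
        jwt = env.get("ANTHROPIC_IDENTITY_TOKEN", "")
    if not jwt:
        return problems + ["no identity token"]

    # Assumption: the rule's subject_prefix is compared with the `sub` claim.
    subject = unverified_claims(jwt).get("sub", "")
    if not subject_matches(subject_prefix, subject):
        problems.append(f"subject {subject} does not match the rule")
    return problems
```

In CI, you could call `preflight(os.environ, "repo:my-org/my-repo:ref:refs/heads/main")` and fail the job when the list is not empty.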

For the operations a federated token can and cannot perform, see [Permissions and constraints](https://platform.claude.com/docs/en/manage-claude/wif-admin-api#permissions-and-constraints). If you already created issuers, service accounts, or rules with the **Connect workload** wizard, list them with the following endpoints. Then import them into your infrastructure-as-code state instead of recreating them.
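
One way to decide what to import is to match listed resources to your desired state by name. A minimal sketch that uses each listed resource's `id` and `name` fields. Names are unique within an organization for each resource type, and lists hide archived resources by default. The `plan_import` helper and the sample IDs are hypothetical.

```python
def plan_import(
    desired_names: list[str], existing: list[dict]
) -> tuple[dict[str, str], list[str]]:
    """Return ({name: id} to import, [name] to create)."""
    active: dict[str, str] = {}
    for resource in existing:
        active[resource["name"]] = resource["id"]

    to_import = {name: active[name] for name in desired_names if name in active}
    to_create = [name for name in desired_names if name not in active]
    return to_import, to_create


# Hypothetical listing: one active service account.
existing = [
    {"id": "svac_active", "name": "inference-worker"},
]

to_import, to_create = plan_import(["inference-worker", "batch-worker"], existing)
print(to_import)  # {'inference-worker': 'svac_active'}
print(to_create)  # ['batch-worker']
```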

## Authentication

All endpoints live under `https://api.anthropic.com/v1/organizations/`. Every request to the federation and service-account endpoints needs the API version header and the access token.

The SDKs and the `ant` CLI expose these endpoints under the following names:

| Client | Service accounts | Federation issuers | Federation rules |
| ----- | ----- | ----- | ----- |
| Python, Ruby | `client.organization.service_accounts` | `client.organization.federation.issuers` | `client.organization.federation.rules` |
| TypeScript | `client.organization.serviceAccounts` | `client.organization.federation.issuers` | `client.organization.federation.rules` |
| C#, Go | `client.Organization.ServiceAccounts` | `client.Organization.Federation.Issuers` | `client.Organization.Federation.Rules` |
| Java | `client.organization().serviceAccounts()` | `client.organization().federation().issuers()` | `client.organization().federation().rules()` |
| PHP | `$client->organization->serviceAccounts` | `$client->organization->federation->issuers` | `$client->organization->federation->rules` |
| Rust | `client.organization().service_accounts()` | `client.organization().federation().issuers()` | `client.organization().federation().rules()` |
| CLI | `ant organization:service-accounts` | `ant organization:federation:issuers` | `ant organization:federation:rules` |

The SDK and the `ant` CLI send the access token from `ANTHROPIC_AUTH_TOKEN`. In an automated workload, they perform the federation exchange themselves, as described in [Bootstrap a workload to manage WIF](https://platform.claude.com/docs/en/manage-claude/wif-admin-api#bootstrap-a-workload-to-manage-wif).

<CodeGroup>
  ```bash cURL
  curl --fail-with-body -sS "https://api.anthropic.com/v1/organizations/service_accounts" \
    -H "authorization: Bearer $ANTHROPIC_AUTH_TOKEN" \
    -H "anthropic-version: 2026-10-21"
  ```

  ```bash CLI
  ant organization:service-accounts list
  ```

  ```python Python
  import anthropic

  client = anthropic.Anthropic()

  service_accounts = client.organization.service_accounts.list()

  for service_account in service_accounts:
      print(f"{service_account.id}: {service_account.name}")
  ```

  ```typescript TypeScript
  import Anthropic from "@anthropic-ai/sdk";

  const client = new Anthropic();

  for await (const serviceAccount of client.organization.serviceAccounts.list()) {
    console.log(`${serviceAccount.id}: ${serviceAccount.name}`);
  }
  ```

  ```csharp C#
  using Anthropic;

  AnthropicClient client = new();

  var page = await client.Organization.ServiceAccounts.List();

  await foreach (var serviceAccount in page.Paginate())
  {
      Console.WriteLine($"{serviceAccount.ID}: {serviceAccount.Name}");
  }
  ```

  ```go Go
  client := anthropic.NewClient()

  serviceAccounts := client.Organization.ServiceAccounts.ListAutoPaging(context.Background(), anthropic.OrganizationServiceAccountListParams{})

  for serviceAccounts.Next() {
  	serviceAccount := serviceAccounts.Current()
  	fmt.Printf("%s: %s\n", serviceAccount.ID, serviceAccount.Name)
  }
  if err := serviceAccounts.Err(); err != nil {
  	log.Fatal(err)
  }
  ```

  ```java Java
  import com.anthropic.client.AnthropicClient;
  import com.anthropic.client.okhttp.AnthropicOkHttpClient;

  void main() {
      AnthropicClient client = AnthropicOkHttpClient.fromEnv();

      var serviceAccounts = client.organization().serviceAccounts().list();

      for (var serviceAccount : serviceAccounts.autoPager()) {
          IO.println(serviceAccount.id() + ": " + serviceAccount.name());
      }
  }
  ```

  ```php PHP
  use Anthropic\Client;

  $client = new Client();

  $serviceAccounts = $client->organization->serviceAccounts->list();

  foreach ($serviceAccounts->getItems() as $serviceAccount) {
      echo "{$serviceAccount->id}: {$serviceAccount->name}\n";
  }
  ```

  ```ruby Ruby
  require "anthropic"

  client = Anthropic::Client.new

  service_accounts = client.organization.service_accounts.list

  service_accounts.data.each do |service_account|
    puts "#{service_account.id}: #{service_account.name}"
  end
  ```

  ```rust Rust
  // cargo add anthropic --features admin
  let client = Client::from_env()?;

  let params = ServiceAccountListParams::new();
  let mut service_accounts = client
      .organization()
      .service_accounts()
      .list(params)
      .auto_pager();

  while let Some(service_account) = service_accounts.try_next().await? {
      println!("{}: {}", service_account.id, service_account.name);
  }
  ```
</CodeGroup>

These endpoints do not accept Admin API keys, so the `x-api-key` examples on the [Admin API](https://platform.claude.com/docs/en/manage-claude/admin-api) page do not apply here.
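
If you call the endpoints without an SDK, it can help to set the headers in one place. The following is a minimal sketch that mirrors the cURL examples on this page with only the Python standard library. The base URL, version, and header names come from those examples, and `build_request` and `send` are hypothetical helpers.

```python
import json
import urllib.request
from typing import Optional

BASE_URL = "https://api.anthropic.com/v1/organizations"
API_VERSION = "2026-10-21"


# Hypothetical helper: builds the request but does not send it.
def build_request(
    path: str,
    token: str,
    body: Optional[dict] = None,
    method: Optional[str] = None,
) -> urllib.request.Request:
    # Bearer token only: these endpoints do not accept `x-api-key`.
    headers = {
        "authorization": f"Bearer {token}",
        "anthropic-version": API_VERSION,
    }
    data = None
    if body is not None:
        data = json.dumps(body).encode()
        headers["content-type"] = "application/json"
    # Without an explicit method, urllib uses POST when there is a body, else GET.
    return urllib.request.Request(
        f"{BASE_URL}/{path.lstrip('/')}", data=data, headers=headers, method=method
    )


# Hypothetical helper: urlopen raises HTTPError on 4xx and 5xx responses.
def send(request: urllib.request.Request) -> dict:
    with urllib.request.urlopen(request, timeout=30) as response:
        return json.load(response)
```

For example, `send(build_request("service_accounts", token))` would list service accounts. Archive calls have no body, so they need `method="POST"`.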

## Service accounts

A [service account](https://platform.claude.com/docs/en/manage-claude/workload-identity-federation#service-accounts) (`svac_...`) is the non-human identity that a federated token acts as. When you create one through this API, set `organization_role` to `developer`.

Create a service account:

<CodeGroup>
  ```bash cURL
  curl --fail-with-body -sS "https://api.anthropic.com/v1/organizations/service_accounts" \
    -H "authorization: Bearer $ANTHROPIC_AUTH_TOKEN" \
    -H "anthropic-version: 2026-10-21" \
    -H "content-type: application/json" \
    -d '{
      "name": "inference-worker",
      "organization_role": "developer"
    }'
  ```

  ```bash CLI
  ant organization:service-accounts create \
    --name inference-worker \
    --organization-role developer
  ```

  ```python Python
  import anthropic

  client = anthropic.Anthropic()

  service_account = client.organization.service_accounts.create(
      name="inference-worker", organization_role="developer"
  )

  print(f"id: {service_account.id}")
  print(f"name: {service_account.name}")
  ```

  ```typescript TypeScript
  import Anthropic from "@anthropic-ai/sdk";

  const client = new Anthropic();

  const serviceAccount = await client.organization.serviceAccounts.create({
    name: "inference-worker",
    organization_role: "developer"
  });

  console.log(`id: ${serviceAccount.id}`);
  console.log(`name: ${serviceAccount.name}`);
  ```

  ```csharp C#
  using Anthropic;
  using Anthropic.Models.Organization.ServiceAccounts;

  AnthropicClient client = new();

  var serviceAccount = await client.Organization.ServiceAccounts.Create(new()
  {
      Name = "inference-worker",
      OrganizationRole = OrganizationRole.Developer
  });

  Console.WriteLine($"id: {serviceAccount.ID}");
  Console.WriteLine($"name: {serviceAccount.Name}");
  ```

  ```go Go
  client := anthropic.NewClient()

  serviceAccount, err := client.Organization.ServiceAccounts.New(context.Background(), anthropic.OrganizationServiceAccountNewParams{
  	Name:             "inference-worker",
  	OrganizationRole: anthropic.OrganizationServiceAccountNewParamsOrganizationRoleDeveloper,
  })
  if err != nil {
  	log.Fatal(err)
  }

  fmt.Printf("id: %s\n", serviceAccount.ID)
  fmt.Printf("name: %s\n", serviceAccount.Name)
  ```

  ```java Java
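  import com.anthropic.client.AnthropicClient;
  import com.anthropic.client.okhttp.AnthropicOkHttpClient;
  import com.anthropic.models.organization.serviceaccounts.ServiceAccountCreateParams;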

  void main() {
      AnthropicClient client = AnthropicOkHttpClient.fromEnv();

      var params = ServiceAccountCreateParams.builder()
          .name("inference-worker")
          .organizationRole(ServiceAccountCreateParams.OrganizationRole.DEVELOPER)
          .build();
      var serviceAccount = client.organization().serviceAccounts().create(params);

      IO.println("id: " + serviceAccount.id());
      IO.println("name: " + serviceAccount.name());
  }
  ```

  ```php PHP
  use Anthropic\Client;
  use Anthropic\Organization\ServiceAccounts\ServiceAccountCreateParams\OrganizationRole;
  // ...

  $client = new Client();

  $serviceAccount = $client->organization->serviceAccounts->create(
      name: 'inference-worker',
      organizationRole: OrganizationRole::DEVELOPER,
  );

  echo "id: {$serviceAccount->id}\n";
  echo "name: {$serviceAccount->name}\n";
  ```

  ```ruby Ruby
  require "anthropic"

  client = Anthropic::Client.new

  service_account = client.organization.service_accounts.create(
    name: "inference-worker",
    organization_role: :developer
  )

  puts "id: #{service_account.id}"
  puts "name: #{service_account.name}"
  ```

  ```rust Rust
  use anthropic::{
      Client,
      types::organization::service_accounts::{
          ServiceAccountCreateOrganizationRole, ServiceAccountCreateParams,
      },
  };

  #[tokio::main]
  async fn main() -> anthropic::Result<()> {
      let client = Client::from_env()?;

      let params = ServiceAccountCreateParams::new("inference-worker")
          .organization_role(ServiceAccountCreateOrganizationRole::Developer);
      let service_account = client
          .organization()
          .service_accounts()
          .create(params)
          .await?;

      println!("id: {}", service_account.id);
      println!("name: {}", service_account.name);
      Ok(())
  }
  ```
</CodeGroup>

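List service accounts. `limit` sets the page size. The cURL, PHP, and Ruby examples print only the first page, while the Python, TypeScript, C#, Go, Java, and Rust examples iterate across all pages: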

<CodeGroup>
  ```bash cURL
  curl --fail-with-body -sS "https://api.anthropic.com/v1/organizations/service_accounts?limit=20" \
    -H "authorization: Bearer $ANTHROPIC_AUTH_TOKEN" \
    -H "anthropic-version: 2026-10-21"
  ```

  ```bash CLI
  ant organization:service-accounts list --limit 20
  ```

  ```python Python
  import anthropic

  client = anthropic.Anthropic()

  service_accounts = client.organization.service_accounts.list(limit=20)

  for service_account in service_accounts:
      print(f"{service_account.id}: {service_account.name}")
  ```

  ```typescript TypeScript
  import Anthropic from "@anthropic-ai/sdk";

  const client = new Anthropic();

  for await (const serviceAccount of client.organization.serviceAccounts.list({
    limit: 20
  })) {
    console.log(`${serviceAccount.id}: ${serviceAccount.name}`);
  }
  ```

  ```csharp C#
  using Anthropic;

  AnthropicClient client = new();

  var page = await client.Organization.ServiceAccounts.List(new() { Limit = 20 });

  await foreach (var serviceAccount in page.Paginate())
  {
      Console.WriteLine($"{serviceAccount.ID}: {serviceAccount.Name}");
  }
  ```

  ```go Go
  client := anthropic.NewClient()

  serviceAccounts := client.Organization.ServiceAccounts.ListAutoPaging(context.Background(), anthropic.OrganizationServiceAccountListParams{
  	Limit: anthropic.Int(20),
  })

  for serviceAccounts.Next() {
  	serviceAccount := serviceAccounts.Current()
  	fmt.Printf("%s: %s\n", serviceAccount.ID, serviceAccount.Name)
  }
  if err := serviceAccounts.Err(); err != nil {
  	log.Fatal(err)
  }
  ```

  ```java Java
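  import com.anthropic.client.AnthropicClient;
  import com.anthropic.client.okhttp.AnthropicOkHttpClient;
  import com.anthropic.models.organization.serviceaccounts.ServiceAccountListParams;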

  void main() {
      AnthropicClient client = AnthropicOkHttpClient.fromEnv();

      var params = ServiceAccountListParams.builder()
          .limit(20)
          .build();
      var serviceAccounts = client.organization().serviceAccounts().list(params);

      for (var serviceAccount : serviceAccounts.autoPager()) {
          IO.println(serviceAccount.id() + ": " + serviceAccount.name());
      }
  }
  ```

  ```php PHP
  use Anthropic\Client;

  $client = new Client();

  $serviceAccounts = $client->organization->serviceAccounts->list(limit: 20);

  foreach ($serviceAccounts->getItems() as $serviceAccount) {
      echo "{$serviceAccount->id}: {$serviceAccount->name}\n";
  }
  ```

  ```ruby Ruby
  require "anthropic"

  client = Anthropic::Client.new

  service_accounts = client.organization.service_accounts.list(limit: 20)

  service_accounts.data.each do |service_account|
    puts "#{service_account.id}: #{service_account.name}"
  end
  ```

  ```rust Rust
  let client = Client::from_env()?;

  let params = ServiceAccountListParams::new().limit(20);
  let mut service_accounts = client
      .organization()
      .service_accounts()
      .list(params)
      .auto_pager();

  while let Some(service_account) = service_accounts.try_next().await? {
      println!("{}: {}", service_account.id, service_account.name);
  }
  ```
</CodeGroup>

Archive a service account:

<CodeGroup>
  ```bash cURL
  curl --fail-with-body -sS -X POST "https://api.anthropic.com/v1/organizations/service_accounts/svac_01ABCDEFabcdef0123456789XY/archive" \
    -H "authorization: Bearer $ANTHROPIC_AUTH_TOKEN" \
    -H "anthropic-version: 2026-10-21"
  ```

  ```bash CLI
  ant organization:service-accounts archive svac_01ABCDEFabcdef0123456789XY
  ```

  ```python Python
  import anthropic

  client = anthropic.Anthropic()

  service_account = client.organization.service_accounts.archive(
      "svac_01ABCDEFabcdef0123456789XY"
  )

  print(f"id: {service_account.id}")
  print(f"archived_at: {service_account.archived_at}")
  ```

  ```typescript TypeScript
  import Anthropic from "@anthropic-ai/sdk";

  const client = new Anthropic();

  const serviceAccount = await client.organization.serviceAccounts.archive(
    "svac_01ABCDEFabcdef0123456789XY"
  );

  console.log(`id: ${serviceAccount.id}`);
  console.log(`archived_at: ${serviceAccount.archived_at}`);
  ```

  ```csharp C#
  using Anthropic;

  AnthropicClient client = new();

  var serviceAccount = await client.Organization.ServiceAccounts.Archive(
      "svac_01ABCDEFabcdef0123456789XY"
  );

  Console.WriteLine($"id: {serviceAccount.ID}");
  Console.WriteLine($"archived_at: {serviceAccount.ArchivedAt:O}");
  ```

  ```go Go
  client := anthropic.NewClient()

  serviceAccount, err := client.Organization.ServiceAccounts.Archive(
  	context.Background(),
  	"svac_01ABCDEFabcdef0123456789XY",
  )
  if err != nil {
  	log.Fatal(err)
  }

  fmt.Printf("id: %s\n", serviceAccount.ID)
  fmt.Printf("archived_at: %s\n", serviceAccount.ArchivedAt)
  ```

  ```java Java
  import com.anthropic.client.AnthropicClient;
  import com.anthropic.client.okhttp.AnthropicOkHttpClient;

  void main() {
      AnthropicClient client = AnthropicOkHttpClient.fromEnv();

      var serviceAccount = client.organization().serviceAccounts()
          .archive("svac_01ABCDEFabcdef0123456789XY");

      IO.println("id: " + serviceAccount.id());
      IO.println("archived_at: " + serviceAccount.archivedAt().orElseThrow());
  }
  ```

  ```php PHP
  use Anthropic\Client;

  $client = new Client();

  $serviceAccount = $client->organization->serviceAccounts->archive(
      serviceAccountID: 'svac_01ABCDEFabcdef0123456789XY',
  );

  echo "id: {$serviceAccount->id}\n";
  echo "archived_at: {$serviceAccount->archivedAt?->format(DATE_ATOM)}\n";
  ```

  ```ruby Ruby
  require "anthropic"

  client = Anthropic::Client.new

  service_account_id = "svac_01ABCDEFabcdef0123456789XY"
  service_account = client.organization.service_accounts.archive(service_account_id)

  puts "id: #{service_account.id}"
  puts "archived_at: #{service_account.archived_at}"
  ```

  ```rust Rust
  let client = Client::from_env()?;

  let service_account = client
      .organization()
      .service_accounts()
      .archive("svac_01ABCDEFabcdef0123456789XY")
      .await?;

  println!("id: {}", service_account.id);
  if let Some(archived_at) = &service_account.archived_at {
      println!("archived_at: {archived_at}");
  }
  ```
</CodeGroup>

The create endpoint returns the new service account (abbreviated here):

```json
{
  "id": "svac_...",
  "name": "inference-worker",
  "organization_role": "developer",
  "created_at": "...",
  "type": "service_account",
  "...": "..."
}
```

To read or update a single service account, use `GET` and `POST` on `/v1/organizations/service_accounts/{service_account_id}`.

A service account must be a member of a workspace before federated tokens can act in it. Every service account has an implicit membership in your organization’s default workspace. Manage explicit memberships in other workspaces with `GET`, `POST`, and `DELETE` on `/v1/organizations/service_accounts/{service_account_id}/workspaces`, where `DELETE` targets `.../workspaces/{workspace_id}`.
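
To keep memberships in infrastructure as code, you can diff the workspaces you want against the ones the `GET` call reports. A minimal sketch, assuming you already have both sets of workspace IDs. It plans the method and URL of each call only, and leaves the `POST` request body to the API reference. The `plan_membership_calls` helper and the sample IDs are hypothetical.

```python
BASE_URL = "https://api.anthropic.com/v1/organizations"


# Hypothetical helper: returns (method, url, workspace_id) without sending anything.
def plan_membership_calls(
    service_account_id: str,
    desired: set[str],
    current: set[str],
    default_workspace_id: str,
) -> list[tuple[str, str, str]]:
    collection = f"{BASE_URL}/service_accounts/{service_account_id}/workspaces"

    # Membership in the default workspace is implicit, so leave it out of the diff.
    desired = desired - {default_workspace_id}
    current = current - {default_workspace_id}

    # Additions POST to the collection; removals DELETE the workspace's own path.
    calls = [("POST", collection, ws) for ws in sorted(desired - current)]
    calls += [("DELETE", f"{collection}/{ws}", ws) for ws in sorted(current - desired)]
    return calls


# Hypothetical IDs: add ws-prod, remove ws-old, keep ws-staging.
calls = plan_membership_calls(
    "svac_01ABCDEFabcdef0123456789XY",
    desired={"ws-default", "ws-prod", "ws-staging"},
    current={"ws-staging", "ws-old"},
    default_workspace_id="ws-default",
)
print([(method, ws) for method, _, ws in calls])
# [('POST', 'ws-prod'), ('DELETE', 'ws-old')]
```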

For complete parameter details and response schemas, see the [Service accounts API reference](https://platform.claude.com/docs/en/api/organization/service_accounts).

## Federation issuers

A [federation issuer](https://platform.claude.com/docs/en/manage-claude/workload-identity-federation#federation-issuers) (`fdis_...`) registers an OIDC identity provider with your organization. The `jwks` field is a discriminated union, keyed on `type`, that controls how Anthropic obtains the provider’s signing keys:

| `jwks` value | When to use |
| ----- | ----- |
| `{"type": "discovery"}` | The provider serves `/.well-known/openid-configuration` at the issuer URL. |
| `{"type": "explicit_url", "url": "..."}` | You want to point at a JWKS endpoint directly. |
| `{"type": "inline", "keys": [...]}` | The provider is not reachable from the public internet, so you upload the key set. |
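
The three variants are mutually exclusive, so a small constructor can keep generated configuration from mixing them. A minimal sketch that uses only the fields in the table. The `jwks_config` helper and the example URL are hypothetical, and the API may accept fields that this sketch omits.

```python
from typing import Optional


# Hypothetical helper: picks the `jwks` variant from the argument you pass.
def jwks_config(
    url: Optional[str] = None, keys: Optional[list[dict]] = None
) -> dict:
    if url is not None and keys is not None:
        raise ValueError("pass either url or keys, not both")
    if url is not None:
        return {"type": "explicit_url", "url": url}
    if keys is not None:
        return {"type": "inline", "keys": keys}
    # With neither argument, fall back to OIDC discovery at the issuer URL.
    return {"type": "discovery"}


print(jwks_config())  # {'type': 'discovery'}
# The URL below is a placeholder.
print(jwks_config(url="https://idp.example.com/jwks")["type"])  # explicit_url
```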

Register an issuer. This example registers GitHub Actions with JWKS discovery:

<CodeGroup>
  ```bash cURL
  curl --fail-with-body -sS "https://api.anthropic.com/v1/organizations/federation_issuers" \
    -H "authorization: Bearer $ANTHROPIC_AUTH_TOKEN" \
    -H "anthropic-version: 2026-10-21" \
    -H "content-type: application/json" \
    -d '{
      "name": "github-actions",
      "issuer_url": "https://token.actions.githubusercontent.com",
      "jwks": {"type": "discovery"}
    }'
  ```

  ```bash CLI
  ant organization:federation:issuers create \
    --name github-actions \
    --issuer-url https://token.actions.githubusercontent.com \
    --jwks '{type: discovery}'
  ```

  ```python Python
  import anthropic

  client = anthropic.Anthropic()

  issuer = client.organization.federation.issuers.create(
      name="github-actions",
      issuer_url="https://token.actions.githubusercontent.com",
      jwks={"type": "discovery"},
  )

  print(f"id: {issuer.id}")
  print(f"name: {issuer.name}")
  print(f"issuer_url: {issuer.issuer_url}")
  ```

  ```typescript TypeScript
  import Anthropic from "@anthropic-ai/sdk";

  const client = new Anthropic();

  const issuer = await client.organization.federation.issuers.create({
    name: "github-actions",
    issuer_url: "https://token.actions.githubusercontent.com",
    jwks: { type: "discovery" }
  });

  console.log(`id: ${issuer.id}`);
  console.log(`name: ${issuer.name}`);
  console.log(`issuer_url: ${issuer.issuer_url}`);
  ```

  ```csharp C#
  using Anthropic;
  using Anthropic.Models.Organization.Federation.Issuers;

  AnthropicClient client = new();

  var issuer = await client.Organization.Federation.Issuers.Create(new()
  {
      Name = "github-actions",
      IssuerUrl = "https://token.actions.githubusercontent.com",
      Jwks = new JwksDiscovery()
  });

  Console.WriteLine($"id: {issuer.ID}");
  Console.WriteLine($"name: {issuer.Name}");
  Console.WriteLine($"issuer_url: {issuer.IssuerUrl}");
  ```

  ```go Go
  client := anthropic.NewClient()

  issuer, err := client.Organization.Federation.Issuers.New(context.Background(), anthropic.OrganizationFederationIssuerNewParams{
  	Name:      "github-actions",
  	IssuerURL: "https://token.actions.githubusercontent.com",
  	JWKS: anthropic.OrganizationFederationIssuerNewParamsJWKSUnion{
  		OfDiscovery: &anthropic.JWKSDiscoveryParam{},
  	},
  })
  if err != nil {
  	log.Fatal(err)
  }

  fmt.Printf("id: %s\n", issuer.ID)
  fmt.Printf("name: %s\n", issuer.Name)
  fmt.Printf("issuer_url: %s\n", issuer.IssuerURL)
  ```

  ```java Java
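  import com.anthropic.client.AnthropicClient;
  import com.anthropic.client.okhttp.AnthropicOkHttpClient;
  import com.anthropic.models.organization.federation.issuers.JwksDiscovery;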
  import com.anthropic.models.organization.federation.issuers.IssuerCreateParams;

  void main() {
      AnthropicClient client = AnthropicOkHttpClient.fromEnv();

      var params = IssuerCreateParams.builder()
          .name("github-actions")
          .issuerUrl("https://token.actions.githubusercontent.com")
          .jwks(JwksDiscovery.builder().build())
          .build();
      var issuer = client.organization().federation().issuers().create(params);

      IO.println("id: " + issuer.id());
      IO.println("name: " + issuer.name());
      IO.println("issuer_url: " + issuer.issuerUrl());
  }
  ```

  ```php PHP
  use Anthropic\Client;

  $client = new Client();

  $issuer = $client->organization->federation->issuers->create(
      name: 'github-actions',
      issuerURL: 'https://token.actions.githubusercontent.com',
      jwks: ['type' => 'discovery'],
  );

  echo "id: {$issuer->id}\n";
  echo "name: {$issuer->name}\n";
  echo "issuer_url: {$issuer->issuerURL}\n";
  ```

  ```ruby Ruby
  require "anthropic"

  client = Anthropic::Client.new

  issuer = client.organization.federation.issuers.create(
    name: "github-actions",
    issuer_url: "https://token.actions.githubusercontent.com",
    jwks: {type: :discovery}
  )

  puts "id: #{issuer.id}"
  puts "name: #{issuer.name}"
  puts "issuer_url: #{issuer.issuer_url}"
  ```

  ```rust Rust
  use anthropic::{
      Client,
      types::organization::federation::issuers::{IssuerCreateParams, Jwks},
  };

  #[tokio::main]
  async fn main() -> anthropic::Result<()> {
      let client = Client::from_env()?;

      let params = IssuerCreateParams::builder()
          .name("github-actions")
          .issuer_url("https://token.actions.githubusercontent.com")
          .jwks(Jwks::discovery())
          .build();
      let issuer = client
          .organization()
          .federation()
          .issuers()
          .create(params)
          .await?;

      println!("id: {}", issuer.id);
      println!("name: {}", issuer.name);
      println!("issuer_url: {}", issuer.issuer_url);
      Ok(())
  }
  ```
</CodeGroup>
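
Before you register an issuer with `discovery`, you may want to confirm that the provider serves a usable discovery document. A minimal sketch based on the standard OpenID Connect Discovery fields `issuer` and `jwks_uri`. The `check_discovery` and `fetch_json` helpers are hypothetical and do not reproduce the checks that Anthropic runs.

```python
import json
import urllib.request
from typing import Callable


# Hypothetical helper: GET a URL and parse the response as JSON.
def fetch_json(url: str) -> dict:
    with urllib.request.urlopen(url, timeout=10) as response:
        return json.load(response)


# Hypothetical helper: returns the JWKS URL that the provider advertises.
def check_discovery(
    issuer_url: str, fetch: Callable[[str], dict] = fetch_json
) -> str:
    document = fetch(issuer_url.rstrip("/") + "/.well-known/openid-configuration")

    # OIDC Discovery requires `issuer` to be identical to the issuer URL.
    if document.get("issuer") != issuer_url:
        raise ValueError(f"issuer mismatch: {document.get('issuer')}")
    if not document.get("jwks_uri"):
        raise ValueError("discovery document has no jwks_uri")
    return document["jwks_uri"]
```

For GitHub Actions, the call would be `check_discovery("https://token.actions.githubusercontent.com")`. A pass shows only that the document is reachable from your network, so a private provider may still need the `inline` variant.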

List issuers:

<CodeGroup>
  ```bash cURL
  curl --fail-with-body -sS "https://api.anthropic.com/v1/organizations/federation_issuers?limit=20" \
    -H "authorization: Bearer $ANTHROPIC_AUTH_TOKEN" \
    -H "anthropic-version: 2026-10-21"
  ```

  ```bash CLI
  ant organization:federation:issuers list --limit 20
  ```

  ```python Python
  import anthropic

  client = anthropic.Anthropic()

  issuers = client.organization.federation.issuers.list(limit=20)

  for issuer in issuers:
      print(f"{issuer.id}: {issuer.name}")
  ```

  ```typescript TypeScript
  import Anthropic from "@anthropic-ai/sdk";

  const client = new Anthropic();

  for await (const issuer of client.organization.federation.issuers.list({ limit: 20 })) {
    console.log(`${issuer.id}: ${issuer.name}`);
  }
  ```

  ```csharp C#
  using Anthropic;

  AnthropicClient client = new();

  var page = await client.Organization.Federation.Issuers.List(new() { Limit = 20 });

  await foreach (var issuer in page.Paginate())
  {
      Console.WriteLine($"{issuer.ID}: {issuer.Name}");
  }
  ```

  ```go Go
  client := anthropic.NewClient()

  issuers := client.Organization.Federation.Issuers.ListAutoPaging(context.Background(), anthropic.OrganizationFederationIssuerListParams{
  	Limit: anthropic.Int(20),
  })

  for issuers.Next() {
  	issuer := issuers.Current()
  	fmt.Printf("%s: %s\n", issuer.ID, issuer.Name)
  }
  if err := issuers.Err(); err != nil {
  	log.Fatal(err)
  }
  ```

  ```java Java
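  import com.anthropic.client.AnthropicClient;
  import com.anthropic.client.okhttp.AnthropicOkHttpClient;
  import com.anthropic.models.organization.federation.issuers.IssuerListParams;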

  void main() {
      AnthropicClient client = AnthropicOkHttpClient.fromEnv();

      var params = IssuerListParams.builder()
          .limit(20)
          .build();
      var issuers = client.organization().federation().issuers().list(params);

      for (var issuer : issuers.autoPager()) {
          IO.println(issuer.id() + ": " + issuer.name());
      }
  }
  ```

  ```php PHP
  use Anthropic\Client;

  $client = new Client();

  $issuers = $client->organization->federation->issuers->list(limit: 20);

  foreach ($issuers->getItems() as $issuer) {
      echo "{$issuer->id}: {$issuer->name}\n";
  }
  ```

  ```ruby Ruby
  client = Anthropic::Client.new

  issuers = client.organization.federation.issuers.list(limit: 20)

  issuers.data.each do |issuer|
    puts "#{issuer.id}: #{issuer.name}"
  end
  ```

  ```rust Rust
  let client = Client::from_env()?;

  let params = IssuerListParams::new().limit(20);
  let mut issuers = client
      .organization()
      .federation()
      .issuers()
      .list(params)
      .auto_pager();

  while let Some(issuer) = issuers.try_next().await? {
      println!("{}: {}", issuer.id, issuer.name);
  }
  ```
</CodeGroup>

Archive an issuer:

<CodeGroup>
  ```bash cURL
  curl --fail-with-body -sS -X POST "https://api.anthropic.com/v1/organizations/federation_issuers/fdis_01ABCDEFabcdef0123456789XY/archive" \
    -H "authorization: Bearer $ANTHROPIC_AUTH_TOKEN" \
    -H "anthropic-version: 2026-10-21"
  ```

  ```bash CLI
  ant organization:federation:issuers archive \
    --federation-issuer-id fdis_01ABCDEFabcdef0123456789XY
  ```

  ```python Python
  client = anthropic.Anthropic()

  issuer = client.organization.federation.issuers.archive(
      "fdis_01ABCDEFabcdef0123456789XY"
  )

  print(f"id: {issuer.id}")
  print(f"archived_at: {issuer.archived_at}")
  ```

  ```typescript TypeScript
  const client = new Anthropic();

  const issuer = await client.organization.federation.issuers.archive(
    "fdis_01ABCDEFabcdef0123456789XY"
  );

  console.log(`id: ${issuer.id}`);
  console.log(`archived_at: ${issuer.archived_at}`);
  ```

  ```csharp C#
  AnthropicClient client = new();

  var issuer = await client.Organization.Federation.Issuers.Archive(
      "fdis_01ABCDEFabcdef0123456789XY"
  );

  Console.WriteLine($"id: {issuer.ID}");
  Console.WriteLine($"archived_at: {issuer.ArchivedAt:O}");
  ```

  ```go Go
  client := anthropic.NewClient()

  issuer, err := client.Organization.Federation.Issuers.Archive(
  	context.Background(),
  	"fdis_01ABCDEFabcdef0123456789XY",
  )
  if err != nil {
  	log.Fatal(err)
  }

  fmt.Printf("id: %s\n", issuer.ID)
  fmt.Printf("archived_at: %s\n", issuer.ArchivedAt)
  ```

  ```java Java
  AnthropicClient client = AnthropicOkHttpClient.fromEnv();

  var issuer = client.organization().federation().issuers()
      .archive("fdis_01ABCDEFabcdef0123456789XY");

  IO.println("id: " + issuer.id());
  IO.println("archived_at: " + issuer.archivedAt().orElseThrow());
  ```

  ```php PHP
  $client = new Client();

  $issuer = $client->organization->federation->issuers->archive(
      federationIssuerID: 'fdis_01ABCDEFabcdef0123456789XY',
  );

  echo "id: {$issuer->id}\n";
  echo "archived_at: {$issuer->archivedAt?->format(DATE_ATOM)}\n";
  ```

  ```ruby Ruby
  client = Anthropic::Client.new

  issuer_id = "fdis_01ABCDEFabcdef0123456789XY"
  issuer = client.organization.federation.issuers.archive(issuer_id)

  puts "id: #{issuer.id}"
  puts "archived_at: #{issuer.archived_at}"
  ```

  ```rust Rust
  let client = Client::from_env()?;

  let issuer = client
      .organization()
      .federation()
      .issuers()
      .archive("fdis_01ABCDEFabcdef0123456789XY")
      .await?;

  println!("id: {}", issuer.id);
  if let Some(archived_at) = &issuer.archived_at {
      println!("archived_at: {archived_at}");
  }
  ```
</CodeGroup>

To read a single issuer, send `GET` to `/v1/organizations/federation_issuers/{issuer_id}`. To update it, send `POST` to the same path. An OAuth caller cannot update an issuer that backs a rule whose `oauth_scope` is anything other than `workspace:developer` or `workspace:inference`. See [Permissions and constraints](https://platform.claude.com/docs/en/manage-claude/wif-admin-api#permissions-and-constraints).
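
The following minimal sketch builds both requests with the Python standard library, using the same headers as the cURL examples. The `issuer_request` helper is hypothetical, and the update body is a placeholder, so take the update body from the API reference.

```python
import json
import os
import urllib.request

BASE = "https://api.anthropic.com/v1/organizations/federation_issuers"


def issuer_request(issuer_id, changes=None):
    """Hypothetical helper: build a GET (read) or, given changes, a POST (update)."""
    url = f"{BASE}/{issuer_id}"
    headers = {
        "authorization": f"Bearer {os.environ.get('ANTHROPIC_AUTH_TOKEN', '')}",
        "anthropic-version": "2026-10-21",
    }
    if changes is None:
        return urllib.request.Request(url, headers=headers, method="GET")
    headers["content-type"] = "application/json"
    body = json.dumps(changes).encode()
    return urllib.request.Request(url, data=body, headers=headers, method="POST")


read = issuer_request("fdis_01ABCDEFabcdef0123456789XY")
# "<field>" and "<value>" are placeholders.
update = issuer_request("fdis_01ABCDEFabcdef0123456789XY", {"<field>": "<value>"})

# The requests are only built here, not sent.
print(read.get_method(), read.full_url)
print(update.get_method(), update.full_url)
```

To send either request, pass it to `urllib.request.urlopen`.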

For complete parameter details and response schemas, see the [Federation issuers API reference](https://platform.claude.com/docs/en/api/organization/federation/issuers).

## Federation rules

A [federation rule](https://platform.claude.com/docs/en/manage-claude/workload-identity-federation#federation-rules) (`fdrl_...`) binds an issuer to a service account. JWTs from the issuer that satisfy the rule’s match conditions can mint tokens that act as the rule’s target. The `workspace_id` in the create request enables the rule in that workspace at creation. Add more workspaces later through the `/federation_rules/{rule_id}/workspaces` subresource. Create requests require either `workspace_id` or `applies_to_all_workspaces: true`.
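
One way to enforce the workspace requirement before you send a request is to build the body through a small function. In this sketch, `rule_body` and its parameters are hypothetical, and rejecting a call that sets both options is a local choice, not documented API behavior.

```python
import json


def rule_body(name, issuer_id, service_account_id, subject_prefix,
              workspace_id=None, all_workspaces=False):
    """Hypothetical helper: build a create-rule body with one workspace option."""
    # Assumption: treat "both" as a mistake, the same as "neither".
    if bool(workspace_id) == bool(all_workspaces):
        raise ValueError("set exactly one of workspace_id or all_workspaces")

    body = {
        "name": name,
        "issuer_id": issuer_id,
        "match": {"subject_prefix": subject_prefix},
        "target": {"type": "service_account", "service_account_id": service_account_id},
        "oauth_scope": "workspace:developer",
    }
    if workspace_id:
        body["workspace_id"] = workspace_id
    else:
        body["applies_to_all_workspaces"] = True
    return body


body = rule_body(
    "gha-deploy",
    "fdis_01ABCDEFabcdef0123456789XY",
    "svac_01ABCDEFabcdef0123456789XY",
    "repo:my-org/my-repo:ref:refs/heads/main",
    workspace_id="wrkspc_01JwQvzr7rXLA5AGx3HKfFUJ",
)
print(json.dumps(body, indent=2))
```

Requiring an explicit `all_workspaces=True` means that a missing workspace ID fails locally instead of widening the rule to every workspace.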

Create a rule. This example lets GitHub Actions jobs that run on the `main` branch of `my-org/my-repo` act as the service account:

<CodeGroup>
  ```bash cURL
  curl --fail-with-body -sS "https://api.anthropic.com/v1/organizations/federation_rules" \
    -H "authorization: Bearer $ANTHROPIC_AUTH_TOKEN" \
    -H "anthropic-version: 2026-10-21" \
    -H "content-type: application/json" \
    -d '{
      "name": "gha-deploy",
      "issuer_id": "fdis_01ABCDEFabcdef0123456789XY",
      "match": {
        "subject_prefix": "repo:my-org/my-repo:ref:refs/heads/main",
        "claims": {"repository_owner": "my-org"}
      },
      "target": {
        "type": "service_account",
        "service_account_id": "svac_01ABCDEFabcdef0123456789XY"
      },
      "workspace_id": "wrkspc_01JwQvzr7rXLA5AGx3HKfFUJ",
      "oauth_scope": "workspace:developer",
      "token_lifetime_seconds": 600
    }'
  ```

  ```bash CLI
  ant organization:federation:rules create <<'YAML'
  name: gha-deploy
  issuer_id: fdis_01ABCDEFabcdef0123456789XY
  match:
    subject_prefix: "repo:my-org/my-repo:ref:refs/heads/main"
    claims:
      repository_owner: my-org
  target:
    type: service_account
    service_account_id: svac_01ABCDEFabcdef0123456789XY
  workspace_id: wrkspc_01JwQvzr7rXLA5AGx3HKfFUJ
  oauth_scope: "workspace:developer"
  token_lifetime_seconds: 600
  YAML
  ```

  ```python Python
  client = anthropic.Anthropic()

  rule = client.organization.federation.rules.create(
      name="gha-deploy",
      issuer_id="fdis_01ABCDEFabcdef0123456789XY",
      match={
          "subject_prefix": "repo:my-org/my-repo:ref:refs/heads/main",
          "claims": {"repository_owner": "my-org"},
      },
      target={
          "type": "service_account",
          "service_account_id": "svac_01ABCDEFabcdef0123456789XY",
      },
      workspace_id="wrkspc_01JwQvzr7rXLA5AGx3HKfFUJ",
      oauth_scope="workspace:developer",
      token_lifetime_seconds=600,
  )

  print(f"id: {rule.id}")
  print(f"name: {rule.name}")
  ```

  ```typescript TypeScript
  const client = new Anthropic();

  const rule = await client.organization.federation.rules.create({
    name: "gha-deploy",
    issuer_id: "fdis_01ABCDEFabcdef0123456789XY",
    match: {
      subject_prefix: "repo:my-org/my-repo:ref:refs/heads/main",
      claims: { repository_owner: "my-org" }
    },
    target: {
      type: "service_account",
      service_account_id: "svac_01ABCDEFabcdef0123456789XY"
    },
    workspace_id: "wrkspc_01JwQvzr7rXLA5AGx3HKfFUJ",
    oauth_scope: "workspace:developer",
    token_lifetime_seconds: 600
  });

  console.log(`id: ${rule.id}`);
  console.log(`name: ${rule.name}`);
  ```

  ```csharp C#
  AnthropicClient client = new();

  var rule = await client.Organization.Federation.Rules.Create(new()
  {
      Name = "gha-deploy",
      IssuerID = "fdis_01ABCDEFabcdef0123456789XY",
      Match = new()
      {
          SubjectPrefix = "repo:my-org/my-repo:ref:refs/heads/main",
          Claims = new Dictionary<string, string> { ["repository_owner"] = "my-org" }
      },
      Target = new() { ServiceAccountID = "svac_01ABCDEFabcdef0123456789XY" },
      WorkspaceID = "wrkspc_01JwQvzr7rXLA5AGx3HKfFUJ",
      OAuthScope = "workspace:developer",
      TokenLifetimeSeconds = 600
  });

  Console.WriteLine($"id: {rule.ID}");
  Console.WriteLine($"name: {rule.Name}");
  ```

  ```go Go
  client := anthropic.NewClient()

  rule, err := client.Organization.Federation.Rules.New(context.Background(), anthropic.OrganizationFederationRuleNewParams{
  	Name:     "gha-deploy",
  	IssuerID: "fdis_01ABCDEFabcdef0123456789XY",
  	Match: anthropic.FederationRuleMatchParam{
  		SubjectPrefix: anthropic.String("repo:my-org/my-repo:ref:refs/heads/main"),
  		Claims:        map[string]string{"repository_owner": "my-org"},
  	},
  	Target: anthropic.ServiceAccountTargetParam{
  		ServiceAccountID: "svac_01ABCDEFabcdef0123456789XY",
  	},
  	WorkspaceID:          anthropic.String("wrkspc_01JwQvzr7rXLA5AGx3HKfFUJ"),
  	OAuthScope:           "workspace:developer",
  	TokenLifetimeSeconds: anthropic.Int(600),
  })
  if err != nil {
  	log.Fatal(err)
  }

  fmt.Printf("id: %s\n", rule.ID)
  fmt.Printf("name: %s\n", rule.Name)
  ```

  ```java Java
  import com.anthropic.core.JsonValue;
  import com.anthropic.models.organization.federation.rules.FederationRuleMatch;
  import com.anthropic.models.organization.federation.rules.ServiceAccountTarget;
  import com.anthropic.models.organization.federation.rules.RuleCreateParams;

  void main() {
      AnthropicClient client = AnthropicOkHttpClient.fromEnv();

      var match = FederationRuleMatch.builder()
          .subjectPrefix("repo:my-org/my-repo:ref:refs/heads/main")
          .claims(FederationRuleMatch.Claims.builder()
              .putAdditionalProperty("repository_owner", JsonValue.from("my-org"))
              .build())
          .build();
      var params = RuleCreateParams.builder()
          .name("gha-deploy")
          .issuerId("fdis_01ABCDEFabcdef0123456789XY")
          .match(match)
          .target(ServiceAccountTarget.of("svac_01ABCDEFabcdef0123456789XY"))
          .workspaceId("wrkspc_01JwQvzr7rXLA5AGx3HKfFUJ")
          .oauthScope("workspace:developer")
          .tokenLifetimeSeconds(600)
          .build();
      var rule = client.organization().federation().rules().create(params);

      IO.println("id: " + rule.id());
      IO.println("name: " + rule.name());
  }
  ```

  ```php PHP
  $client = new Client();

  $rule = $client->organization->federation->rules->create(
      name: 'gha-deploy',
      issuerID: 'fdis_01ABCDEFabcdef0123456789XY',
      match: [
          'subjectPrefix' => 'repo:my-org/my-repo:ref:refs/heads/main',
          'claims' => ['repository_owner' => 'my-org'],
      ],
      target: [
          'type' => 'service_account',
          'serviceAccountID' => 'svac_01ABCDEFabcdef0123456789XY',
      ],
      workspaceID: 'wrkspc_01JwQvzr7rXLA5AGx3HKfFUJ',
      oauthScope: 'workspace:developer',
      tokenLifetimeSeconds: 600,
  );

  echo "id: {$rule->id}\n";
  echo "name: {$rule->name}\n";
  ```

  ```ruby Ruby
  client = Anthropic::Client.new

  rule = client.organization.federation.rules.create(
    name: "gha-deploy",
    issuer_id: "fdis_01ABCDEFabcdef0123456789XY",
    match: {
      subject_prefix: "repo:my-org/my-repo:ref:refs/heads/main",
      claims: {repository_owner: "my-org"}
    },
    target: {
      type: :service_account,
      service_account_id: "svac_01ABCDEFabcdef0123456789XY"
    },
    workspace_id: "wrkspc_01JwQvzr7rXLA5AGx3HKfFUJ",
    oauth_scope: "workspace:developer",
    token_lifetime_seconds: 600
  )

  puts "id: #{rule.id}"
  puts "name: #{rule.name}"
  ```

  ```rust Rust
  let client = Client::from_env()?;

  let rule_match = FederationRuleMatch::new()
      .subject_prefix("repo:my-org/my-repo:ref:refs/heads/main")
      .claims([("repository_owner", "my-org")]);
  let target = FederationRuleTarget::service_account("svac_01ABCDEFabcdef0123456789XY");
  let params = RuleCreateParams::builder()
      .name("gha-deploy")
      .issuer_id("fdis_01ABCDEFabcdef0123456789XY")
      .rule_match(rule_match)
      .target(target)
      .workspace_id("wrkspc_01JwQvzr7rXLA5AGx3HKfFUJ")
      .oauth_scope("workspace:developer")
      .token_lifetime_seconds(600)
      .build();
  let rule = client
      .organization()
      .federation()
      .rules()
      .create(params)
      .await?;

  println!("id: {}", rule.id);
  println!("name: {}", rule.name);
  ```
</CodeGroup>
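
To choose `match` values, it can help to read the claims in a token that the issuer produced. This sketch decodes a JWT payload without verifying the signature, so use it for inspection only. It assumes that `subject_prefix` is compared with the `sub` claim. The helpers and the unsigned sample token are hypothetical.

```python
import base64
import json


def peek_claims(jwt):
    """Hypothetical helper: decode the payload segment. Does NOT verify the signature."""
    payload = jwt.split(".")[1]
    # JWT segments are base64url without padding, so restore the padding.
    padded = payload + "=" * (-len(payload) % 4)
    return json.loads(base64.urlsafe_b64decode(padded))


def encode_segment(obj):
    """Hypothetical helper: encode one JWT segment for the sample token."""
    raw = json.dumps(obj).encode()
    return base64.urlsafe_b64encode(raw).rstrip(b"=").decode()


# Hypothetical unsigned sample. Replace it with a real token from your issuer.
sample = ".".join([
    encode_segment({"alg": "none"}),
    encode_segment({
        "sub": "repo:my-org/my-repo:ref:refs/heads/main",
        "repository_owner": "my-org",
    }),
    "",
])

claims = peek_claims(sample)
print(claims["sub"])               # Assumption: compare with match.subject_prefix
print(claims["repository_owner"])  # Compare with match.claims
```

The subject depends on how the job runs. By default, a GitHub Actions job that references an environment gets a subject of the form `repo:OWNER/REPO:environment:NAME` instead of a branch ref.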

List rules, optionally filtered by issuer:

<CodeGroup>
  ```bash cURL
  curl --fail-with-body -sS "https://api.anthropic.com/v1/organizations/federation_rules?issuer_id=fdis_01ABCDEFabcdef0123456789XY" \
    -H "authorization: Bearer $ANTHROPIC_AUTH_TOKEN" \
    -H "anthropic-version: 2026-10-21"
  ```

  ```bash CLI
  ant organization:federation:rules list \
    --issuer-id fdis_01ABCDEFabcdef0123456789XY
  ```

  ```python Python
  client = anthropic.Anthropic()

  rules = client.organization.federation.rules.list(
      issuer_id="fdis_01ABCDEFabcdef0123456789XY"
  )

  for rule in rules:
      print(f"{rule.id}: {rule.name}")
  ```

  ```typescript TypeScript
  const client = new Anthropic();

  for await (const rule of client.organization.federation.rules.list({
    issuer_id: "fdis_01ABCDEFabcdef0123456789XY"
  })) {
    console.log(`${rule.id}: ${rule.name}`);
  }
  ```

  ```csharp C#
  AnthropicClient client = new();

  var page = await client.Organization.Federation.Rules.List(new()
  {
      IssuerID = "fdis_01ABCDEFabcdef0123456789XY"
  });

  await foreach (var rule in page.Paginate())
  {
      Console.WriteLine($"{rule.ID}: {rule.Name}");
  }
  ```

  ```go Go
  client := anthropic.NewClient()

  rules := client.Organization.Federation.Rules.ListAutoPaging(context.Background(), anthropic.OrganizationFederationRuleListParams{
  	IssuerID: anthropic.String("fdis_01ABCDEFabcdef0123456789XY"),
  })

  for rules.Next() {
  	rule := rules.Current()
  	fmt.Printf("%s: %s\n", rule.ID, rule.Name)
  }
  if err := rules.Err(); err != nil {
  	log.Fatal(err)
  }
  ```

  ```java Java
  import com.anthropic.models.organization.federation.rules.RuleListParams;

  void main() {
      AnthropicClient client = AnthropicOkHttpClient.fromEnv();

      var params = RuleListParams.builder()
          .issuerId("fdis_01ABCDEFabcdef0123456789XY")
          .build();
      var rules = client.organization().federation().rules().list(params);

      for (var rule : rules.autoPager()) {
          IO.println(rule.id() + ": " + rule.name());
      }
  }
  ```

  ```php PHP
  $client = new Client();

  $rules = $client->organization->federation->rules->list(
      issuerID: 'fdis_01ABCDEFabcdef0123456789XY',
  );

  foreach ($rules->getItems() as $rule) {
      echo "{$rule->id}: {$rule->name}\n";
  }
  ```

  ```ruby Ruby
  client = Anthropic::Client.new

  rules = client.organization.federation.rules.list(
    issuer_id: "fdis_01ABCDEFabcdef0123456789XY"
  )

  rules.data.each do |rule|
    puts "#{rule.id}: #{rule.name}"
  end
  ```

  ```rust Rust
  let client = Client::from_env()?;

  let params = RuleListParams::new().issuer_id("fdis_01ABCDEFabcdef0123456789XY");
  let mut rules = client
      .organization()
      .federation()
      .rules()
      .list(params)
      .auto_pager();

  while let Some(rule) = rules.try_next().await? {
      println!("{}: {}", rule.id, rule.name);
  }
  ```
</CodeGroup>

Archive a rule:

<CodeGroup>
  ```bash cURL
  curl --fail-with-body -sS -X POST "https://api.anthropic.com/v1/organizations/federation_rules/fdrl_01ABCDEFabcdef0123456789XY/archive" \
    -H "authorization: Bearer $ANTHROPIC_AUTH_TOKEN" \
    -H "anthropic-version: 2026-10-21"
  ```

  ```bash CLI
  ant organization:federation:rules archive \
    --federation-rule-id fdrl_01ABCDEFabcdef0123456789XY
  ```

  ```python Python
  client = anthropic.Anthropic()

  rule = client.organization.federation.rules.archive("fdrl_01ABCDEFabcdef0123456789XY")

  print(f"id: {rule.id}")
  print(f"archived_at: {rule.archived_at}")
  ```

  ```typescript TypeScript
  const client = new Anthropic();

  const rule = await client.organization.federation.rules.archive(
    "fdrl_01ABCDEFabcdef0123456789XY"
  );

  console.log(`id: ${rule.id}`);
  console.log(`archived_at: ${rule.archived_at}`);
  ```

  ```csharp C#
  AnthropicClient client = new();

  var rule = await client.Organization.Federation.Rules.Archive(
      "fdrl_01ABCDEFabcdef0123456789XY"
  );

  Console.WriteLine($"id: {rule.ID}");
  Console.WriteLine($"archived_at: {rule.ArchivedAt:O}");
  ```

  ```go Go
  client := anthropic.NewClient()

  rule, err := client.Organization.Federation.Rules.Archive(
  	context.Background(),
  	"fdrl_01ABCDEFabcdef0123456789XY",
  )
  if err != nil {
  	log.Fatal(err)
  }

  fmt.Printf("id: %s\n", rule.ID)
  fmt.Printf("archived_at: %s\n", rule.ArchivedAt)
  ```

  ```java Java
  AnthropicClient client = AnthropicOkHttpClient.fromEnv();

  var rule = client.organization().federation().rules()
      .archive("fdrl_01ABCDEFabcdef0123456789XY");

  IO.println("id: " + rule.id());
  IO.println("archived_at: " + rule.archivedAt().orElseThrow());
  ```

  ```php PHP
  $client = new Client();

  $rule = $client->organization->federation->rules->archive(
      federationRuleID: 'fdrl_01ABCDEFabcdef0123456789XY',
  );

  echo "id: {$rule->id}\n";
  echo "archived_at: {$rule->archivedAt?->format(DATE_ATOM)}\n";
  ```

  ```ruby Ruby
  client = Anthropic::Client.new

  rule_id = "fdrl_01ABCDEFabcdef0123456789XY"
  rule = client.organization.federation.rules.archive(rule_id)

  puts "id: #{rule.id}"
  puts "archived_at: #{rule.archived_at}"
  ```

  ```rust Rust
  let client = Client::from_env()?;

  let rule = client
      .organization()
      .federation()
      .rules()
      .archive("fdrl_01ABCDEFabcdef0123456789XY")
      .await?;

  println!("id: {}", rule.id);
  if let Some(archived_at) = &rule.archived_at {
      println!("archived_at: {archived_at}");
  }
  ```
</CodeGroup>

When you list rules, the response contains one page of rules and the cursor for the next page:

```json
{
  "data": [{ "id": "fdrl_...", "name": "gha-deploy", "...": "..." }],
  "next_page": "..."
}
```

To read a single rule, send `GET` to `/v1/organizations/federation_rules/{rule_id}`. To update it, send `POST` to the same path. To list or add the workspaces that a rule can mint tokens in, send `GET` or `POST` to `/v1/organizations/federation_rules/{rule_id}/workspaces`. To remove a workspace, send `DELETE` to `/v1/organizations/federation_rules/{rule_id}/workspaces/{workspace_id}`.
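
For infrastructure-as-code use, the workspace operations can be combined to move a rule from its current workspaces to a desired set. This is a minimal sketch that only plans the calls. The `plan_workspace_sync` function and the short workspace IDs are hypothetical.

```python
def plan_workspace_sync(rule_id, current, desired):
    """Hypothetical helper: return (method, path, workspace) tuples for the needed changes."""
    base = f"/v1/organizations/federation_rules/{rule_id}/workspaces"
    current, desired = set(current), set(desired)

    adds = [("POST", base, w) for w in sorted(desired - current)]
    removes = [("DELETE", f"{base}/{w}", w) for w in sorted(current - desired)]

    # Order the additions before the removals.
    return adds + removes


# Hypothetical IDs. Read `current` from a GET on the workspaces subresource.
plan = plan_workspace_sync(
    "fdrl_01ABCDEFabcdef0123456789XY",
    current=["wrkspc_a", "wrkspc_b"],
    desired=["wrkspc_b", "wrkspc_c"],
)
for method, path, workspace in plan:
    print(method, path, workspace)
```

When the two sets already match, the plan is empty, so running the sync again makes no changes.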

For complete parameter details and response schemas, see the [Federation rules API reference](https://platform.claude.com/docs/en/api/organization/federation/rules).

## Permissions and constraints

<Note>
  * An OAuth caller can create or modify a rule only if its `oauth_scope` is `workspace:developer` or `workspace:inference`. To create or modify a rule with any other scope (such as `org:admin` or `workspace:manage_tunnels`), use the Console.
  * An OAuth caller cannot update a federation issuer that backs a rule whose `oauth_scope` is anything other than `workspace:developer` or `workspace:inference` (such as `org:admin` or `workspace:manage_tunnels`). Consider registering a dedicated issuer for the bootstrap rule so the issuers behind workspace-scoped rules stay updatable through the API.
  * These endpoints do not accept Admin API keys, for reads or writes. Use an `org:admin` OAuth token.
  * A federated token cannot set `organization_role` to `admin` on a new or existing service account, even one that is already `admin`. To set that role, use an [interactive token](https://platform.claude.com/docs/en/manage-claude/wif-admin-api#interactive-your-terminal) or the Console.
</Note>

A federated token also cannot [invite, change, or remove admins](https://platform.claude.com/docs/en/manage-claude/sensitive-actions#manage-admins) of your organization.
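
A CI job can check the two scope constraints locally before it attempts a change. This sketch assumes that listed rules include `issuer_id` and `oauth_scope` fields with the same names as in the create request. The function names and sample rules are hypothetical, and the API makes the final decision.

```python
OAUTH_MANAGEABLE_SCOPES = frozenset({"workspace:developer", "workspace:inference"})


def can_manage_rule(oauth_scope):
    """Hypothetical check: may an OAuth caller create or modify a rule with this scope?"""
    return oauth_scope in OAUTH_MANAGEABLE_SCOPES


def rules_blocking_issuer_update(issuer_id, rules):
    """Hypothetical check: IDs of rules that keep an OAuth caller from updating the issuer."""
    # Assumption: each rule carries "id", "issuer_id", and "oauth_scope".
    return [
        rule["id"]
        for rule in rules
        if rule["issuer_id"] == issuer_id and not can_manage_rule(rule["oauth_scope"])
    ]


# Hypothetical data: the org:admin rule has its own issuer.
rules = [
    {"id": "fdrl_deploy", "issuer_id": "fdis_ci", "oauth_scope": "workspace:developer"},
    {"id": "fdrl_bootstrap", "issuer_id": "fdis_admin", "oauth_scope": "org:admin"},
]

print(rules_blocking_issuer_update("fdis_ci", rules))     # []
print(rules_blocking_issuer_update("fdis_admin", rules))  # ['fdrl_bootstrap']
```

Because the `org:admin` rule uses a dedicated issuer in this sample, no rule blocks an update to `fdis_ci`.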

A rule with `oauth_scope: org:admin` must target a service account whose `organization_role` is `admin`.

Resource names must match `^[a-z0-9-]+$`, be 1 to 255 characters, and be unique within an organization for each resource type. For the full field-level constraints, see [Validation rules](https://platform.claude.com/docs/en/manage-claude/wif-reference#validation-rules).
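
The naming rules can be checked before a create request, for example in a lint step. In this minimal sketch, `name_problems` is a hypothetical helper, and it assumes that you supply the existing names for the same resource type.

```python
import re

NAME_PATTERN = re.compile(r"[a-z0-9-]+")


def name_problems(name, existing_names=()):
    """Hypothetical helper: list the naming rules that `name` breaks."""
    problems = []
    # fullmatch rejects a trailing newline, which Python's `$` would allow.
    if not NAME_PATTERN.fullmatch(name):
        problems.append("characters")
    if not 1 <= len(name) <= 255:
        problems.append("length")
    # Assumption: existing_names holds the names for the same resource type.
    if name in existing_names:
        problems.append("duplicate")
    return problems


print(name_problems("gha-deploy"))                  # []
print(name_problems("GHA_Deploy"))                  # ['characters']
print(name_problems("gha-deploy", {"gha-deploy"}))  # ['duplicate']
```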

## Pagination and archiving

The list endpoints for service accounts, federation issuers, and federation rules accept `limit` (the page size, 1 to 100, default 20) and a `page` cursor. To fetch the next page, pass the previous response’s `next_page` value as the `page` query parameter. The SDKs fetch further pages on demand when you iterate over the result (Python: `for`; TypeScript: `for await`; C#: `Paginate()`; Go: `ListAutoPaging()`; Java: `autoPager()`; PHP: `pagingEachItem()`; Ruby: `auto_paging_each`; Rust: `auto_pager()`), and so does the `ant` CLI. The list of a rule’s workspaces returns the full set without pagination.

Lists hide archived resources by default. Pass `include_archived=true` to include them.
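
If you call the endpoints without an SDK, the cursor loop might look like the following sketch. `next_page` is null on the last page. The `list_all` and `get_json` names, the cursor value, and the canned responses are hypothetical.

```python
from urllib.parse import parse_qs, urlencode, urlparse

BASE = "https://api.anthropic.com/v1/organizations"


def list_all(get_json, resource, limit=100, include_archived=False):
    """Hypothetical helper: yield every item, requesting one page at a time."""
    page = None
    while True:
        params = {"limit": limit}
        if include_archived:
            params["include_archived"] = "true"
        if page:
            params["page"] = page
        body = get_json(f"{BASE}/{resource}?{urlencode(params)}")
        yield from body["data"]

        # next_page is null on the last page.
        page = body.get("next_page")
        if not page:
            return


# Hypothetical canned responses, keyed by the cursor that requests them.
PAGES = {
    None: {"data": [{"id": "fdrl_1"}, {"id": "fdrl_2"}], "next_page": "cursor-2"},
    "cursor-2": {"data": [{"id": "fdrl_3"}], "next_page": None},
}


def fake_get_json(url):
    """Stand-in for an authenticated GET that returns parsed JSON."""
    cursor = parse_qs(urlparse(url).query).get("page", [None])[0]
    return PAGES[cursor]


ids = [rule["id"] for rule in list_all(fake_get_json, "federation_rules")]
print(ids)  # ['fdrl_1', 'fdrl_2', 'fdrl_3']
```

Because `list_all` is a generator, it requests the next page only after you consume the current one.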

Archiving is a soft delete. It is idempotent, so archiving an already-archived resource succeeds. Archiving an issuer or a service account returns `400` while a live federation rule references it. Archive the rule first.
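
This ordering can be sketched with the Python SDK calls used earlier on this page. The `retire_issuer` function is hypothetical, and a mock stands in for `anthropic.Anthropic()` so that the example changes nothing. The sketch assumes that your token is allowed to archive every rule on the issuer.

```python
from types import SimpleNamespace
from unittest.mock import MagicMock


def retire_issuer(client, issuer_id):
    """Hypothetical helper: archive an issuer's live rules, then the issuer."""
    federation = client.organization.federation

    # Collect the IDs first so archiving does not change the list mid-iteration.
    rule_ids = [rule.id for rule in federation.rules.list(issuer_id=issuer_id)]

    # Assumption: the caller may archive each of these rules.
    for rule_id in rule_ids:
        federation.rules.archive(rule_id)

    federation.issuers.archive(issuer_id)
    return rule_ids


# Dry run against a mock. Pass anthropic.Anthropic() to make real calls.
client = MagicMock()
client.organization.federation.rules.list.return_value = [
    SimpleNamespace(id="fdrl_01ABCDEFabcdef0123456789XY")
]
archived = retire_issuer(client, "fdis_01ABCDEFabcdef0123456789XY")
print(archived)  # ['fdrl_01ABCDEFabcdef0123456789XY']
```

Because archiving is idempotent, you can run the function again after a partial failure.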

## See also

* [Workload Identity Federation](https://platform.claude.com/docs/en/manage-claude/workload-identity-federation): concepts and the Console setup walkthrough
* [WIF reference](https://platform.claude.com/docs/en/manage-claude/wif-reference): environment variables, validation rules, OAuth scopes, and error codes
* [Admin API](https://platform.claude.com/docs/en/manage-claude/admin-api): the rest of the organization management surface
* [Admin API reference](https://platform.claude.com/docs/en/api/organization): generated request and response schemas for the service account and federation endpoints