---
title: WIF reference
url: https://platform.claude.com/docs/en/manage-claude/wif-reference
description: Environment variables, validation rules, profile configuration, and error reference for Workload Identity Federation.
---

This page collects the configuration surfaces, validation constraints, and error mappings for [Workload Identity Federation](https://platform.claude.com/docs/en/manage-claude/workload-identity-federation) (WIF). For setup walkthroughs, see [Identity providers](https://platform.claude.com/docs/en/manage-claude/workload-identity-federation#identity-providers).

## Token exchange request

`POST /v1/oauth/token` accepts a JSON body using the [RFC 7523](https://www.rfc-editor.org/rfc/rfc7523) `jwt-bearer` grant. The SDK builds this request for you from the [environment variables](https://platform.claude.com/docs/en/manage-claude/wif-reference#environment-variables).

| Field | Required | Description |
| ----- | ----- | ----- |
| `grant_type` | Yes | Always `urn:ietf:params:oauth:grant-type:jwt-bearer`. |
| `assertion` | Yes | The OIDC JWT issued by your identity provider. |
| `federation_rule_id` | Yes | Tagged ID (`fdrl_...`) of the federation rule to evaluate. |
| `organization_id` | Yes | UUID of your Anthropic organization. |
| `service_account_id` | No | Tagged ID (`svac_...`) of the rule’s target service account. The rule, not this field, determines which account the token acts as. If you send the field, it must be that account’s ID. |
| `workspace_id` | Conditional | Tagged ID (`wrkspc_...`) of the workspace to scope the minted token to. Required when the rule is enabled for all workspaces or for more than one. When omitted, the server selects the rule’s sole enabled workspace. The literal `default` also selects the organization’s Default Workspace, but it is deprecated. Use that workspace’s `wrkspc_...` ID instead. |
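
If you call the endpoint without an SDK, the following minimal sketch shows how the fields in the table could map to a request. The helper name `build_exchange_request` is hypothetical. The sketch assumes `https://api.anthropic.com` as the base URL and assumes that `Content-Type` is the only header the endpoint needs.

```python
import json
import urllib.request
from typing import Optional

JWT_BEARER_GRANT = "urn:ietf:params:oauth:grant-type:jwt-bearer"


def build_exchange_request(  # hypothetical helper, not an SDK function
    assertion: str,
    federation_rule_id: str,
    organization_id: str,
    service_account_id: Optional[str] = None,
    workspace_id: Optional[str] = None,
    base_url: str = "https://api.anthropic.com",  # assumed base URL
) -> urllib.request.Request:
    """Build (but do not send) the POST /v1/oauth/token request."""
    body = {
        "grant_type": JWT_BEARER_GRANT,
        "assertion": assertion,
        "federation_rule_id": federation_rule_id,
        "organization_id": organization_id,
    }
    # Leave optional fields out of the body entirely when they are not given.
    if service_account_id is not None:
        body["service_account_id"] = service_account_id
    if workspace_id is not None:
        body["workspace_id"] = workspace_id

    return urllib.request.Request(
        f"{base_url}/v1/oauth/token",
        data=json.dumps(body).encode("utf-8"),
        # Assumption: no other headers are required.
        headers={"Content-Type": "application/json"},
        method="POST",
    )
```

Pass the result to `urllib.request.urlopen` to perform the exchange.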

## Token exchange response

`POST /v1/oauth/token` returns a standard OAuth 2.0 token response ([RFC 6749 §5.1](https://www.rfc-editor.org/rfc/rfc6749#section-5.1)):

| Field | Type | Description |
| ----- | ----- | ----- |
| `access_token` | string | The short-lived Anthropic token, prefixed `sk-ant-oat01-...`. Pass it as `Authorization: Bearer <token>`. |
| `token_type` | string | Always `Bearer`. |
| `expires_in` | integer | Seconds until the token expires. |
| `scope` | string | The OAuth scope granted by the matched rule. |
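
Because `expires_in` is relative, a client that caches the token needs to convert it to an absolute time on receipt. The following is a minimal sketch of that conversion. `MintedToken`, `parse_token_response`, and the 60-second refresh margin are illustrative assumptions, not the SDK’s refresh policy.

```python
import time
from dataclasses import dataclass
from typing import Optional


@dataclass(frozen=True)
class MintedToken:  # hypothetical type
    access_token: str
    scope: str
    expires_at: float  # Unix time in seconds

    def auth_header(self) -> dict:
        """Header to send on Claude API requests."""
        return {"Authorization": f"Bearer {self.access_token}"}

    def needs_refresh(self, now: float, margin: float = 60.0) -> bool:
        """True once `now` is within `margin` seconds of expiry (assumed margin)."""
        return now >= self.expires_at - margin


def parse_token_response(payload: dict, received_at: Optional[float] = None) -> MintedToken:
    """Convert the relative expires_in into an absolute expiry time."""
    if received_at is None:
        received_at = time.time()
    return MintedToken(
        access_token=payload["access_token"],
        scope=payload["scope"],
        expires_at=received_at + payload["expires_in"],
    )
```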

## Environment variables

The SDK reads these variables to perform a federated token exchange with no constructor arguments.

| Variable | Required | Description |
| ----- | ----- | ----- |
| `ANTHROPIC_FEDERATION_RULE_ID` | Yes | Tagged ID (`fdrl_...`) of the federation rule to evaluate. |
| `ANTHROPIC_ORGANIZATION_ID` | Yes | UUID of your Anthropic organization. Find it on the [Organization](https://platform.claude.com/settings/organization) page in the Claude Console. |
| `ANTHROPIC_IDENTITY_TOKEN_FILE` | One of `_TOKEN_FILE` or `_TOKEN` | Filesystem path to the JWT issued by your identity provider (IdP). The SDK rereads this file on every exchange so that projected tokens that rotate on disk are always current. Example: `/var/run/secrets/anthropic.com/token`. |
| `ANTHROPIC_IDENTITY_TOKEN` | One of `_TOKEN_FILE` or `_TOKEN` | The literal JWT as a string. Use when your platform injects the token as an environment variable rather than a file. Example: `eyJhbGciOiJSUzI1NiIs...`. |
| `ANTHROPIC_SERVICE_ACCOUNT_ID` | No | Tagged ID (`svac_...`) of the rule’s target service account. The rule, not this variable, determines which account the token acts as. If you set the variable, it must be that account’s ID. |
| `ANTHROPIC_WORKSPACE_ID` | Conditional | Tagged ID (`wrkspc_...`) of the workspace to scope the minted token to. Required when the federation rule is enabled for all workspaces or for more than one. Optional when the rule is bound to a single workspace. |
| `ANTHROPIC_PROFILE` | No | Name of a [configuration profile](https://platform.claude.com/docs/en/manage-claude/wif-reference#profile-configuration-file) to load. Takes precedence over the federation environment variables in this table. Example: `staging-profile`. |

The direct environment-variable federation path activates only when `ANTHROPIC_FEDERATION_RULE_ID`, `ANTHROPIC_ORGANIZATION_ID`, and one of `ANTHROPIC_IDENTITY_TOKEN_FILE` or `ANTHROPIC_IDENTITY_TOKEN` are all set. The SDK also reads `ANTHROPIC_WORKSPACE_ID`, but this path activates with or without it.
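
A startup check can report which part of this activation condition is unmet before the first request. This is a minimal sketch with a hypothetical helper, `missing_federation_vars`. It assumes that an empty value should be reported as missing, which may be stricter than the SDK’s own check.

```python
import os
from typing import List, Mapping


def missing_federation_vars(env: Mapping[str, str]) -> List[str]:
    """Return the unmet requirements for the direct federation path (hypothetical helper)."""
    # Assumption: an empty string counts as missing.
    missing = [
        name
        for name in ("ANTHROPIC_FEDERATION_RULE_ID", "ANTHROPIC_ORGANIZATION_ID")
        if not env.get(name)
    ]
    # Either token variable satisfies the third requirement.
    if not (env.get("ANTHROPIC_IDENTITY_TOKEN_FILE") or env.get("ANTHROPIC_IDENTITY_TOKEN")):
        missing.append("ANTHROPIC_IDENTITY_TOKEN[_FILE]")
    # ANTHROPIC_WORKSPACE_ID is not checked: it does not affect activation.
    return missing


if __name__ == "__main__":
    print(missing_federation_vars(os.environ) or "federation variables are set")
```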

The exchange scopes the minted token to the workspace that `ANTHROPIC_WORKSPACE_ID` names, so switching workspaces requires a new exchange. Without a profile, the `ant` CLI does not pass this variable into the exchange. With the `ant` CLI, set `workspace_id` in a federation profile and set `ANTHROPIC_PROFILE` to its name. `ANTHROPIC_WORKSPACE_ID` also accepts the literal `default` for the Default Workspace, but that form is deprecated. Use the workspace’s `wrkspc_...` ID.

<Warning>
  A variable that is set to an empty string can still win its slot in the credential precedence chain, so authentication fails with an empty credential instead of moving to the next source. Unset unused credential variables rather than blanking them.
</Warning>

### Credential precedence

The SDK resolves credentials in this order. The first source that yields a credential wins.

| Order | Source | Notes |
| ----- | ----- | ----- |
| 1 | Constructor argument (API key, access token, or credentials) | Always overrides everything else. |
| 2 | `ANTHROPIC_API_KEY` or `ANTHROPIC_AUTH_TOKEN` | Overrides federation entirely. Unset these when migrating from API keys. |
| 3 | `ANTHROPIC_PROFILE` | Loads `<config_dir>/configs/<name>.json`. If the named profile is missing, the SDK reports an error instead of trying the next source. |
| 4 | Federation environment variables | `ANTHROPIC_FEDERATION_RULE_ID` + `ANTHROPIC_ORGANIZATION_ID` + `ANTHROPIC_IDENTITY_TOKEN[_FILE]`. |
| 5 | Active profile | Resolved from `<config_dir>/active_config`, falling back to a profile named `default`. |
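
The order in the table can be sketched as a first-match chain, which is useful for predicting which source a given environment selects. `credential_source` and its return labels are hypothetical, and this is not the SDK’s implementation. The sketch assumes the worst case for empty values: a variable that is present at all occupies its slot.

```python
from pathlib import Path
from typing import Mapping


def credential_source(  # hypothetical helper; return labels are illustrative
    env: Mapping[str, str], config_dir: Path, constructor_credential: bool = False
) -> str:
    # 1. Constructor argument.
    if constructor_credential:
        return "constructor"
    # 2. Static credentials. Assumption: presence wins, even if the value is "".
    for name in ("ANTHROPIC_API_KEY", "ANTHROPIC_AUTH_TOKEN"):
        if name in env:
            return name
    # 3. Named profile. A missing file is an error, not a fall-through.
    if "ANTHROPIC_PROFILE" in env:
        profile = env["ANTHROPIC_PROFILE"]
        path = config_dir / "configs" / f"{profile}.json"
        if not path.is_file():
            raise FileNotFoundError(f"profile not found: {path}")
        return f"profile:{profile}"
    # 4. Federation environment variables.
    has_token = "ANTHROPIC_IDENTITY_TOKEN_FILE" in env or "ANTHROPIC_IDENTITY_TOKEN" in env
    if has_token and "ANTHROPIC_FEDERATION_RULE_ID" in env and "ANTHROPIC_ORGANIZATION_ID" in env:
        return "federation-env"
    # 5. Active profile.
    return "active-profile"
```

Under these assumptions, an environment with complete federation variables and a leftover `ANTHROPIC_API_KEY` resolves to the API key at step 2 and never federates.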

The `ant` CLI adds one more source: the project, workspace ID, and location settings for [Claude Models on Google Cloud (Anthropic managed)](https://platform.claude.com/docs/en/build-with-claude/claude-models-on-google-cloud/anthropic-managed#authentication). These settings rank after the federation environment variables and before the active profile. Set them with the `--google-cloud-*` flags or the `ANTHROPIC_GOOGLE_CLOUD_*` variables. Setting any one of them activates this source, and the CLI then gets its credential from Google Application Default Credentials.

When a profile is loaded, environment variables fill any fields the profile omits but never override fields the profile sets explicitly. For example, `ANTHROPIC_WORKSPACE_ID` fills `workspace_id` only when the loaded profile does not set it.
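
This fill-but-never-override rule can be sketched as a merge in which profile values win. `fill_from_env` is a hypothetical helper. The `workspace_id` mapping comes from this page.

```python
from typing import Mapping

ENV_FOR_FIELD = {
    "workspace_id": "ANTHROPIC_WORKSPACE_ID",
}


def fill_from_env(profile: dict, env: Mapping[str, str]) -> dict:
    """Return a copy of the profile with omitted fields filled from env (hypothetical helper)."""
    merged = dict(profile)
    for field, variable in ENV_FOR_FIELD.items():
        if variable in env:
            # setdefault writes only when the profile omits the field.
            merged.setdefault(field, env[variable])
    return merged
```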

The `ant` CLI’s `--profile` flag doesn’t follow the order in the table. With the [latest version of `ant`](https://platform.claude.com/docs/en/cli-sdks-libraries/cli/quickstart#installation), API requests that use a profile passed with `--profile` ignore `ANTHROPIC_API_KEY`, `ANTHROPIC_AUTH_TOKEN`, and `ANTHROPIC_BASE_URL`. For details, see [Switch between workspaces](https://platform.claude.com/docs/en/cli-sdks-libraries/cli/authentication#switch-between-workspaces) in CLI authentication options.

## Profile configuration file

A profile is a named configuration file that the SDK and the `ant` CLI both read. Profiles let you ship federation parameters with your container image or switch between environments without changing code.

### Configuration directory

The SDK locates the configuration directory in this order:

1. `$ANTHROPIC_CONFIG_DIR`, if set.
2. `~/.config/anthropic` on Linux and macOS.
3. `%APPDATA%\Anthropic` on Windows.

### Active profile

The active profile name resolves in this order:

1. `$ANTHROPIC_PROFILE`, if set.
2. The contents of the one-line file `<config_dir>/active_config`. `ant profile activate <name>` writes this file. `ant auth login` also writes it when the command names a profile or when the file doesn’t exist yet.
3. The literal name `default`.

Claude Code and the Claude Agent SDK honor this same resolution order, so a federation profile configured here also authenticates those tools without additional setup.
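
Combining the directory and profile lookups gives the path of the config file that gets loaded. The following minimal sketch uses hypothetical helper names.

```python
import sys
from pathlib import Path
from typing import Mapping


def config_dir(env: Mapping[str, str], platform: str = sys.platform) -> Path:
    """Locate the configuration directory (hypothetical helper)."""
    if "ANTHROPIC_CONFIG_DIR" in env:
        return Path(env["ANTHROPIC_CONFIG_DIR"])
    if platform == "win32":
        return Path(env["APPDATA"]) / "Anthropic"
    return Path.home() / ".config" / "anthropic"


def active_profile(env: Mapping[str, str], directory: Path) -> str:
    """Resolve the active profile name (hypothetical helper)."""
    if "ANTHROPIC_PROFILE" in env:
        return env["ANTHROPIC_PROFILE"]
    marker = directory / "active_config"
    if marker.is_file():
        # Drop the trailing newline of the one-line file.
        return marker.read_text(encoding="utf-8").strip()
    return "default"


def active_config_path(env: Mapping[str, str]) -> Path:
    """Path of the non-secret config file for the active profile."""
    directory = config_dir(env)
    return directory / "configs" / f"{active_profile(env, directory)}.json"
```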

### File layout

| Path | Contents | Sensitivity |
| ----- | ----- | ----- |
| `<config_dir>/configs/<profile>.json` | `version`, the `authentication` block, `organization_id`, `workspace_id`, and `base_url`. | Non-secret. Safe to commit or build into an image. |
| `<config_dir>/credentials/<profile>.json` | `version`, the cached `access_token`, `expires_at`, and (for interactive sign-in) `refresh_token`. | Secret. The SDK writes this file with mode `0600`. |

Both the config file and the credentials file carry a top-level string `version` field in `major.minor` format, such as `"1.0"`. The SDK writes this field automatically. If you omit it when authoring a config by hand, the SDK treats the file as the current version.

### Federation profile example

```json configs/production.json
{
  "version": "1.0",
  "authentication": {
    "type": "oidc_federation",
    "federation_rule_id": "fdrl_...",
    "service_account_id": "svac_...",
    "identity_token": {
      "source": "file",
      "path": "/var/run/secrets/anthropic.com/token"
    }
  },
  "organization_id": "00000000-0000-0000-0000-000000000000",
  "workspace_id": "wrkspc_...",
  "base_url": "https://api.anthropic.com"
}
```

If you omit `authentication.identity_token`, the SDK falls back to `ANTHROPIC_IDENTITY_TOKEN_FILE` or `ANTHROPIC_IDENTITY_TOKEN` from the environment.
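
The fallback can be sketched as follows. `read_identity_token` is a hypothetical helper that handles only the `file` source shown in the example profile. For the fallback, it expects one of `ANTHROPIC_IDENTITY_TOKEN_FILE` or `ANTHROPIC_IDENTITY_TOKEN` to be set.

```python
from pathlib import Path
from typing import Mapping


def read_identity_token(profile: dict, env: Mapping[str, str]) -> str:
    """Return the JWT to exchange. Call once per exchange so rotated files are reread."""
    source = profile.get("authentication", {}).get("identity_token")
    if source is not None:
        if source.get("source") != "file":
            raise ValueError("this sketch handles only the file source")
        return Path(source["path"]).read_text(encoding="utf-8").strip()

    # The profile omits identity_token, so fall back to the environment.
    # Set one of the two variables.
    if env.get("ANTHROPIC_IDENTITY_TOKEN_FILE"):
        path = Path(env["ANTHROPIC_IDENTITY_TOKEN_FILE"])
        return path.read_text(encoding="utf-8").strip()
    if env.get("ANTHROPIC_IDENTITY_TOKEN"):
        return env["ANTHROPIC_IDENTITY_TOKEN"]
    raise LookupError("no identity token in the profile or the environment")
```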

## OAuth scopes

The `oauth_scope` you set on a federation rule determines which Claude API endpoints the minted access token can call.

| Scope | Grants access to |
| ----- | ----- |
| `workspace:developer` | All non-administrative Claude API endpoints in the rule’s workspace: [Messages](https://platform.claude.com/docs/en/api/messages) (including streaming and token counting), [Models](https://platform.claude.com/docs/en/api/models/list), [Managed Agents](https://platform.claude.com/docs/en/managed-agents/overview) and their sessions, [Files](https://platform.claude.com/docs/en/build-with-claude/files), and [Skills](https://platform.claude.com/docs/en/build-with-claude/skills-guide). This matches the access a workspace API key in the same workspace has. |
| `workspace:inference` | The inference endpoints in the rule’s workspace: [Messages](https://platform.claude.com/docs/en/api/messages) (including streaming and token counting), [Models](https://platform.claude.com/docs/en/api/models/list), and the [OpenAI-compatible chat endpoint](https://platform.claude.com/docs/en/cli-sdks-libraries/libraries/openai-sdk). Use this for workloads that only need to call Claude and never need to manage Files, Skills, or other resources. |
| `workspace:manage_tunnels` | The [MCP tunnels API](https://platform.claude.com/docs/en/agents-and-tools/mcp-tunnels/reference#tunnels-api): create, list, and get tunnels, register and archive CA certificates, reveal and rotate the tunnel token, and archive tunnels. When you create a rule from the Console’s create-tunnel dialog, the rule’s scope is locked to this value. |
| `org:admin` | Full access to the [Admin API](https://platform.claude.com/docs/en/manage-claude/admin-api) (such as organization members, invites, workspaces, and API keys). An `org:admin` access token can only create or modify rules scoped to `workspace:developer` or `workspace:inference`. It cannot update an issuer that backs a rule with any other scope. See [Permissions and constraints](https://platform.claude.com/docs/en/manage-claude/wif-admin-api#permissions-and-constraints). |
| `flagged_messages:read` | The Safety Cases API [endpoint that reads a flagged message](https://platform.claude.com/docs/en/manage-claude/enterprise-frontier-safeguards/safety-cases-api#read-a-message) from any workspace in the organization. |

A request to an endpoint outside the token’s scope returns HTTP 403.

### Permission boundaries

A federation rule’s `oauth_scope` is a ceiling: the minted token can never exceed it. The target service account’s `organization_role` (`developer` or `admin`) determines which scopes a rule can grant. A rule that grants `org:admin` must target a service account with `organization_role=admin`. Effective permissions are the intersection of the rule’s scope and the service account’s role.

| Rule `oauth_scope` | Service account `organization_role` | Effective permissions |
| ----- | ----- | ----- |
| `workspace:developer` | `admin` | Claude API access in the rule’s workspace only. The scope caps the token below the role. |
| `org:admin` | `admin` | Full Admin API access (such as organization members, invites, workspaces, and API keys), with a few exceptions listed in [Permissions and constraints](https://platform.claude.com/docs/en/manage-claude/wif-admin-api#permissions-and-constraints). |

A rule with `flagged_messages:read` has these requirements:

* Its service account needs the `admin` organization role.
* An organization admin must create it in the Claude Console.
* Only an organization admin can edit it or change its issuer’s signing keys.
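
If you manage rules from configuration files, a lint step can catch a scope and role mismatch before you submit the rule. This minimal sketch uses a hypothetical helper, `role_allows_scope`. It encodes only the role requirements stated on this page.

```python
# Scopes that require organization_role=admin on the target service account.
ADMIN_ONLY_SCOPES = {"org:admin", "flagged_messages:read"}
KNOWN_ROLES = {"developer", "admin"}


def role_allows_scope(oauth_scope: str, organization_role: str) -> bool:
    """Check the scope and role pairing of a rule (hypothetical helper)."""
    if organization_role not in KNOWN_ROLES:
        raise ValueError(f"unknown organization_role: {organization_role}")
    if oauth_scope in ADMIN_ONLY_SCOPES:
        return organization_role == "admin"
    # This page states no role requirement for the other scopes.
    return True
```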

## Validation rules

Anthropic enforces these constraints when you create or update issuers and rules, and when it verifies an incoming JWT at exchange time.

For complete parameter details and response schemas, see the [Service accounts API reference](https://platform.claude.com/docs/en/api/organization/service_accounts), [Federation issuers API reference](https://platform.claude.com/docs/en/api/organization/federation/issuers), and [Federation rules API reference](https://platform.claude.com/docs/en/api/organization/federation/rules).

### Resource fields

| Field | Constraint |
| ----- | ----- |
| Issuer, rule, and service account `name` | Must match `^[a-z0-9-]+$`, length 1 to 255 characters. |
| `workspace_id` | Required on create unless `applies_to_all_workspaces` is true. The workspace (`wrkspc_...`) whose quota, billing, and rate limits apply to tokens minted under this rule. Must be a workspace in the same organization, and the target service account must be a member of that workspace. |
| `applies_to_all_workspaces` | Boolean. Set `true` to enable the rule in every workspace in the organization instead of naming one. Either this or `workspace_id` is required on create. |
| `token_lifetime_seconds` | Integer between `60` and `86400` (1 minute to 24 hours). Default `3600`. Anthropic rejects values outside this range at request time. See [Token lifetime and refresh](https://platform.claude.com/docs/en/manage-claude/workload-identity-federation#token-lifetime-and-refresh). |
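
The local constraints in this table can be checked before you call the API. The following minimal sketch uses a hypothetical helper, `rule_field_errors`, with illustrative messages. It cannot check organization or workspace membership, which only the server knows.

```python
import re
from typing import List

# fullmatch anchors both ends and, unlike `$`, rejects a trailing newline.
NAME_PATTERN = re.compile(r"[a-z0-9-]{1,255}")


def rule_field_errors(rule: dict) -> List[str]:
    """Return problems with a rule-create payload (hypothetical helper)."""
    errors = []
    if not NAME_PATTERN.fullmatch(rule.get("name", "")):
        errors.append("name: 1 to 255 characters from a-z, 0-9, and -")
    if not rule.get("applies_to_all_workspaces") and not rule.get("workspace_id"):
        errors.append("workspace_id: required unless applies_to_all_workspaces is true")
    lifetime = rule.get("token_lifetime_seconds", 3600)  # documented default
    # type() is used because bool is a subclass of int in Python.
    if type(lifetime) is not int or not 60 <= lifetime <= 86400:
        errors.append("token_lifetime_seconds: integer from 60 to 86400")
    return errors
```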

### URL fields

Anthropic validates the `issuer_url`, `jwks.discovery_base`, and `jwks.url` fields:

| Constraint | Detail |
| ----- | ----- |
| Scheme | Must be `https`. |
| Port | Must be `443` (explicit or default). |
| Host | Must be a public DNS hostname for your OIDC provider. Must resolve to public IP addresses. Anthropic does not accept IP literals. |

URL validation failures return `400 invalid_request_error` with the field name as a prefix on the error message (for example, `issuer_url: url must use https scheme`).

<Note>
  URL constraints apply only to URLs that Anthropic connects to. Anthropic never fetches the `issuer_url` in `explicit_url` and `inline` JSON Web Key Set (JWKS) modes, or in `discovery` mode when `jwks.discovery_base` is set. It only compares that URL against the JWT `iss` claim as a string, so the URL may reference an internal hostname or non-standard port.
</Note>
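
Together, the table and the note describe two steps: find the URL that Anthropic connects to, then apply the constraints to that URL only. The following is a minimal sketch with hypothetical helper names. Only the scheme message comes from this page. The sketch does not resolve DNS, so it cannot confirm that the host maps to public IP addresses.

```python
import ipaddress
from typing import Dict, List
from urllib.parse import urlsplit


def fetched_urls(issuer: dict) -> Dict[str, str]:
    """Map field name to URL for the configured URL that Anthropic connects to."""
    jwks = issuer.get("jwks") or {}
    mode = jwks.get("type", "discovery")  # discovery is the default mode
    if mode == "inline":
        return {}
    if mode == "explicit_url":
        return {"jwks.url": jwks["url"]}
    if jwks.get("discovery_base"):
        return {"jwks.discovery_base": jwks["discovery_base"]}
    return {"issuer_url": issuer["issuer_url"]}


def is_ip_literal(host: str) -> bool:
    try:
        ipaddress.ip_address(host)
    except ValueError:
        return False
    return True


def url_errors(issuer: dict) -> List[str]:
    """Check scheme, port, and host form (hypothetical helper, no DNS lookup)."""
    errors = []
    for field, url in fetched_urls(issuer).items():
        parts = urlsplit(url)
        if parts.scheme != "https":
            errors.append(f"{field}: url must use https scheme")
        if parts.port not in (None, 443):  # None means no explicit port
            errors.append(f"{field}: port must be 443")  # illustrative message
        if not parts.hostname or is_ip_literal(parts.hostname):
            errors.append(f"{field}: host must be a DNS name")  # illustrative message
    return errors
```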

### JWT verification

| Constraint | Detail |
| ----- | ----- |
| Maximum size | The `assertion` JWT must be at most 16 KiB. |
| Signing algorithm | Anthropic accepts only asymmetric algorithms (RSA and ECDSA families: ES256, ES384, ES512, RS256, RS384, RS512, PS256, PS384, PS512). It rejects HMAC (`HS256`, `HS384`, `HS512`) and `none`. |
| Key ID | The JWT header must carry a `kid` that matches a key in the issuer’s JWKS. Anthropic rejects tokens without `kid`. |
| Required claims | `sub` must be present. `iat` must be present and not in the future. `exp` must be present and in the future. |
| Single use | An assertion that carries a `jti` claim can be exchanged only once for each issuer. Anthropic rejects a repeat exchange with the same `jti` as a replay. The issuer’s `check_jti` field (enabled by default) controls this check. Assertions without a `jti` claim are not subject to it. See the [Federation issuers API reference](https://platform.claude.com/docs/en/api/organization/federation/issuers). |
| Maximum lifetime | The token’s lifetime (`exp` minus `iat`) must not exceed the issuer’s configured maximum (1 hour by default, configurable for each issuer in the Claude Console). |
| Clock skew | Anthropic applies a 30-second leeway to `exp`, `nbf`, and `iat`. |
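
Most of these constraints can be checked offline against a token before you send it. The following minimal sketch uses a hypothetical helper, `preflight`. It does not verify the signature, look up `kid` in the JWKS, or track `jti` reuse.

```python
import base64
import json
from typing import List

MAX_BYTES = 16 * 1024
LEEWAY = 30  # seconds, applied to exp, nbf, and iat
ALLOWED_ALGS = {f"{family}{bits}" for family in ("ES", "RS", "PS") for bits in (256, 384, 512)}


def decode_segment(segment: str) -> dict:
    # JWT segments are base64url without padding, so restore it first.
    padded = segment + "=" * (-len(segment) % 4)
    return json.loads(base64.urlsafe_b64decode(padded))


def preflight(token: str, now: int, max_lifetime: int = 3600) -> List[str]:
    """List likely rejection reasons (hypothetical helper; no signature check)."""
    problems = []
    if len(token.encode("utf-8")) > MAX_BYTES:
        problems.append("larger than 16 KiB")

    header_b64, payload_b64, _signature = token.split(".")
    header, claims = decode_segment(header_b64), decode_segment(payload_b64)
    if header.get("alg") not in ALLOWED_ALGS:
        problems.append("alg not accepted")
    if "kid" not in header:
        problems.append("kid missing")

    missing = [name for name in ("sub", "iat", "exp") if name not in claims]
    if missing:
        return problems + [f"missing claims: {', '.join(missing)}"]

    if claims["iat"] > now + LEEWAY:
        problems.append("iat in the future")
    if claims["exp"] < now - LEEWAY:
        problems.append("expired")
    if claims.get("nbf", now) > now + LEEWAY:
        problems.append("not yet valid")
    if claims["exp"] - claims["iat"] > max_lifetime:
        problems.append("lifetime exceeds issuer maximum")
    return problems
```

Set `max_lifetime` to the issuer’s configured maximum if you changed it from the 1-hour default.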

## Rule matching semantics

A federation rule’s `match` block determines whether Anthropic accepts an incoming JWT. The JWT must satisfy every populated matcher. Set at least one of `subject_prefix`, `claims`, or `condition`. Anthropic rejects a `match` block that contains only `audience` or no matchers at all. This guards against rules that would accept every token from an issuer.

| Matcher | Type | Semantics |
| ----- | ----- | ----- |
| `subject_prefix` | string | Exact match against the JWT `sub` claim. A trailing `*` makes it a prefix match (the `sub` value must start with the characters before the `*`). Case-sensitive. |
| `audience` | string | The JWT `aud` claim must contain this exact string. When `aud` is an array, any element matching exactly satisfies the check. |
| `claims` | map\<string, string> | Each key is a top-level claim name and each value is the required exact string value. For nested, numeric, boolean, or complex claims such as lists and maps, use `condition` with a Common Expression Language (CEL) expression instead. |
| `condition` | string (CEL) | A [CEL](https://cel.dev/) expression that must evaluate to `true`. |
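
The static matchers can be sketched as a conjunction, which helps when you test a `match` block against decoded claims. `rule_matches` is a hypothetical helper, not Anthropic’s evaluator. It does not evaluate CEL, and it does not check the expected audience that still applies when `audience` is omitted.

```python
def rule_matches(match: dict, claims: dict) -> bool:
    """Apply the static matchers to decoded claims (hypothetical helper)."""
    # A wildcard-only subject_prefix such as * does not count as a matcher.
    has_subject = bool((match.get("subject_prefix") or "").strip("*"))
    if not (has_subject or match.get("claims") or match.get("condition")):
        raise ValueError("set at least one of subject_prefix, claims, or condition")
    if match.get("condition"):
        raise NotImplementedError("CEL conditions are out of scope for this sketch")

    pattern = match.get("subject_prefix")
    if pattern:
        sub = claims.get("sub", "")
        # A trailing * means prefix match; anything else is an exact match.
        ok = sub.startswith(pattern[:-1]) if pattern.endswith("*") else sub == pattern
        if not ok:
            return False

    audience = match.get("audience")
    if audience:
        aud = claims.get("aud", [])
        # Exact match against aud, or against any element if aud is an array.
        if audience not in ([aud] if isinstance(aud, str) else aud):
            return False

    # Expected values are strings, so numeric or boolean claims never compare equal.
    return all(claims.get(k) == v for k, v in match.get("claims", {}).items())
```

Note that `subject_prefix` without a trailing `*` is an exact match despite its name.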

### CEL evaluation environment

The `condition` expression has access to a single variable:

| Variable | Type | Contents |
| ----- | ----- | ----- |
| `claims` | map | The full decoded JWT claim set. Nested objects are accessible as nested maps. |

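For example, this condition accepts a token only when `sub` starts with `repo:acme-corp/` and the `ref` claim is `refs/heads/main` or `refs/heads/release`: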

```text wrap
claims.sub.startsWith("repo:acme-corp/") && claims.ref in ["refs/heads/main", "refs/heads/release"]
```

<Warning>
  CEL conditions are security boundaries. An expression that evaluates to `true` for more inputs than intended grants broader access than intended. Prefer the static matchers when they express your constraint.
</Warning>
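
A single character can widen a condition. The following sketch restates the example condition in Python, as a stand-in for a CEL evaluator, and compares it with a variant that drops the trailing `/` from the prefix. The function names and the claim values are hypothetical.

```python
ALLOWED_REFS = ["refs/heads/main", "refs/heads/release"]


def intended(claims: dict) -> bool:
    # Same logic as the example CEL condition.
    return claims["sub"].startswith("repo:acme-corp/") and claims["ref"] in ALLOWED_REFS


def too_broad(claims: dict) -> bool:
    # Without the "/", any owner name that starts with "acme-corp" passes.
    return claims["sub"].startswith("repo:acme-corp") and claims["ref"] in ALLOWED_REFS


# Hypothetical claims from a different owner with a similar name.
lookalike = {"sub": "repo:acme-corp-fork/app", "ref": "refs/heads/main"}

print(intended(lookalike))   # False
print(too_broad(lookalike))  # True
```

Test each condition with claims that should be rejected, not only with claims that should pass.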

## Errors

### Token exchange errors

`POST /v1/oauth/token` returns errors in the standard [API error shape](https://platform.claude.com/docs/en/api/errors). The SDK reports an exchange failure as `WorkloadIdentityError` (Ruby: `Anthropic::Credentials::WorkloadIdentityError`; Go: `error`; Java: `UnexpectedStatusCodeException`; C#: `WorkloadIdentityException`; PHP: `OAuthException`). The error exposes the HTTP status and the error details from the response body. Except in C# and PHP, the SDK also exposes the request ID on the error, in the exception’s response headers, or in the error’s message, depending on the language.

| Status | Error | Cause | Resolution |
| ----- | ----- | ----- | ----- |
| 400 | `invalid_request_error` | `federation_rule_id` is malformed or a required request field is missing. | Check the `fdrl_` ID and that the request body includes all required fields. |
| 400 | `invalid_request_error` | `workspace_id` is present but is not a well-formed `wrkspc_...` ID or the literal `default`. | Fix the `workspace_id` value. The response message names the expected format. |
| 401 | `authentication_error` | The JWT `iss` claim does not equal the registered `issuer_url` exactly. | Compare byte-for-byte, including trailing slashes and scheme: `jq -rR 'split(".")[1] \| gsub("-";"+") \| gsub("_";"/") \| @base64d \| fromjson \| .iss' <<< "$JWT"`. |
| 401 | `authentication_error` | JWKS fetch failed, JWKS is stale, or the JWT was signed with a key not in the JWKS. | For `inline` mode, update the issuer with the rotated keys. For `discovery` and `explicit_url`, confirm the JWKS endpoint is reachable on port 443. If the issuer recently rotated its signing key, see [Key rotation and caching](https://platform.claude.com/docs/en/manage-claude/wif-reference#key-rotation-and-caching). |
| 401 | `authentication_error` | The JWT `exp` claim is in the past (beyond the 30-second skew window). | Confirm your identity provider is projecting a fresh token and the SDK is rereading the token file. |
| 401 | `authentication_error` | The JWT was verified but its claims do not satisfy the rule’s `match` block. | Decode the JWT and compare each claim against the rule. `subject_prefix` is case-sensitive. `audience` requires an exact element match. |
| 401 | `authentication_error` | The `federation_rule_id` does not exist or is archived, or the JWT is not authorized for it (one error covers these cases to prevent enumeration). | Confirm the rule ID in the Claude Console and that the rule has not been archived. |
| 401 | `authentication_error` | The federation rule is enabled for all workspaces or for more than one, and the request omits `workspace_id`. The authentication history entry shows the reason `workspace_id_required`. | Set `ANTHROPIC_WORKSPACE_ID` (or the `workspace_id` body field on a raw request) to the `wrkspc_...` ID you want the token scoped to. With the `ant` CLI, set `workspace_id` in a federation profile and set `ANTHROPIC_PROFILE` to its name. See [Token exchange request](https://platform.claude.com/docs/en/manage-claude/wif-reference#token-exchange-request). |

Every assertion denial returns the same opaque `401` `authentication_error` with the fixed message `Authentication failed`, regardless of which check failed. A distinguishable error would let a caller probe rule configuration.

The [authentication history](https://platform.claude.com/keys/workload-identity?tab=history) in the Claude Console records the deny reason on the attempt’s entry. For example, it shows `match_subject_prefix` when the `sub` claim fails the rule’s `subject_prefix`, or `workspace_id_required` when the rule spans multiple workspaces and the request names none.

Requests rejected before the rule’s organization is confirmed (the `400 invalid_request_error` family in the previous table) leave no history entry. Their response messages name the problem directly. A `401` with no matching history entry usually means that Anthropic did not recognize the `federation_rule_id`.
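
For a client that makes raw requests, this means a `400` message is worth logging verbatim, while a `401` should point the operator to the authentication history. The following minimal sketch uses a hypothetical helper, `describe_exchange_error`, and assumes that the error body nests `type` and `message` under an `error` key.

```python
HISTORY_URL = "https://platform.claude.com/keys/workload-identity?tab=history"


def describe_exchange_error(status: int, body: dict) -> str:
    """Turn a failed exchange into an operator-facing log line (hypothetical helper)."""
    # Assumption: {"error": {"type": "...", "message": "..."}} body shape.
    error = body.get("error", {})
    kind = error.get("type", "unknown")
    if status == 400:
        # The response message names the problem directly.
        return f"{kind}: fix the request: {error.get('message', '')}"
    if status == 401:
        # The message is always the same, so the reason is only in the history.
        return f"{kind}: find the deny reason at {HISTORY_URL}"
    return f"{kind}: unexpected HTTP {status}"
```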

### Common SDK-side failures

| Symptom | Cause | Resolution |
| ----- | ----- | ----- |
| SDK reports missing credentials instead of exchanging | One of `ANTHROPIC_FEDERATION_RULE_ID`, `ANTHROPIC_ORGANIZATION_ID`, or `ANTHROPIC_IDENTITY_TOKEN[_FILE]` is unset and no profile is active. | Set all three variables, or configure a profile. |
| SDK authenticates with an API key instead of federating | `ANTHROPIC_API_KEY` or `ANTHROPIC_AUTH_TOKEN` is set and wins precedence. | Unset the key or token variable. |
| File-not-found error on first request | The path in `ANTHROPIC_IDENTITY_TOKEN_FILE` does not exist. The SDK opens the file lazily at exchange time. | Confirm the projected-token volume is mounted and the path matches. |
| Token exchange succeeds but a Claude API request returns 403 | The minted token’s scope does not grant access to that endpoint. | Check the rule’s `oauth_scope` against [OAuth scopes](https://platform.claude.com/docs/en/manage-claude/wif-reference#oauth-scopes). |
| Authentication fails with empty credential | A credential environment variable is exported but set to an empty string. Empty values can win their precedence slot. | Unset the variable with `unset VAR` rather than `VAR=""`. |

## Troubleshoot a failed exchange

A `401` `authentication_error` response is intentionally opaque, and its message is always `Authentication failed`. The deny reason appears in the authentication history, not in the response.

<Tip>
  Start with the [authentication history page](https://platform.claude.com/keys/workload-identity?tab=history) in the Claude Console. Recent exchange attempts show the issuer and rule that Anthropic evaluated, the JWT claims that it inspected, and which validation step failed. This information usually makes the following checks unnecessary.
</Tip>

One common opaque failure is a replayed assertion. An assertion that carries a `jti` claim can be [exchanged only once](https://platform.claude.com/docs/en/manage-claude/wif-reference#jwt-verification). A workload that resends the same JWT (a retry loop, or a refresh that rereads an unrotated token) fails on the second exchange. The authentication history page shows these attempts with the reason `jti_reused`. To fix this, mint a fresh assertion for each exchange.
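
A client-side guard can keep a retry loop from resending a used assertion. The following minimal sketch uses a hypothetical class, `FreshAssertionSource`, that wraps any function returning the current JWT. The polling count and delay are assumptions, and the guard remembers only what this process has sent.

```python
import base64
import json
import time
from typing import Callable


class FreshAssertionSource:  # hypothetical class
    def __init__(self, read_token: Callable[[], str]) -> None:
        self._read_token = read_token
        self._used = set()  # (iss, jti) pairs; single use is tracked per issuer

    def next(self, attempts: int = 5, delay: float = 2.0) -> str:
        """Return an assertion whose jti this process has not sent yet."""
        for attempt in range(attempts):  # assumed polling policy
            if attempt:
                time.sleep(delay)  # give the platform time to rotate the token
            token = self._read_token()
            payload = token.split(".")[1]
            claims = json.loads(base64.urlsafe_b64decode(payload + "=" * (-len(payload) % 4)))
            if "jti" not in claims:
                return token  # the single-use check does not apply
            key = (claims.get("iss"), claims["jti"])
            if key not in self._used:
                # Mark before sending so a retry never resends this jti.
                self._used.add(key)
                return token
        raise RuntimeError("identity token has not rotated; mint a fresh assertion")
```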

If you need to debug from the JWT itself, work through these checks in order:

<Steps>
  <Step title="Decode the JWT">
    Decode the assertion you sent so you can compare each claim against your issuer and rule configuration:

    ```bash
    jq -rR 'split(".")[1] | gsub("-";"+") | gsub("_";"/") | @base64d | fromjson' <<< "$JWT"
    ```
  </Step>

  <Step title="Check iss matches the issuer">
    The decoded `iss` claim must equal the registered `issuer_url` byte for byte, including scheme, port, and any trailing slash. A mismatch on a single character fails verification.
  </Step>

  <Step title="Check aud matches the rule">
    If the rule sets `audience`, the decoded `aud` claim must contain that value as an exact match. When `aud` is an array, one element must match exactly.
  </Step>

  <Step title="Check sub and each claims entry">
    Compare `sub` against the rule’s `subject_prefix`. The comparison is case-sensitive. A trailing `*` makes it a prefix match, and anything else is exact. Compare every key in the rule’s `claims` map against the same-named top-level claim.
  </Step>

  <Step title="Check exp, nbf, and iat">
    `exp` must be in the future and `nbf`/`iat` must be in the past, within the 30-second skew window. If the workload host’s clock has drifted, Anthropic rejects an otherwise valid token.
  </Step>

  <Step title="Check JWKS reachability">
    * For `discovery` mode, fetch `<jwks.discovery_base or issuer_url>/.well-known/openid-configuration` over public HTTPS on port 443 and confirm `jwks_uri` resolves.
    * For `explicit_url`, fetch the JWKS URL directly.
    * For `inline`, confirm the issuer’s signing key has not rotated since you registered the keys.

    If the issuer rotated its signing key and immediately started signing with it, exchanges can fail for up to a minute while Anthropic’s JWKS cache refreshes. See [Key rotation and caching](https://platform.claude.com/docs/en/manage-claude/wif-reference#key-rotation-and-caching).
  </Step>
</Steps>
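
The `iss` and signing-key checks in these steps are easy to get wrong by eye. The following minimal sketch, with hypothetical helper names, reports the byte offset of an `iss` mismatch and checks whether the token’s `kid` appears in a JWKS document that you fetched or registered. It decodes the token without verifying the signature, so use it only for debugging.

```python
import base64
import json
from typing import Optional


def decode_part(token: str, index: int) -> dict:
    """Decode the header (index 0) or claims (index 1) without verification."""
    segment = token.split(".")[index]
    return json.loads(base64.urlsafe_b64decode(segment + "=" * (-len(segment) % 4)))


def first_difference(actual: str, expected: str) -> Optional[int]:
    """Byte offset of the first mismatch, or None when the strings are identical."""
    a, b = actual.encode("utf-8"), expected.encode("utf-8")
    for offset, (x, y) in enumerate(zip(a, b)):
        if x != y:
            return offset
    # No mismatch in the shared part: either equal, or one has extra bytes.
    return None if len(a) == len(b) else min(len(a), len(b))


def kid_is_published(token: str, jwks_document: dict) -> bool:
    """True when the token's kid matches a key in the JWKS document."""
    kid = decode_part(token, 0).get("kid")
    return kid is not None and any(key.get("kid") == kid for key in jwks_document["keys"])


# Hypothetical issuer URL: a stray trailing slash is a mismatch.
print(first_difference("https://idp.example.com/", "https://idp.example.com"))  # 23
```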

## JWKS source modes

When you register a federation issuer, the `jwks` field controls how Anthropic obtains the public keys used to verify JWT signatures from that issuer. Its `type` field selects the source mode:

| `jwks.type` | `jwks` shape | Behavior | Use when |
| ----- | ----- | ----- | ----- |
| `discovery` (default) | `{ "type": "discovery", "discovery_base": "https://..." }` (set the optional `discovery_base` when the discovery URL differs from `issuer_url`) | Anthropic fetches `<discovery_base or issuer_url>/.well-known/openid-configuration`, reads `jwks_uri` from the discovery document, and fetches the JWKS from there. | Your IdP serves a standard OIDC discovery document on the public internet. Most managed providers (EKS, GKE, Cloud Run, GitHub Actions, Entra ID) support this. |
| `explicit_url` | `{ "type": "explicit_url", "url": "https://..." }` | Anthropic fetches the JWKS directly from `url`. Anthropic uses the `issuer_url` only for string comparison against the JWT `iss` claim and never connects to it. | Your IdP does not serve a discovery document, or discovery is internal-only but the JWKS is publicly reachable. |
| `inline` | `{ "type": "inline", "keys": [...] }` | You supply the array of JWK objects inline (the `keys` array from the JWKS document, not the wrapper object). Anthropic makes no outbound request and uses the `issuer_url` only for `iss` comparison. | You run an air-gapped environment or a self-managed Kubernetes cluster with a cluster-internal issuer URL, or you want explicit control over key rotation. |

Each `type` takes its own companion fields, so those fields are mutually exclusive. Both `discovery` and `explicit_url` also accept an optional `ca_cert_pem` string for issuers that serve TLS from a private CA.
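
One constructor per mode keeps the companion fields from mixing. The following minimal sketch uses hypothetical helper names and assumes that `ca_cert_pem` sits inside the `jwks` object next to `type`.

```python
from typing import Optional


def discovery_jwks(discovery_base: Optional[str] = None, ca_cert_pem: Optional[str] = None) -> dict:
    jwks = {"type": "discovery"}
    if discovery_base is not None:  # only when it differs from issuer_url
        jwks["discovery_base"] = discovery_base
    if ca_cert_pem is not None:  # assumption: nested inside jwks
        jwks["ca_cert_pem"] = ca_cert_pem
    return jwks


def explicit_url_jwks(url: str, ca_cert_pem: Optional[str] = None) -> dict:
    jwks = {"type": "explicit_url", "url": url}
    if ca_cert_pem is not None:  # assumption: nested inside jwks
        jwks["ca_cert_pem"] = ca_cert_pem
    return jwks


def inline_jwks(jwks_document: dict) -> dict:
    # Send the keys array itself, not the {"keys": [...]} wrapper object.
    return {"type": "inline", "keys": jwks_document["keys"]}
```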

### Key rotation and caching

In `discovery` and `explicit_url` modes, Anthropic caches the fetched JWKS. After your identity provider publishes a new signing key, exchanges of tokens signed with it might fail with a signature error for up to 1 minute while the cache refreshes.

To avoid this window, publish a new signing key in the JWKS at least 15 minutes before your identity provider starts signing tokens with it. Keep the replaced key in the JWKS until the tokens it signed have expired. Managed identity providers typically do this on their own. If you operate your own issuer (such as a self-managed Kubernetes cluster, a SPIRE OIDC discovery provider, or an Okta custom authorization server with a configured rotation schedule), confirm that your rotation policy publishes new keys ahead of first use.
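
These two rules define an overlap window around the moment your issuer switches keys. The following minimal sketch computes that window with a hypothetical helper, `rotation_window`. It assumes that the old key stops signing at the switch time, and it adds the 30-second `exp` leeway as an extra margin.

```python
from datetime import datetime, timedelta, timezone
from typing import Tuple

PUBLISH_LEAD = timedelta(minutes=15)
EXP_LEEWAY = timedelta(seconds=30)  # assumption: added as a safety margin


def rotation_window(switch_at: datetime, token_lifetime: timedelta) -> Tuple[datetime, datetime]:
    """Return (publish new key by, remove old key after). Hypothetical helper."""
    publish_by = switch_at - PUBLISH_LEAD
    # The last token signed by the old key expires one lifetime after the switch.
    remove_after = switch_at + token_lifetime + EXP_LEEWAY
    return publish_by, remove_after


# Illustrative switch time with 1-hour identity tokens.
switch = datetime(2030, 1, 1, 12, 0, tzinfo=timezone.utc)
publish_by, remove_after = rotation_window(switch, timedelta(hours=1))
print(publish_by.time(), remove_after.time())  # 11:45:00 13:00:30
```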

<Warning>
  In `inline` mode there is no automatic key refresh. When your identity provider rotates its signing keys, you must update the issuer configuration with the new JWKS or all token exchanges fail signature verification.
</Warning>