---
title: Workload Identity Federation
url: https://platform.claude.com/docs/en/manage-claude/workload-identity-federation
description: Authenticate workloads to the Claude API with short-lived identity tokens from your own identity provider.
---

Workload Identity Federation (WIF) authenticates your workloads to the Claude API with short-lived OpenID Connect (OIDC) tokens. The tokens come from an [identity provider](https://platform.claude.com/docs/en/manage-claude/workload-identity-federation#identity-providers) (IdP) you already operate: AWS IAM, Google Cloud, or any standards-compliant OIDC issuer.

Your workload presents a signed JSON Web Token (JWT) from your identity provider. Anthropic validates it against trust rules you configure in the Claude Console and returns a short-lived Anthropic access token bound to a service account in your organization. There are no static secrets to mint, store in CI, rotate, or leak.

## Concepts

You configure three resources in the Claude Console before any workload can federate. Together they express “tokens signed by issuer X, with claims that look like Y, may act as service account Z.”

### Service accounts

A **service account** (`svac_...`) is a named, non-human identity inside your Anthropic organization. It is the principal that a [service account key](https://platform.claude.com/docs/en/manage-claude/api-keys#key-types) or a federated token acts as. Service accounts live at the organization level. Unlike a human user, a service account has no email, no password, and no Console login.

Every service account is a member of your organization’s default workspace. To let a service account act in any other workspace, add it as a member of that workspace. This membership requirement applies both to federated tokens and to service account keys scoped to the organization.

Each federated token is scoped to one workspace. If the federation rule is enabled for one workspace, the token is scoped to that workspace. If the rule is enabled for all workspaces or for more than one, the exchange request must set `workspace_id` to one of them. Otherwise, the exchange fails. It also fails if the service account isn’t a member of the token’s workspace. A federated token follows its workspace’s rate limits and usage attribution, the same as an API key.
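The following sketch models these workspace rules so you can predict whether an exchange will succeed. It is an illustration, not Anthropic’s implementation. The `resolve_workspace` function and the workspace IDs are hypothetical.

```python
from typing import Optional


def resolve_workspace(
    rule_workspaces: Optional[set[str]],
    memberships: set[str],
    workspace_id: Optional[str] = None,
) -> str:
    """Hypothetical model. rule_workspaces=None means "all workspaces"."""
    single = rule_workspaces is not None and len(rule_workspaces) == 1
    if single and workspace_id is None:
        # With workspace_id omitted, a single-workspace rule determines the workspace.
        (workspace_id,) = rule_workspaces
    if workspace_id is None:
        raise ValueError("workspace_id is required for this rule")
    # For a multi-workspace rule, workspace_id must be one of its workspaces.
    if rule_workspaces is not None and workspace_id not in rule_workspaces:
        raise ValueError("rule is not enabled for this workspace")
    if workspace_id not in memberships:
        raise ValueError("service account is not a member of this workspace")
    return workspace_id


print(resolve_workspace({"wrkspc_a"}, {"wrkspc_a"}))  # wrkspc_a
print(resolve_workspace(None, {"wrkspc_a", "wrkspc_b"}, "wrkspc_b"))  # wrkspc_b
```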

A workspace API key *is* a credential, whereas a service account *has* credentials. Because each workload authenticates as a named service account, you can more easily audit which workloads acted as which service account.

### Federation issuers

A **federation issuer** (`fdis_...`) registers an OIDC identity provider with your organization. Registering an issuer tells Anthropic “JWTs signed by this provider may assert workload identity for my org.”

An issuer has two pieces of configuration:

* **Issuer URL:** The exact `iss` claim value that appears in the provider’s JWTs, for example `https://token.actions.githubusercontent.com` or `https://oidc.eks.us-west-2.amazonaws.com/id/EXAMPLE`.
* **JWKS source:** How Anthropic obtains the JSON Web Key Set (JWKS), the public keys it uses to verify JWT signatures. Use `discovery` (the default) for any provider that serves `/.well-known/openid-configuration` at its issuer URL. Use `explicit_url` to point at a JWKS endpoint directly. Use `inline` to upload the key set for issuers that are not reachable from the public internet, for example a private Kubernetes cluster.
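To check whether `discovery` is likely to work for your provider, you can follow the standard OpenID Connect Discovery lookup yourself. This minimal sketch assumes the provider publishes the standard `issuer` and `jwks_uri` fields. The helper names and the `idp.example.com` host are hypothetical, and Anthropic’s own validation may check more.

```python
import json
import urllib.request


def fetch_json(url: str) -> dict:
    with urllib.request.urlopen(url, timeout=10) as response:
        return json.load(response)


def discover_jwks_uri(issuer: str, fetch=fetch_json) -> str:
    """Hypothetical helper: resolve an issuer URL to its JWKS endpoint."""
    config = fetch(issuer.rstrip("/") + "/.well-known/openid-configuration")
    # OIDC Discovery requires the document's issuer to match the URL exactly.
    if config.get("issuer") != issuer:
        raise ValueError(f"issuer mismatch: {config.get('issuer')!r}")
    return config["jwks_uri"]


# Offline stand-in for a provider's discovery document (hypothetical values).
def fake_fetch(url: str) -> dict:
    return {
        "issuer": "https://idp.example.com",
        "jwks_uri": "https://idp.example.com/keys",
    }


print(discover_jwks_uri("https://idp.example.com", fake_fetch))  # https://idp.example.com/keys
```

Omit the `fake_fetch` argument to query a live issuer. A mismatch such as an extra trailing slash is worth catching early, because the issuer URL must equal the `iss` claim exactly.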

Issuer and JWKS URLs must be `https`, on port 443, and use a public DNS hostname that resolves to public IP addresses. Anthropic does not accept IP literals. These constraints apply only to URLs Anthropic fetches. In `explicit_url` and `inline` modes, Anthropic compares the `issuer_url` as a string, and the URL may reference an internal hostname.
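As a rough pre-check for a URL that Anthropic fetches, the sketch below tests the scheme, port, and IP-literal constraints. The `fetch_url_problems` function is hypothetical, and it does not resolve DNS, so it cannot confirm that the hostname points to public IP addresses.

```python
import ipaddress
from urllib.parse import urlsplit


def fetch_url_problems(url: str) -> list[str]:
    """Hypothetical local check; DNS resolution is not covered."""
    parts = urlsplit(url)
    problems = []
    if parts.scheme != "https":
        problems.append("scheme must be https")
    # A missing port means the scheme default, which is 443 for https.
    if parts.port not in (None, 443):
        problems.append("port must be 443")
    host = parts.hostname or ""
    if not host:
        problems.append("hostname is missing")
    try:
        ipaddress.ip_address(host)
    except ValueError:
        pass  # Not an IP literal, so treat it as a DNS name.
    else:
        problems.append("IP literals are not accepted")
    return problems


print(fetch_url_problems("https://token.actions.githubusercontent.com"))  # []
print(fetch_url_problems("https://10.0.0.5:6443/jwks"))
# ['port must be 443', 'IP literals are not accepted']
```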

You typically register one issuer for each environment: your production EKS cluster, your staging cluster, and GitHub Actions are three separate issuers.

### Federation rules

A **federation rule** (`fdrl_...`) binds an issuer to a service account: “when a JWT from issuer X has claims that look like Y, mint a token for service account Z with scope S.”

A rule defines match conditions, a target, and the authorization scope and token lifetime that apply when the rule matches:

* **Match:** The conditions an incoming JWT must satisfy. You can match on a `subject_prefix`, an exact `audience`, a `claims` map of exact claim values, a [Common Expression Language (CEL)](https://cel.dev/) `condition` expression for complex logic, or a combination of these. A `subject_prefix` is an exact match, such as `system:serviceaccount:prod:worker`, or a prefix match with a trailing `*`. Set at least one of `subject_prefix`, `claims`, or `condition`; `audience` alone is not enough. All configured matchers must pass for Anthropic to accept the JWT.
* **Target:** The service account the matched JWT maps to.
* **Authorization:** The OAuth `scope` granted on the minted token. The default is `workspace:developer`, which grants the same access as a workspace API key. Some products lock the scope when you create a rule from their flow. For example, the [MCP tunnels](https://platform.claude.com/docs/en/agents-and-tools/mcp-tunnels/overview) create-tunnel modal creates rules scoped to `workspace:manage_tunnels`. See [OAuth scopes](https://platform.claude.com/docs/en/manage-claude/wif-reference#oauth-scopes). The rule also sets `token_lifetime_seconds` (60 to 86,400, default 3,600).

A single issuer can have many rules: one for each team, namespace, or permission level. Rules are selected by ID. The client names the rule to use in the exchange request, and Anthropic verifies that the JWT satisfies that rule’s match criteria. Anthropic does not search other rules for a match.
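The following sketch shows how the match conditions combine: every configured matcher must pass. The `Match` class and the sample values are hypothetical, and CEL `condition` expressions are omitted.

```python
from dataclasses import dataclass, field
from typing import Any, Optional


@dataclass
class Match:
    """Hypothetical model of a rule's match block, without CEL support."""

    subject_prefix: Optional[str] = None
    audience: Optional[str] = None
    claims: dict[str, Any] = field(default_factory=dict)

    def __post_init__(self) -> None:
        # A real rule could satisfy this requirement with `condition` instead.
        if not self.subject_prefix and not self.claims:
            raise ValueError("set subject_prefix or claims")

    def accepts(self, token: dict[str, Any]) -> bool:
        if self.subject_prefix:
            sub = token.get("sub", "")
            if self.subject_prefix.endswith("*"):
                matched = sub.startswith(self.subject_prefix[:-1])
            else:
                matched = sub == self.subject_prefix
            if not matched:
                return False
        if self.audience is not None:
            if token.get("aud") != self.audience:
                return False
        return all(k in token and token[k] == v for k, v in self.claims.items())


rule = Match(subject_prefix="system:serviceaccount:prod:*", audience="example-aud")
worker = {"sub": "system:serviceaccount:prod:worker", "aud": "example-aud"}
staging = {"sub": "system:serviceaccount:staging:worker", "aud": "example-aud"}
print(rule.accepts(worker), rule.accepts(staging))  # True False
```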

## How it works

1. **Your IdP issues a JWT to the workload.** On most platforms, the JWT is already available to the workload through a Kubernetes projected service-account token, the Google Cloud metadata server, the Azure Instance Metadata Service (IMDS), or the GitHub Actions OIDC endpoint. The JWT’s `iss` claim identifies the provider, and its `sub` and other claims identify the specific workload.
2. **The SDK exchanges the JWT for an Anthropic access token.** The SDK posts the JWT to `POST /v1/oauth/token` using the [RFC 7523](https://www.rfc-editor.org/rfc/rfc7523) `jwt-bearer` grant. Anthropic verifies the JWT against the issuer’s JWKS and the federation rule’s match conditions. It then returns a short-lived `sk-ant-oat01-...` token that acts on behalf of the rule’s target service account.
3. **The SDK sends the token on every request and refreshes it before it expires.** Your application code constructs the client with no API key and calls the API as usual. To refresh, the SDK reruns the exchange from step 2.
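The issuer and rule you configure depend on the `iss` and `sub` values from step 1, so it helps to read them from a real token. This minimal sketch decodes a JWT payload without verifying its signature, which is suitable for debugging only. The helper names and the sample claims are hypothetical.

```python
import base64
import json


def unverified_claims(jwt: str) -> dict:
    """Decode the payload only. This does NOT verify the signature."""
    payload = jwt.strip().split(".")[1]
    # JWT segments are base64url without padding, so restore it first.
    padded = payload + "=" * (-len(payload) % 4)
    return json.loads(base64.urlsafe_b64decode(padded))


def encode_segment(value: dict) -> str:
    raw = json.dumps(value).encode()
    return base64.urlsafe_b64encode(raw).rstrip(b"=").decode()


# Hypothetical token with a placeholder signature, built for the demo.
sample = ".".join([
    encode_segment({"alg": "RS256"}),
    encode_segment({
        "iss": "https://idp.example.com",
        "sub": "system:serviceaccount:prod:worker",
    }),
    "signature",
])

claims = unverified_claims(sample)
print(claims["iss"])  # https://idp.example.com
print(claims["sub"])  # system:serviceaccount:prod:worker
```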

Short-lived tokens limit the harm from a leak, but federation is not a complete security solution on its own. Federated authentication is only as strong as the upstream identity provider that signs the JWT. Pair Workload Identity Federation with the controls your IdP already supports (workload identity binding, conditional access, audit logging) for defense in depth.

## Set up federation

These steps are for workloads that call the Claude API directly. To call Claude through a cloud platform’s own endpoint, use that platform’s credentials instead. For example, Claude Models on Google Cloud (Anthropic managed) uses [Google Cloud credentials](https://platform.claude.com/docs/en/build-with-claude/claude-models-on-google-cloud/anthropic-managed#authentication).

You need the admin role in your Anthropic organization. You also need an OIDC-capable identity provider with a reachable JWKS endpoint, or a JWKS document you can paste for air-gapped clusters. Your workload must be able to obtain an identity token from that provider.

The **Connect workload** wizard creates all three resources (the issuer, the service account, and the federation rule) in one guided flow, then verifies the connection end to end.

<Steps>
  <Step title="Open Connect workload">
    In the Claude Console, go to the [Workload identity](https://platform.claude.com/keys/workload-identity) page (`platform.claude.com/keys/workload-identity`) and select **Connect workload**.
  </Step>

  <Step title="Choose your provider">
    Select the tile for your identity provider: GitHub Actions, AWS, Google Cloud, Microsoft Entra ID, or Kubernetes. Each tile prefills the issuer URL pattern and the match fields that provider’s JWTs support. For any other standards-compliant provider (such as SPIFFE or Okta), select **Custom OIDC**.
  </Step>

  <Step title="Fill in the guided fields">
    The wizard walks you through the provider-specific fields: the issuer configuration, the match conditions for incoming JWTs, and names for the service account and federation rule it creates. The wizard prefills `oauth_scope=workspace:developer` and `token_lifetime_seconds=600`. Adjust these if your workload needs a different scope or lifetime. The prefilled lifetime is shorter than the API default of 3,600 seconds, which applies when a request omits `token_lifetime_seconds`.
  </Step>

  <Step title="Verify the issuer">
    Optionally select **Verify issuer** to dry-run the issuer configuration before the wizard creates anything. Verification confirms Anthropic can fetch and parse the JWKS from the URLs you entered, which catches reachability and configuration mistakes early.
  </Step>

  <Step title="Test the connection">
    The wizard creates the issuer, service account, and federation rule, then listens for a successful token exchange for 15 minutes. Trigger an exchange from your workload within that window (see [Authenticate from your workload](https://platform.claude.com/docs/en/manage-claude/workload-identity-federation#authenticate-from-your-workload)) to confirm the setup works. If the window elapses, the resources persist. You can rerun the test from the federation rule’s detail page. Note the rule’s ID (`fdrl_...`) and the service account ID (`svac_...`) the wizard creates. Your workload passes both in every token-exchange request, along with your organization ID and, when the rule covers more than one workspace, your workspace ID.
  </Step>
</Steps>

To manage these resources programmatically, see [Manage WIF with the Admin API](https://platform.claude.com/docs/en/manage-claude/wif-admin-api). For complete parameter details and response schemas, see the [Service accounts API reference](https://platform.claude.com/docs/en/api/organization/service_accounts), [Federation issuers API reference](https://platform.claude.com/docs/en/api/organization/federation/issuers), and [Federation rules API reference](https://platform.claude.com/docs/en/api/organization/federation/rules).

## Authenticate from your workload

With federation configured, your workload exchanges its IdP-issued JWT for an Anthropic token at runtime. The SDK handles the exchange and refresh loop for you. For debugging, or for a language without SDK support, [Token exchange request](https://platform.claude.com/docs/en/manage-claude/wif-reference#token-exchange-request) lists the fields of the underlying HTTP request.

### Construct the SDK client

You can construct the client with explicit credentials or with no arguments. With no arguments, the SDK resolves credentials from environment variables or the active profile, as described under [Credential precedence](https://platform.claude.com/docs/en/manage-claude/workload-identity-federation#credential-precedence). The zero-argument form is the recommended pattern for production workloads. Ship the same container image everywhere and inject `ANTHROPIC_FEDERATION_RULE_ID`, `ANTHROPIC_ORGANIZATION_ID`, `ANTHROPIC_SERVICE_ACCOUNT_ID`, `ANTHROPIC_WORKSPACE_ID`, and `ANTHROPIC_IDENTITY_TOKEN_FILE` for each environment.
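Because the zero-argument form depends entirely on injected configuration, a startup check can surface a missing value before the first API call. The `preflight` function below is a hypothetical helper, not part of the SDK. It assumes that `ANTHROPIC_WORKSPACE_ID` is needed only when the rule covers more than one workspace.

```python
import os
from typing import Mapping

REQUIRED = (
    "ANTHROPIC_FEDERATION_RULE_ID",
    "ANTHROPIC_ORGANIZATION_ID",
    "ANTHROPIC_SERVICE_ACCOUNT_ID",
    "ANTHROPIC_IDENTITY_TOKEN_FILE",
)


def preflight(env: Mapping[str, str], multi_workspace_rule: bool = False) -> list[str]:
    """Hypothetical helper: list configuration problems, empty if none."""
    # Assumption: the workspace ID is optional for single-workspace rules.
    extra = ("ANTHROPIC_WORKSPACE_ID",) if multi_workspace_rule else ()
    problems = [f"{name} is not set" for name in REQUIRED + extra if not env.get(name)]
    token_file = env.get("ANTHROPIC_IDENTITY_TOKEN_FILE")
    if token_file and not os.path.isfile(token_file):
        problems.append(f"token file not found: {token_file}")
    return problems


if __name__ == "__main__":
    for problem in preflight(os.environ):
        print(problem)
```

When the list is empty, construct the client with no arguments. The SDK examples that follow pass the same values explicitly instead.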

<CodeGroup>
  ```bash cURL
  # 1. Acquire your IdP's JWT (platform-specific; see the per-provider guides).
  JWT=$(cat /var/run/secrets/anthropic.com/token)

  # 2. Exchange it for a short-lived Anthropic access token.
  ACCESS_TOKEN=$(curl -sS https://api.anthropic.com/v1/oauth/token \
    -H "content-type: application/json" \
    -d @- <<JSON | jq -r .access_token
  {
    "grant_type": "urn:ietf:params:oauth:grant-type:jwt-bearer",
    "assertion": "$JWT",
    "federation_rule_id": "fdrl_...",
    "organization_id": "00000000-0000-0000-0000-000000000000",
    "service_account_id": "svac_...",
    "workspace_id": "wrkspc_..."
  }
  JSON
  )
  # The response's expires_in is the token's lifetime in seconds; re-exchange before it elapses.

  # 3. Call the API with the access token in the Authorization: Bearer header.
  curl -sS https://api.anthropic.com/v1/messages \
    -H "authorization: Bearer $ACCESS_TOKEN" \
    -H "anthropic-version: 2026-10-21" \
    -H "content-type: application/json" \
    -d '{
      "model": "claude-opus-5-6",
      "max_tokens": 1024,
      "messages": [{"role": "user", "content": "Hello, Claude"}]
    }'
  ```

  ```bash CLI
  # The CLI exchanges the identity token for an access token itself.
  # For a rule enabled for all workspaces or more than one, set ANTHROPIC_PROFILE
  # to a federation profile that sets workspace_id.
  export ANTHROPIC_IDENTITY_TOKEN_FILE=/var/run/secrets/anthropic.com/token
  export ANTHROPIC_FEDERATION_RULE_ID=fdrl_...
  export ANTHROPIC_ORGANIZATION_ID=00000000-0000-0000-0000-000000000000
  export ANTHROPIC_SERVICE_ACCOUNT_ID=svac_...

  ant messages create \
    --model claude-opus-5-6 \
    --max-tokens 1024 \
    --message '{role: user, content: "Hello, Claude"}'
  ```

  ```python Python
  from anthropic import Anthropic, WorkloadIdentityCredentials, IdentityTokenFile

  client = Anthropic(
      credentials=WorkloadIdentityCredentials(
          identity_token_provider=IdentityTokenFile(
              "/var/run/secrets/anthropic.com/token"
          ),
          federation_rule_id="fdrl_...",
          organization_id="00000000-0000-0000-0000-000000000000",
          service_account_id="svac_...",
          workspace_id="wrkspc_...",
      ),
  )

  message = client.messages.create(
      model="claude-opus-5-6",
      max_tokens=1024,
      messages=[{"role": "user", "content": "Hello, Claude"}],
  )
  print(next(block.text for block in message.content if block.type == "text"))
  ```

  ```typescript TypeScript
  import Anthropic from "@anthropic-ai/sdk";
  import { oidcFederationProvider } from "@anthropic-ai/sdk/lib/credentials/oidc-federation";
  import { identityTokenFromFile } from "@anthropic-ai/sdk/lib/credentials/identity-token";

  const client = new Anthropic({
    credentials: oidcFederationProvider({
      identityTokenProvider: identityTokenFromFile("/var/run/secrets/anthropic.com/token"),
      federationRuleId: "fdrl_...",
      organizationId: "00000000-0000-0000-0000-000000000000",
      serviceAccountId: "svac_...",
      workspaceId: "wrkspc_...",
      baseURL: "https://api.anthropic.com",
      fetch
    })
  });

  const message = await client.messages.create({
    model: "claude-opus-5-6",
    max_tokens: 1024,
    messages: [{ role: "user", content: "Hello, Claude" }]
  });
  for (const block of message.content) {
    if (block.type === "text") {
      console.log(block.text);
    }
  }
  ```

  ```csharp C#
  using Anthropic.Credentials;
  // ...

  var credentials = new WorkloadIdentityCredentials(new WorkloadIdentityOptions
  {
      FederationRuleId = "fdrl_...",
      OrganizationId = "00000000-0000-0000-0000-000000000000",
      ServiceAccountId = "svac_...",
      WorkspaceId = "wrkspc_...",
      IdentityTokenProvider = new FileIdentityTokenProvider("/var/run/secrets/anthropic.com/token"),
  });
  using var client = new AnthropicClient(new ClientOptions { Credentials = credentials });

  var message = await client.Messages.Create(new()
  {
      Model = Model.ClaudeOpus5_6,
      MaxTokens = 1024,
      Messages = [new UserMessageParam { Content = "Hello, Claude" }],
  });
  foreach (var block in message.Content)
  {
      if (block.Value is TextBlock textBlock)
      {
          Console.WriteLine(textBlock.Text);
      }
  }
  ```

  ```go Go
  package main

  import (
  	"context"
  	"fmt"
  	"log"

  	"github.com/anthropics/anthropic-sdk-go/v2"
  	"github.com/anthropics/anthropic-sdk-go/v2/option"
  )

  func main() {
  	client := anthropic.NewClient(
  		option.WithFederationTokenProvider(
  			option.IdentityTokenFile("/var/run/secrets/anthropic.com/token"),
  			option.FederationOptions{
  				FederationRuleID: "fdrl_...",
  				OrganizationID:   "00000000-0000-0000-0000-000000000000",
  				ServiceAccountID: "svac_...",
  				WorkspaceID:      "wrkspc_...",
  			},
  		),
  	)

  	message, err := client.Messages.New(context.TODO(), anthropic.MessageNewParams{
  		Model:     anthropic.ModelClaudeOpus5_6,
  		MaxTokens: 1024,
  		Messages: []anthropic.MessageParam{
  			anthropic.NewUserMessage(anthropic.NewTextBlock("Hello, Claude")),
  		},
  	})
  	if err != nil {
  		log.Fatal(err)
  	}
  	// Print the first text block.
  	for _, block := range message.Content {
  		if textBlock, ok := block.AsAny().(anthropic.TextBlock); ok {
  			fmt.Println(textBlock.Text)
  			break
  		}
  	}
  }
  ```

  ```java Java
  import com.anthropic.client.AnthropicClient;
  import com.anthropic.client.okhttp.AnthropicOkHttpClient;
  import com.anthropic.config.AuthenticationConfig;
  import com.anthropic.config.AuthenticationType;
  import com.anthropic.config.IdentityTokenConfig;
  import com.anthropic.config.InMemoryProfileConfigProvider;
  import com.anthropic.config.ProfileConfig;
  import com.anthropic.models.messages.MessageCreateParams;
  import com.anthropic.models.messages.Model;

  void main() {
      AnthropicClient client = AnthropicOkHttpClient.builder()
          .fromEnv()
          .configurationProvider(InMemoryProfileConfigProvider.of(ProfileConfig.builder()
              .organizationId("00000000-0000-0000-0000-000000000000")
              .workspaceId("wrkspc_...")
              .authentication(AuthenticationConfig.builder()
                  .type(AuthenticationType.OIDC_FEDERATION)
                  .federationRuleId("fdrl_...")
                  .serviceAccountId("svac_...")
                  .identityToken(IdentityTokenConfig.builder()
                      .source("file")
                      .path("/var/run/secrets/anthropic.com/token")
                      .build())
                  .build())
              .build()))
          .build();

      var message = client.messages().create(MessageCreateParams.builder()
          .model(Model.CLAUDE_OPUS_5_6)
          .maxTokens(1024)
          .addUserMessage("Hello, Claude")
          .build());

      IO.println(message.content());
  }
  ```

  ```php PHP
  <?php

  require __DIR__ . '/vendor/autoload.php';

  use Anthropic\Client;
  use Anthropic\Lib\Credentials\CredentialResult;
  use Anthropic\Lib\Credentials\IdentityTokenFile;
  use Anthropic\Lib\Credentials\TokenCache;
  use Anthropic\Lib\Credentials\WorkloadIdentityCredentials;

  $client = new Client(credentials: new CredentialResult(
      provider: new TokenCache(
          new WorkloadIdentityCredentials(
              identityProvider: new IdentityTokenFile('/var/run/secrets/anthropic.com/token'),
              federationRuleId: 'fdrl_...',
              organizationId: '00000000-0000-0000-0000-000000000000',
              serviceAccountId: 'svac_...',
              workspaceId: 'wrkspc_...',
          ),
      ),
  ));

  $message = $client->messages->create(
      model: 'claude-opus-5-6',
      maxTokens: 1024,
      messages: [['role' => 'user', 'content' => 'Hello, Claude']],
  );

  $textBlock = array_find($message->content, static fn ($block): bool => $block->type === 'text');
  echo $textBlock->text . PHP_EOL;
  ```

  ```ruby Ruby
  require "anthropic"

  client = Anthropic::Client.new(
    credentials: Anthropic::Credentials::WorkloadIdentity.new(
      identity_token_provider: Anthropic::Credentials::IdentityTokenFile.new(
        "/var/run/secrets/anthropic.com/token"
      ),
      federation_rule_id: "fdrl_...",
      organization_id: "00000000-0000-0000-0000-000000000000",
      service_account_id: "svac_...",
      workspace_id: "wrkspc_..."
    )
  )

  message = client.messages.create(
    model: "claude-opus-5-6",
    max_tokens: 1024,
    messages: [{role: "user", content: "Hello, Claude"}]
  )

  puts message.content.find { it.type == :text }.text
  ```

  ```rust Rust
  use anthropic::{
      ClientBuilder,
      credentials::{IdentityToken, WorkloadIdentity},
      types::messages::{MessageCreateParams, MessageParam, Model},
  };

  #[tokio::main]
  async fn main() -> anthropic::Result<()> {
      let workload = WorkloadIdentity::builder()
          .identity_token(IdentityToken::file("/var/run/secrets/anthropic.com/token"))
          .federation_rule_id("fdrl_...")
          .organization_id("00000000-0000-0000-0000-000000000000")
          .service_account_id("svac_...")
          .workspace_id("wrkspc_...")
          .build();
      let client = ClientBuilder::from_env().credentials(workload).build()?;

      let question = MessageParam::user("Hello, Claude");
      let params = MessageCreateParams::builder()
          .model(Model::ClaudeOpus5_6)
          .max_tokens(1024)
          .messages([question])
          .build();
      let message = client.messages().create(params).await?;
      println!("{}", message.text());
      Ok(())
  }
  ```
</CodeGroup>

The token-exchange response follows [RFC 6749 §5.1](https://www.rfc-editor.org/rfc/rfc6749#section-5.1). See [Token exchange response](https://platform.claude.com/docs/en/manage-claude/wif-reference#token-exchange-response) for the field reference.
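If you call the token endpoint without an SDK, convert the relative `expires_in` value to an absolute deadline as soon as the response arrives. This minimal sketch assumes the response carries the RFC 6749 fields `access_token`, `token_type`, and `expires_in`. The `parse_token_response` helper and the sample body are hypothetical.

```python
import json


def parse_token_response(body: str, now: float) -> tuple[str, float]:
    """Hypothetical helper: return (access_token, expires_at)."""
    data = json.loads(body)
    # Assumption: token_type is "Bearer"; RFC 6749 makes it case-insensitive.
    if str(data.get("token_type", "")).lower() != "bearer":
        raise ValueError("not a bearer token response")
    return data["access_token"], now + data["expires_in"]


# Hypothetical response body with a placeholder token.
body = '{"access_token": "sk-ant-oat01-...", "token_type": "Bearer", "expires_in": 600}'
token, expires_at = parse_token_response(body, now=1000.0)
print(expires_at)  # 1600.0
```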

## Credential precedence

The SDK resolves credentials in a five-tier order:

1. Constructor arguments
2. `ANTHROPIC_API_KEY` / `ANTHROPIC_AUTH_TOKEN`
3. An explicit `ANTHROPIC_PROFILE`
4. The federation environment variables
5. The implicit active profile

The first source that yields a credential wins.
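The order can be modeled as a first-match search. This sketch is not the SDK’s resolver: `winning_source` is hypothetical, and each argument says whether that tier yields a credential.

```python
from typing import Optional


def winning_source(
    constructor_credentials: bool = False,
    static_key_or_token: bool = False,
    explicit_profile: bool = False,
    federation_env: bool = False,
    active_profile: bool = False,
) -> Optional[str]:
    """Hypothetical model: return the first tier that has a credential."""
    tiers = [
        ("constructor", constructor_credentials),
        ("static key or token", static_key_or_token),
        ("explicit profile", explicit_profile),
        ("federation env", federation_env),
        ("active profile", active_profile),
    ]
    return next((name for name, present in tiers if present), None)


print(winning_source(federation_env=True))  # federation env
print(winning_source(federation_env=True, static_key_or_token=True))  # static key or token
```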

<Warning>
  `ANTHROPIC_API_KEY` sits above the federation tiers, so a leftover key in the environment silently overrides federation. When migrating a workload from API keys to Workload Identity Federation, confirm `ANTHROPIC_API_KEY` is unset everywhere that workload runs (container environment, CI secrets, shell profiles). The CLI’s [`ant auth status`](https://platform.claude.com/docs/en/cli-sdks-libraries/cli/authentication#check-authentication-status) command reports which source won.
</Warning>

For the full precedence table, the meaning of each tier, and the profile file schema, see [Credential precedence in the WIF reference](https://platform.claude.com/docs/en/manage-claude/wif-reference#credential-precedence).

## Migrate from API keys

To switch an existing workload from a static API key to federation without downtime:

1. **Configure federation in parallel.** Complete the steps in [Set up federation](https://platform.claude.com/docs/en/manage-claude/workload-identity-federation#set-up-federation) and confirm the federation rule matches your workload’s token. Leave the existing `ANTHROPIC_API_KEY` in place for now.
2. **Check which credential wins.** Run `ant auth status` from inside the workload (or inspect SDK debug logs). Because `ANTHROPIC_API_KEY` sits above the federation tiers in the precedence chain, the API key still wins at this stage.
3. **Unset `ANTHROPIC_API_KEY` everywhere it is injected.** Remove it from CI secrets, container environment, and shell profiles (see the preceding warning). Rerun `ant auth status` and confirm the federation source now wins.
4. **Delete the API key.** Once the workload is running on the federated token, delete the key on the [API keys](https://platform.claude.com/keys/api-keys) page (`platform.claude.com/keys/api-keys`) in the Claude Console.
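For step 3, a quick text scan can help locate leftover references in shell profiles, environment files, and CI definitions. The `leftover_lines` helper and the sample profile are hypothetical. The scan also flags `ANTHROPIC_AUTH_TOKEN`, which shares the same precedence tier, and it assumes that `#` starts a comment line.

```python
import re

STATIC_CREDENTIAL = re.compile(r"\bANTHROPIC_(?:API_KEY|AUTH_TOKEN)\b")


def leftover_lines(text: str) -> list[int]:
    """Hypothetical helper: return 1-based numbers of lines to review."""
    # Return line numbers only, so secret values never reach the output.
    return [
        number
        for number, line in enumerate(text.splitlines(), start=1)
        # Assumption: lines that start with "#" are comments.
        if STATIC_CREDENTIAL.search(line) and not line.lstrip().startswith("#")
    ]


profile = """\
# ANTHROPIC_API_KEY was removed from CI
export ANTHROPIC_FEDERATION_RULE_ID=fdrl_...
export ANTHROPIC_API_KEY=placeholder
"""
print(leftover_lines(profile))  # [3]
```

A scan like this cannot see values injected by a secret manager or orchestrator, so still confirm the result with `ant auth status`.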

## Token lifetime and refresh

The minted Anthropic token’s lifetime is the lesser of (a) the rule’s `token_lifetime_seconds` (default 3,600 seconds) and (b) twice the remaining lifetime of the IdP JWT you presented. The result is never less than 60 seconds. The second bound ties the Anthropic token to the upstream identity it was derived from: apart from the 60-second minimum, the token outlives the JWT by at most the time the JWT had left at the exchange.
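The following sketch restates that rule as arithmetic. The `minted_lifetime` function is hypothetical, and it assumes whole seconds with no adjustment for clock skew.

```python
def minted_lifetime(jwt_remaining: int, token_lifetime_seconds: int = 3600) -> int:
    """Hypothetical model; assumes whole seconds and no clock-skew allowance."""
    capped = min(token_lifetime_seconds, 2 * jwt_remaining)
    return max(60, capped)


print(minted_lifetime(3600))  # 3600: the rule's lifetime is the smaller bound
print(minted_lifetime(600))   # 1200: twice the JWT's remaining lifetime
print(minted_lifetime(20))    # 60: the minimum applies
```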

The SDK caches the token and refreshes it on a two-tier schedule:

* **Advisory refresh** at expiry minus 120 seconds. The SDK attempts a new exchange. If the token endpoint is unreachable, the SDK continues serving the cached token for up to roughly 90 more seconds, until the mandatory refresh point.
* **Mandatory refresh** at expiry minus 30 seconds. A failed exchange at this point results in an error. The cached token is too close to expiry to be safe.
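A client that performs the exchange without an SDK can follow the same schedule. This is a minimal single-threaded sketch, not the SDK’s cache. The `TwoTierCache` class is hypothetical, and it assumes that `exchange` returns a token with its `expires_in` value and raises `ConnectionError` when the endpoint is unreachable.

```python
import time
from typing import Callable

ADVISORY_SECONDS = 120
MANDATORY_SECONDS = 30


class TwoTierCache:
    """Hypothetical cache; no locking or retry backoff."""

    def __init__(
        self,
        exchange: Callable[[], tuple[str, int]],
        clock: Callable[[], float] = time.monotonic,
    ) -> None:
        self._exchange = exchange
        self._clock = clock
        self._token = ""
        self._expires_at = float("-inf")  # Forces an exchange on first use.

    def get(self) -> str:
        remaining = self._expires_at - self._clock()
        if remaining > ADVISORY_SECONDS:
            return self._token
        try:
            token, expires_in = self._exchange()
        except ConnectionError:  # Assumption: how `exchange` reports an outage.
            if remaining > MANDATORY_SECONDS:
                return self._token  # Advisory window: keep the cached token.
            raise  # Mandatory window: the cached token is too close to expiry.
        self._token = token
        self._expires_at = self._clock() + expires_in
        return token


# Simulated clock and an endpoint that goes down after the first exchange.
now = [0.0]


def fake_exchange() -> tuple[str, int]:
    if now[0] > 0:
        raise ConnectionError("token endpoint unreachable")
    return "token-1", 600


cache = TwoTierCache(fake_exchange, clock=lambda: now[0])
cache.get()         # First exchange; the token expires at t=600.
now[0] = 500.0      # 100 seconds left, inside the advisory window.
print(cache.get())  # token-1
```

This sketch attempts an exchange on every call inside the advisory window. A production client would add backoff and serialize concurrent refreshes.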

Because the SDK rereads the file that `ANTHROPIC_IDENTITY_TOKEN_FILE` points to on every exchange, it automatically picks up rotated projected tokens. Kubernetes service-account tokens, for example, rotate well before their `exp`.

By default, identity tokens that carry a `jti` claim are single-use: each exchange must present a JWT that has not been exchanged before. Presenting the same JWT again fails with the reason `jti_reused`, shown on the [authentication history page](https://platform.claude.com/keys/workload-identity?tab=history) in the Claude Console.

If your workload fetches its own tokens from your identity provider, mint a fresh JWT for each exchange instead of reusing a cached one. Retry loops are the usual cause of reuse.

If the SDK reads the token from `ANTHROPIC_IDENTITY_TOKEN_FILE`, the file must hold a new token before each refresh. A refresh that rereads an unrotated token fails with `jti_reused`, as does a restarted process that presents a token it already exchanged. Rotating the token well within the minted token’s lifetime keeps the file ahead of the refresh schedule.

If your token source cannot rotate that often, you can disable `check_jti` for that issuer as a last resort. This removes replay protection for every rule on the issuer. See [JWT verification](https://platform.claude.com/docs/en/manage-claude/wif-reference#jwt-verification) for details.
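A workload that runs its own exchange loop can catch reuse locally before sending a request. The `JtiGuard` class below is a hypothetical helper. It assumes that a JWT should be treated as spent once it is sent, because a request that times out may still have been processed.

```python
import base64
import json


class JtiGuard:
    """Hypothetical in-memory guard; it forgets its state on restart."""

    def __init__(self) -> None:
        self._spent: set[str] = set()

    def try_spend(self, jwt: str) -> bool:
        """Return True if the JWT is safe to exchange, and record its jti."""
        payload = jwt.strip().split(".")[1]
        padded = payload + "=" * (-len(payload) % 4)
        # Decoding only; the signature is not verified here.
        jti = json.loads(base64.urlsafe_b64decode(padded)).get("jti")
        if jti is None:
            return True  # The single-use rule covers tokens that carry a jti.
        if jti in self._spent:
            return False
        # Assumption: count the token as spent before the request is sent.
        self._spent.add(jti)
        return True


# Hypothetical token with placeholder header and signature segments.
segment = base64.urlsafe_b64encode(b'{"jti": "abc"}').rstrip(b"=").decode()
token = f"header.{segment}.signature"

guard = JtiGuard()
print(guard.try_spend(token))  # True
print(guard.try_spend(token))  # False: fetch a fresh JWT instead of retrying
```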

## Identity providers

Each guide covers where the JWT comes from on that platform, what its claims look like, and the issuer and rule configuration to register.

<CardGroup cols={3}>
  <Card title="AWS" icon="cloud" href="https://platform.claude.com/docs/en/manage-claude/wif-providers/aws">
    STS web identity tokens, or EKS projected service-account tokens.
  </Card>

  <Card title="GitHub Actions" icon="github-logo" href="https://platform.claude.com/docs/en/manage-claude/wif-providers/github-actions">
    CI workflows using the Actions OIDC token.
  </Card>

  <Card title="Google Cloud" icon="cloud" href="https://platform.claude.com/docs/en/manage-claude/wif-providers/gcp">
    Google-signed identity tokens from the metadata server.
  </Card>

  <Card title="Idira Secure Workload Access" icon="lock" href="https://platform.claude.com/docs/en/manage-claude/wif-providers/idira-swa">
    Workloads with SPIFFE JWT-SVIDs from Idira Secure Workload Access.
  </Card>

  <Card title="Kubernetes" icon="cube" href="https://platform.claude.com/docs/en/manage-claude/wif-providers/kubernetes">
    Self-managed and on-premises clusters using projected service-account tokens.
  </Card>

  <Card title="Microsoft Entra ID" icon="cloud" href="https://platform.claude.com/docs/en/manage-claude/wif-providers/azure">
    Managed Identity (IMDS) and Entra Workload ID on AKS.
  </Card>

  <Card title="Okta" icon="lock" href="https://platform.claude.com/docs/en/manage-claude/wif-providers/okta">
    Okta service applications using the client-credentials flow.
  </Card>

  <Card title="SPIFFE" icon="fingerprint" href="https://platform.claude.com/docs/en/manage-claude/wif-providers/spiffe">
    Workloads with SPIFFE JWT-SVIDs from SPIRE or another conformant issuer.
  </Card>
</CardGroup>

## See also

* [Manage WIF with the Admin API](https://platform.claude.com/docs/en/manage-claude/wif-admin-api): create issuers, service accounts, and rules from infrastructure as code
* [WIF reference](https://platform.claude.com/docs/en/manage-claude/wif-reference): environment variables, profile file schema, validation rules, and error codes
* [Authentication](https://platform.claude.com/docs/en/manage-claude/authentication): all the SDK’s authentication options
* [Admin API reference](https://platform.claude.com/docs/en/api/beta/organization): generated request and response schemas for every Admin API endpoint
