---
title: Developer API keys
url: https://platform.claude.com/docs/en/manage-claude/api-keys
description: Compare the types of Developer API key, use a key, select a workspace, and manage expiration.
---

A Developer API key is a secret that you create in the Claude Console and send with each request. Use a key for tools that require one and for servers where no [identity provider](https://platform.claude.com/docs/en/manage-claude/authentication#workload-identity-federation) is available.

**Is this the key you need?** A Developer API key calls Claude, and an [Admin API key](https://platform.claude.com/docs/en/manage-claude/admin-api-keys) manages an organization. To compare them, see the [two kinds of API key](https://platform.claude.com/docs/en/manage-claude/authentication#api-keys).

**You might not need a key.** To choose a method that doesn’t use one, see [Choose your path](https://platform.claude.com/docs/en/manage-claude/authentication#choose-your-path) on the Authentication page.

## Key types

When you create a key, the **Linked account** setting determines its type. Choose yourself for a personal key or a service account for a service account key. **Not linked** makes a legacy workspace key.

If a tool that only you run asks for a key, use a personal key. If a shared or unattended workload has to use a key, give it a service account key, which doesn’t stop working when one person leaves.

The type determines who the key acts as, where it works, and when it stops working:

* **Personal key:** It acts as you, with your roles. It works in one workspace or in the workspaces where your role allows API use (see [Workspace roles and permissions](https://platform.claude.com/docs/en/manage-claude/workspaces#workspace-roles-and-permissions) on the Workspaces page). It stops working when you leave the organization or are removed from it.
* **Service account key:** It acts as a [service account](https://platform.claude.com/docs/en/manage-claude/workload-identity-federation#service-accounts). It works in one workspace or in the workspaces where the service account’s role allows API use. It stops working when the service account is archived.
* **Workspace key (legacy):** It acts as no one. It works in the workspace it was created in. It stops working when that workspace is archived.

Personal keys and service account keys are tied to an identity, so they don’t outlive the people or service accounts that own them.

Workspace keys are legacy, so use a personal or service account key for new integrations. To move off a workspace key, see [Replace a workspace key](https://platform.claude.com/docs/en/manage-claude/api-keys#replacing-workspace-api-keys).

### Scope

A personal or service account key is scoped to one workspace or to the organization:

* **Scoped to one workspace:** The key works only in that workspace. It also stops working when its owner loses access to the workspace or when the workspace is archived.
* **Scoped to the organization:** The key works in several workspaces, so each Claude API request names one (see [Select a workspace](https://platform.claude.com/docs/en/manage-claude/api-keys#select-a-workspace)).
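
The type and scope rules can be sketched as one check that decides whether a key still works. This is a simplified model, not an API: `Key`, `still_works`, the `kind` strings, and the workspace IDs are hypothetical, and the sketch ignores expiration and disabled keys.

```python
from dataclasses import dataclass
from typing import Optional


@dataclass
class Key:
    """Hypothetical model of a key, not an API object."""

    kind: str  # "personal", "service_account", or "workspace"
    workspace: Optional[str]  # None means scoped to the organization


def still_works(
    key: Key, owner_active: bool, owner_workspaces: set[str], archived: set[str]
) -> bool:
    """owner_active is False once the person leaves or the service account is archived."""
    if key.workspace in archived:
        return False  # any key tied to an archived workspace stops working
    if key.kind == "workspace":
        return True  # a legacy key has no owner to lose
    if not owner_active:
        return False
    # A key scoped to one workspace also needs its owner to keep access there.
    return key.workspace is None or key.workspace in owner_workspaces


personal = Key("personal", "wrkspc_a")
legacy = Key("workspace", "wrkspc_a")

# The person who created both keys has left the organization.
print(still_works(personal, False, set(), set()))  # False
print(still_works(legacy, False, set(), set()))  # True
```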

## Key expiration

You choose a key’s expiration when you create it on the [API keys](https://platform.claude.com/keys/api-keys) page in the Claude Console. You can’t change the expiration afterward. The choices are:

* A preset: 3 hours, 1 day, 7 days, or 30 days
* A custom date and time
* **Never**, for keys you keep in a secrets manager and rotate yourself

If your organization has a maximum expiration policy, the Console limits presets and custom dates to that maximum and doesn’t offer **Never**.
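
As a rough illustration of how a policy narrows the choices, the following sketch filters the presets. The `expiration_choices` function is hypothetical, and it assumes that a preset equal to the maximum is still allowed.

```python
from datetime import timedelta
from typing import Optional

PRESETS = {
    "3 hours": timedelta(hours=3),
    "1 day": timedelta(days=1),
    "7 days": timedelta(days=7),
    "30 days": timedelta(days=30),
}


def expiration_choices(maximum: Optional[timedelta]) -> list[str]:
    """Hypothetical helper. maximum is None when there is no policy."""
    if maximum is None:
        return [*PRESETS, "Custom", "Never"]
    # Assumption: a preset equal to the maximum is allowed.
    allowed = [name for name, lifetime in PRESETS.items() if lifetime <= maximum]
    return [*allowed, "Custom"]  # a policy removes "Never"


print(expiration_choices(timedelta(days=7)))
# ['3 hours', '1 day', '7 days', 'Custom']
```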

If the key lasts at least 3 days, Anthropic emails the key’s creator before it expires.

After a key expires, requests made with it return a 401 `authentication_error`. An expired key can only be deleted, not turned back on, so create a new key to restore access.

The API keys table in the Console shows each key’s expiration. The [Admin API](https://platform.claude.com/docs/en/manage-claude/admin-api) reports each key’s `expires_at` on [List API Keys](https://platform.claude.com/docs/en/api/organization/api_keys/list) and [Retrieve API Key](https://platform.claude.com/docs/en/api/organization/api_keys/retrieve), so you can rotate keys before they expire.
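
The following is a minimal sketch of finding keys to rotate, given key objects you already fetched. It assumes that `expires_at` is an RFC 3339 timestamp, or `null` for a key that never expires, and that each key has an `id`. The `expiring_soon` function and the sample keys are hypothetical.

```python
from datetime import datetime, timedelta, timezone


def expiring_soon(keys: list[dict], now: datetime, window: timedelta) -> list[str]:
    """Hypothetical helper: IDs of unexpired keys that expire within the window."""
    due = []
    for key in keys:
        expires_at = key.get("expires_at")
        if expires_at is None:
            continue  # assumption: null means the key never expires
        # fromisoformat accepts a "Z" suffix only in Python 3.11 and later.
        expiry = datetime.fromisoformat(expires_at.replace("Z", "+00:00"))
        if now < expiry <= now + window:
            due.append(key["id"])
    return due


# Made-up keys for illustration.
keys = [
    {"id": "key_a", "expires_at": "2030-01-03T00:00:00Z"},
    {"id": "key_b", "expires_at": "2030-02-01T00:00:00Z"},
    {"id": "key_c", "expires_at": None},
]
now = datetime(2030, 1, 1, tzinfo=timezone.utc)
print(expiring_soon(keys, now, timedelta(days=7)))  # ['key_a']
```

In a scheduled job, pass `datetime.now(timezone.utc)` as `now`, and pick a window long enough to create and deploy a replacement key.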

## Who can create which key

| Key | Who can create it |
| ----- | ----- |
| Personal key, scoped to one workspace | Workspace Developer, Workspace Limited Developer, or Workspace Admin in that workspace. Organization developers who are members of that workspace can too. Organization admins have the Workspace Admin role in every workspace. |
| Personal key, scoped to the organization | Organization developers and admins |
| Service account key | Organization admins |
| Workspace key (legacy) | Workspace Developer, Workspace Limited Developer, or Workspace Admin in that workspace. Organization admins have the Workspace Admin role in every workspace. |

The default workspace has no member list, so organization developers and admins can create personal and workspace keys there.

For what each role allows, see [Organization roles and permissions](https://platform.claude.com/docs/en/manage-claude/admin-api#organization-roles-and-permissions) on the Admin API page and [Workspace roles and permissions](https://platform.claude.com/docs/en/manage-claude/workspaces#workspace-roles-and-permissions) on the Workspaces page.

An organization admin can turn off key creation on the [Security](https://platform.claude.com/settings/security) page in the Claude Console. **Allow creating new API keys** controls key creation across the whole organization. **Allow creating new API keys in default workspace** controls only keys scoped to the default workspace.
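
The table, the default workspace rule, and the two settings can be combined into one check. This sketch is an interpretation of those rules, not the Console’s logic: `can_create`, its parameters, and the role and key strings are hypothetical.

```python
from typing import Optional

# Hypothetical role names for illustration.
KEY_CREATING_ROLES = {"developer", "limited_developer", "admin"}


def can_create(
    key: str,  # "personal_workspace", "personal_org", "service_account", or "workspace"
    org_role: str,  # for example "user", "developer", or "admin"
    workspace_role: Optional[str] = None,  # None means not a member
    default_workspace: bool = False,  # True if the key is scoped to the default workspace
    allow_keys: bool = True,
    allow_keys_in_default: bool = True,
) -> bool:
    # One setting controls the whole organization, the other only keys scoped to the default workspace.
    if not allow_keys or (default_workspace and not allow_keys_in_default):
        return False
    if key == "service_account":
        return org_role == "admin"
    if key == "personal_org":
        return org_role in {"developer", "admin"}
    # The remaining types live in one workspace.
    if org_role == "admin" or workspace_role in KEY_CREATING_ROLES:
        return True
    if org_role != "developer":
        return False
    if default_workspace:
        return True  # the default workspace has no member list
    # Membership alone is enough for a personal key, not for a legacy key.
    return key == "personal_workspace" and workspace_role is not None


print(can_create("personal_workspace", "user", workspace_role="developer"))  # True
print(can_create("service_account", "developer"))  # False
```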

If you can’t create the key you need, what to do depends on why:

* **You have the organization user role:** Use a workspace where you’re a Workspace Developer, Workspace Limited Developer, or Workspace Admin. On the [API keys](https://platform.claude.com/keys/api-keys) page, click **Create key**. If the dialog first offers other ways to connect, click **Somewhere else**. Then, set **Scope** to that workspace.
* **Create key is missing or disabled, or the Console says you don’t have permission:** Ask an organization admin. They can change your role, change the key creation settings, or create a service account key for your workload.

## Create and use a key

To create a key step by step, see [Get your Claude API key](https://platform.claude.com/docs/en/get-api-key).

The SDK and the CLI read a key from the `ANTHROPIC_API_KEY` environment variable. A direct HTTP request sends the key either in the `Authorization` header after `Bearer` or in the legacy `x-api-key` header. Send only one of the two headers. With `Authorization`, a request looks like this:

```http
POST /v1/messages
Authorization: Bearer YOUR_API_KEY
anthropic-version: 2026-10-21
content-type: application/json
```
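
Without an SDK, one way to guarantee that a request carries only one of the two headers is to choose between them in a single place. This sketch uses the Python standard library and builds the request without sending it. The `build_request` function and its `legacy_header` parameter are hypothetical.

```python
import json
import os
import urllib.request


def build_request(api_key: str, legacy_header: bool = False) -> urllib.request.Request:
    """Hypothetical helper that sets exactly one authentication header."""
    headers = {"anthropic-version": "2026-10-21", "content-type": "application/json"}
    if legacy_header:
        headers["x-api-key"] = api_key
    else:
        headers["Authorization"] = f"Bearer {api_key}"
    body = {
        "model": "claude-opus-5-6",
        "max_tokens": 1024,
        "messages": [{"role": "user", "content": "Hello, Claude"}],
    }
    return urllib.request.Request(
        "https://api.anthropic.com/v1/messages",
        data=json.dumps(body).encode(),
        headers=headers,
        method="POST",
    )


# Falls back to a placeholder so the sketch runs without a real key.
request = build_request(os.environ.get("ANTHROPIC_API_KEY", "YOUR_API_KEY"))
print(request.get_method(), request.full_url)
# POST https://api.anthropic.com/v1/messages
```

To send the request, pass it to `urllib.request.urlopen`.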

Keep keys out of source control, client-side code, and prompts. To set `ANTHROPIC_API_KEY` in your shell, including on Windows, see [API key](https://platform.claude.com/docs/en/cli-sdks-libraries/cli/authentication#api-key) on the CLI authentication options page.

The following samples show how each tool takes the key:

<CodeGroup>
  ```bash cURL
  curl https://api.anthropic.com/v1/messages \
    -H "x-api-key: $ANTHROPIC_API_KEY" \
    -H "anthropic-version: 2026-10-21" \
    -H "content-type: application/json" \
    -d '{
      "model": "claude-opus-5-6",
      "max_tokens": 1024,
      "messages": [{"role": "user", "content": "Hello, Claude"}]
    }'
  ```

  ```bash CLI
  export ANTHROPIC_API_KEY=sk-ant-...
  ```

  ```python Python
  from anthropic import Anthropic

  client = Anthropic()  # reads ANTHROPIC_API_KEY
  # Or pass a key that you load from a secrets manager:
  # client = Anthropic(api_key=key_from_your_secrets_manager)
  ```

  ```typescript TypeScript
  import Anthropic from "@anthropic-ai/sdk";

  const client = new Anthropic(); // reads ANTHROPIC_API_KEY
  // Or pass a key that you load from a secrets manager:
  // const client = new Anthropic({ apiKey: keyFromYourSecretsManager });
  ```

  ```csharp C#
  using Anthropic;

  AnthropicClient client = new(); // reads ANTHROPIC_API_KEY
  // Or pass a key that you load from a secrets manager:
  // AnthropicClient client = new() { ApiKey = keyFromYourSecretsManager };
  ```

  ```go Go
  client := anthropic.NewClient() // reads ANTHROPIC_API_KEY
  // Or pass a key that you load from a secrets manager
  // (import github.com/anthropics/anthropic-sdk-go/v2/option):
  // client := anthropic.NewClient(option.WithAPIKey(keyFromYourSecretsManager))
  ```

  ```java Java
  import com.anthropic.client.AnthropicClient;
  import com.anthropic.client.okhttp.AnthropicOkHttpClient;

  void main() {
      AnthropicClient client = AnthropicOkHttpClient.fromEnv(); // reads ANTHROPIC_API_KEY
      // Or pass a key that you load from a secrets manager:
      // AnthropicClient client = AnthropicOkHttpClient.builder()
      //     .apiKey(keyFromYourSecretsManager)
      //     .build();
  }
  ```

  ```php PHP
  use Anthropic\Client;

  $client = new Client(); // reads ANTHROPIC_API_KEY
  // Or pass a key that you load from a secrets manager:
  // $client = new Client(apiKey: $keyFromYourSecretsManager);
  ```

  ```ruby Ruby
  require "anthropic"

  client = Anthropic::Client.new # reads ANTHROPIC_API_KEY
  # Or pass a key that you load from a secrets manager:
  # client = Anthropic::Client.new(api_key: key_from_your_secrets_manager)
  ```

  ```rust Rust
  let client = Client::from_env()?; // reads ANTHROPIC_API_KEY

  // Or pass a key that you load from a secrets manager:
  // let client = Client::new(key_from_your_secrets_manager)?;
  ```
</CodeGroup>

### Run the docs’ samples with a key

First, set `ANTHROPIC_API_KEY` to your key. If the key is scoped to the organization, every Claude API sample must also name a workspace (see [Select a workspace](https://platform.claude.com/docs/en/manage-claude/api-keys#select-a-workspace)). Anything else you change depends on the sample:

* **SDK and CLI samples, and cURL samples that send `x-api-key`:** Nothing else. They read `ANTHROPIC_API_KEY`.
* **cURL samples that use CLI sign-in:** These send `Authorization: Bearer $(ant auth print-credentials --access-token)`. Change it to `Authorization: Bearer $ANTHROPIC_API_KEY`.
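
If you have several cURL samples saved as scripts, the change for CLI sign-in samples is a plain text substitution. This is a minimal sketch: `use_api_key` is hypothetical, and it assumes the sample spells the command exactly as shown on this page.

```python
CLI_SIGN_IN = "Bearer $(ant auth print-credentials --access-token)"
API_KEY = "Bearer $ANTHROPIC_API_KEY"


def use_api_key(sample: str) -> str:
    """Hypothetical helper: swap the CLI token for the environment variable."""
    # Assumption: the header is in double quotes, so the shell expands the variable.
    return sample.replace(CLI_SIGN_IN, API_KEY)


line = '-H "Authorization: Bearer $(ant auth print-credentials --access-token)"'
print(use_api_key(line))  # -H "Authorization: Bearer $ANTHROPIC_API_KEY"
```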

## Select a workspace

Whether a request names a workspace depends on the key’s scope:

* **Scoped to one workspace:** Requests can leave out the `anthropic-workspace-id` header. If you send the header, it must name the key’s own workspace.
* **Scoped to the organization:** Each Claude API request must name a workspace in the `anthropic-workspace-id` header. Leave the header out of Admin API requests, which refuse it.
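
If your code supports both scopes, it can apply these rules before it sends a request. In this sketch, `workspace_header` and its parameters are hypothetical, and it assumes your configuration records which workspace, if any, the key is scoped to.

```python
from typing import Optional


def workspace_header(
    key_workspace: Optional[str],  # None for a key scoped to the organization
    target: Optional[str] = None,  # the workspace the request should use
    admin_api: bool = False,
) -> dict[str, str]:
    """Hypothetical helper: the workspace header to add to a request, if any."""
    if admin_api:
        return {}  # Admin API requests refuse the header
    if key_workspace is not None:
        if target not in (None, key_workspace):
            raise ValueError("this key works only in its own workspace")
        return {}  # the header is optional here, so leave it out
    if target is None:
        raise ValueError("a key scoped to the organization needs a workspace ID")
    return {"anthropic-workspace-id": target}


print(workspace_header(None, "wrkspc_01AbCdEfGhJkLmNpQrStUvWx"))
# {'anthropic-workspace-id': 'wrkspc_01AbCdEfGhJkLmNpQrStUvWx'}
```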

To find a workspace’s ID, use either of these:

* The **ID** column on the [Workspaces](https://platform.claude.com/settings/workspaces) page in the Claude Console. The page lists the default workspace too.
* [List Workspaces](https://platform.claude.com/docs/en/api/organization/workspaces/list) in the Admin API. It includes the default workspace only when you pass `include_default=true`.
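
To look up an ID in code, you can request the list with `include_default=true` and match on the name. This sketch assumes the endpoint path `/v1/organizations/workspaces` and a response with a `data` array of objects that have `id` and `name`, so check the reference before you rely on them. The `find_workspace_id` function and the sample response are hypothetical.

```python
from typing import Optional
from urllib.parse import urlencode

# Assumed path for List Workspaces.
LIST_URL = "https://api.anthropic.com/v1/organizations/workspaces"
url = LIST_URL + "?" + urlencode({"include_default": "true"})


def find_workspace_id(response: dict, name: str) -> Optional[str]:
    """Hypothetical helper: the ID of the first workspace with this name."""
    # Assumption: the response has a "data" array with "id" and "name" fields.
    return next((w["id"] for w in response["data"] if w["name"] == name), None)


# Made-up response for illustration.
response = {"data": [{"id": "wrkspc_01AbCdEfGhJkLmNpQrStUvWx", "name": "Staging"}]}
print(url)
print(find_workspace_id(response, "Staging"))  # wrkspc_01AbCdEfGhJkLmNpQrStUvWx
```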

The following samples set the header on one request. With the SDK, you can also set it once for every request from a client:

<CodeGroup>
  ```bash cURL
  # Required on every Claude API request for a key scoped to the organization.
  # Omit the anthropic-workspace-id header for a key scoped to one workspace.
  curl https://api.anthropic.com/v1/messages \
    -H "x-api-key: $ANTHROPIC_API_KEY" \
    -H "anthropic-version: 2026-10-21" \
    -H "anthropic-workspace-id: wrkspc_01AbCdEfGhJkLmNpQrStUvWx" \
    -H "content-type: application/json" \
    -d '{
      "model": "claude-opus-5-6",
      "max_tokens": 1024,
      "messages": [{"role": "user", "content": "Hello, Claude"}]
    }'
  ```

  ```bash CLI
  # Required on every Claude API request for a key scoped to the organization.
  # Omit --workspace-id for a key scoped to one workspace.
  ant messages create \
    --workspace-id wrkspc_01AbCdEfGhJkLmNpQrStUvWx \
    --model claude-opus-5-6 \
    --max-tokens 1024 \
    --message '{role: user, content: "Hello, Claude"}'
  ```

  ```python Python
  from anthropic import Anthropic

  client = Anthropic()  # reads ANTHROPIC_API_KEY

  # Required on every Claude API request for a key scoped to the organization.
  # Omit extra_headers for a key scoped to one workspace.
  message = client.messages.create(
      model="claude-opus-5-6",
      max_tokens=1024,
      messages=[{"role": "user", "content": "Hello, Claude"}],
      extra_headers={"anthropic-workspace-id": "wrkspc_01AbCdEfGhJkLmNpQrStUvWx"},
  )
  print(message.content)

  # Or set it once for every request from this client:
  workspace_client = Anthropic(
      default_headers={"anthropic-workspace-id": "wrkspc_01AbCdEfGhJkLmNpQrStUvWx"},
  )
  ```

  ```typescript TypeScript
  import Anthropic from "@anthropic-ai/sdk";

  const client = new Anthropic(); // reads ANTHROPIC_API_KEY

  // Required on every Claude API request for a key scoped to the organization.
  // Omit the second argument for a key scoped to one workspace.
  const message = await client.messages.create(
    {
      model: "claude-opus-5-6",
      max_tokens: 1024,
      messages: [{ role: "user", content: "Hello, Claude" }]
    },
    { headers: { "anthropic-workspace-id": "wrkspc_01AbCdEfGhJkLmNpQrStUvWx" } }
  );
  console.log(message.content);

  // Or set it once for every request from this client:
  const workspaceClient = new Anthropic({
    defaultHeaders: { "anthropic-workspace-id": "wrkspc_01AbCdEfGhJkLmNpQrStUvWx" }
  });
  ```

  ```csharp C#
  using Anthropic;
  using Anthropic.Core;
  using Anthropic.Models.Messages;

  AnthropicClient client = new(); // reads ANTHROPIC_API_KEY

  MessageCreateParams parameters = new()
  {
      Model = Model.ClaudeOpus5_6,
      MaxTokens = 1024,
      Messages = [new UserMessageParam { Content = "Hello, Claude" }],
  };

  // Required on every Claude API request for a key scoped to the organization.
  // Call client.Messages.Create(parameters) directly for a key scoped to one workspace.
  var message = await client
      .WithOptions(options =>
          options with
          {
              ExtraHeaders = new Dictionary<string, string>
              {
                  ["anthropic-workspace-id"] = "wrkspc_01AbCdEfGhJkLmNpQrStUvWx",
              },
          }
      )
      .Messages.Create(parameters);
  Console.WriteLine(message);

  // Or set it once for every request from this client:
  AnthropicClient workspaceClient = new(new ClientOptions
  {
      ExtraHeaders = new Dictionary<string, string>
      {
          ["anthropic-workspace-id"] = "wrkspc_01AbCdEfGhJkLmNpQrStUvWx",
      },
  });
  ```

  ```go Go
  package main

  import (
  	"context"
  	"fmt"
  	"log"

  	"github.com/anthropics/anthropic-sdk-go/v2"
  	"github.com/anthropics/anthropic-sdk-go/v2/option"
  )

  func main() {
  	client := anthropic.NewClient() // reads ANTHROPIC_API_KEY

  	// Required on every Claude API request for a key scoped to the organization.
  	// Omit the option for a key scoped to one workspace.
  	message, err := client.Messages.New(context.TODO(), anthropic.MessageNewParams{
  		Model:     anthropic.ModelClaudeOpus5_6,
  		MaxTokens: 1024,
  		Messages: []anthropic.MessageParam{
  			anthropic.NewUserMessage(anthropic.NewTextBlock("Hello, Claude")),
  		},
  	}, option.WithHeader("anthropic-workspace-id", "wrkspc_01AbCdEfGhJkLmNpQrStUvWx"))
  	if err != nil {
  		log.Fatal(err)
  	}
  	fmt.Println(message.Content)

  	// Or set it once for every request from this client:
  	workspaceClient := anthropic.NewClient(
  		option.WithHeader("anthropic-workspace-id", "wrkspc_01AbCdEfGhJkLmNpQrStUvWx"),
  	)
  	_ = workspaceClient // Go rejects unused variables; remove this once you use the client
  }
  ```

  ```java Java
  import com.anthropic.client.AnthropicClient;
  import com.anthropic.client.okhttp.AnthropicOkHttpClient;
  import com.anthropic.models.messages.Message;
  import com.anthropic.models.messages.MessageCreateParams;
  import com.anthropic.models.messages.Model;

  void main() {
      AnthropicClient client = AnthropicOkHttpClient.fromEnv(); // reads ANTHROPIC_API_KEY

      // Required on every Claude API request for a key scoped to the organization.
      // Omit putAdditionalHeader for a key scoped to one workspace.
      Message message = client.messages().create(MessageCreateParams.builder()
          .model(Model.CLAUDE_OPUS_5_6)
          .maxTokens(1024)
          .addUserMessage("Hello, Claude")
          .putAdditionalHeader("anthropic-workspace-id", "wrkspc_01AbCdEfGhJkLmNpQrStUvWx")
          .build());

      IO.println(message.content());

      // Or set it once for every request from this client:
      AnthropicClient workspaceClient = AnthropicOkHttpClient.builder()
          .fromEnv()
          .putHeader("anthropic-workspace-id", "wrkspc_01AbCdEfGhJkLmNpQrStUvWx")
          .build();
  }
  ```

  ```php PHP
  use Anthropic\Client;
  use Anthropic\Messages\Model;
  use Psr\Http\Message\RequestInterface;
  use Psr\Http\Message\ResponseInterface;

  $client = new Client(); // reads ANTHROPIC_API_KEY

  // Required on every Claude API request for a key scoped to the organization.
  // Omit workspaceID for a key scoped to one workspace.
  $message = $client->messages->create(
      model: Model::CLAUDE_OPUS_5_6,
      maxTokens: 1024,
      messages: [['role' => 'user', 'content' => 'Hello, Claude']],
      workspaceID: 'wrkspc_01AbCdEfGhJkLmNpQrStUvWx',
  );

  echo json_encode($message->content), PHP_EOL;

  // Or set it once for every request from this client:
  $workspaceMiddleware = function (RequestInterface $request, callable $next): ResponseInterface {
      if (!$request->hasHeader('anthropic-workspace-id')) {
          $request = $request->withHeader('anthropic-workspace-id', 'wrkspc_01AbCdEfGhJkLmNpQrStUvWx');
      }

      return $next($request);
  };

  $workspaceClient = new Client(requestOptions: ['middleware' => [$workspaceMiddleware]]);
  ```

  ```ruby Ruby
  require "anthropic"

  client = Anthropic::Client.new # reads ANTHROPIC_API_KEY

  # Required on every Claude API request for a key scoped to the organization.
  # Omit workspace_id for a key scoped to one workspace.
  message = client.messages.create(
    model: Anthropic::Model::CLAUDE_OPUS_5_6,
    max_tokens: 1024,
    messages: [{ role: "user", content: "Hello, Claude" }],
    workspace_id: "wrkspc_01AbCdEfGhJkLmNpQrStUvWx"
  )

  puts message.content

  # Or set it once for every request from this client:
  workspace_middleware = lambda do |request, call_next|
    headers = { "anthropic-workspace-id" => "wrkspc_01AbCdEfGhJkLmNpQrStUvWx", **request.headers }
    call_next.call(request.with(headers:))
  end

  workspace_client = Anthropic::Client.new(middleware: [workspace_middleware])
  ```

  ```rust Rust
  let client = Client::from_env()?; // reads ANTHROPIC_API_KEY

  let question = MessageParam::user("Hello, Claude");
  let params = MessageCreateParams::builder()
      .model(Model::ClaudeOpus5_6)
      .max_tokens(1024)
      .messages([question])
      .build();

  // Required on every Claude API request for a key scoped to the organization.
  // Omit the header for a key scoped to one workspace.
  let message = client
      .messages()
      .create(params)
      .header("anthropic-workspace-id", "wrkspc_01AbCdEfGhJkLmNpQrStUvWx")
      .await?;
  println!("{:#?}", message.content);

  // Or set it once for every request from this client:
  let workspace_client = ClientBuilder::from_env()
      .default_header("anthropic-workspace-id", "wrkspc_01AbCdEfGhJkLmNpQrStUvWx")
      .build()?;
  ```
</CodeGroup>

If a request made with a key scoped to the organization leaves out the header, the API returns a 400 `invalid_request_error`:

```json JSON
{
  "type": "error",
  "error": {
    "type": "invalid_request_error",
    "message": "This API key is not scoped to a workspace, so this request must include the anthropic-workspace-id header with the ID of the workspace to use. Add the header, or use an API key that is scoped to a workspace."
  },
  "request_id": "req_011CSHoEeqs5C35K2UUqR7Fy"
}
```

The header itself can also cause an error:

* **A value that isn’t a valid workspace ID:** The API returns a 400 `invalid_request_error` with the message `anthropic-workspace-id header must be a valid workspace ID.`
* **A workspace outside the key’s reach:** The API returns a 404 `not_found_error` with the message ``Workspace `<uuid>` not found.``, which names the workspace by its UUID, not its `wrkspc_` ID. This happens, for example, when the workspace doesn’t exist or the key works only in another workspace. With a key scoped to the organization, the error can also mean that the key’s owner can’t access that workspace.
* **A workspace where the key’s owner has a role that doesn’t allow the request:** The API returns a 403 `permission_error` with a message such as `The account linked to this API key does not have permission for this endpoint.` For example, the Workspace User and Workspace Billing roles can’t send Messages requests.
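
A client can turn these errors into a hint for whoever reads the logs. The following sketch uses the error shape shown on this page. The `workspace_hint` function and its hint text are hypothetical, and matching on message text is an assumption that can break if the wording changes.

```python
import json
from typing import Optional


def workspace_hint(status: int, body: str) -> Optional[str]:
    """Hypothetical helper: a likely fix for a workspace-related error, or None."""
    error = json.loads(body)["error"]
    kind, message = error["type"], error["message"]
    # These status codes have other causes too, so check the message where possible.
    if status == 400 and kind == "invalid_request_error":
        if "anthropic-workspace-id" in message:
            return "Send a valid workspace ID in the anthropic-workspace-id header."
    if status == 404 and kind == "not_found_error" and message.startswith("Workspace"):
        return "Check that the workspace exists and that this key can reach it."
    if status == 403 and kind == "permission_error":
        return "Check the key owner's role in this workspace."
    return None


body = json.dumps({
    "type": "error",
    "error": {
        "type": "invalid_request_error",
        "message": "anthropic-workspace-id header must be a valid workspace ID.",
    },
})
print(workspace_hint(400, body))
# Send a valid workspace ID in the anthropic-workspace-id header.
```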

## Keep a key safe

Store API keys in a secrets manager, rotate them on a schedule, and disable or delete any key you think has leaked. The [API keys](https://platform.claude.com/keys/api-keys) page in the Claude Console has two ways to stop a key:

* **Disable** can be undone: **Re-enable** turns the key back on. You can’t re-enable a key while **Allow creating new API keys** is turned off (see [Who can create which key](https://platform.claude.com/docs/en/manage-claude/api-keys#who-can-create-which-key)).
* **Delete** is permanent.

The Admin API reports a disabled key’s `status` as `"inactive"`, and a re-enabled key’s as `"active"`. A deleted key still appears in [List API Keys](https://platform.claude.com/docs/en/api/organization/api_keys/list) with `status: "archived"`.
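
Because deleted keys stay in the list, an audit script has to check `status` before it counts a key as usable. This sketch groups keys you already fetched. The `group_by_state` function, the labels, the `id` field, and the sample keys are assumptions for illustration.

```python
from collections import defaultdict

# Admin API status -> a label that matches the Console action (labels are illustrative).
STATE = {"active": "enabled", "inactive": "disabled", "archived": "deleted"}


def group_by_state(keys: list[dict]) -> dict[str, list[str]]:
    """Hypothetical helper: key IDs grouped by state."""
    groups = defaultdict(list)
    for key in keys:
        # Keep any status not listed above as is instead of dropping the key.
        groups[STATE.get(key["status"], key["status"])].append(key["id"])
    return dict(groups)


# Made-up keys for illustration.
keys = [
    {"id": "key_a", "status": "active"},
    {"id": "key_b", "status": "inactive"},
    {"id": "key_c", "status": "archived"},
]
print(group_by_state(keys))
# {'enabled': ['key_a'], 'disabled': ['key_b'], 'deleted': ['key_c']}
```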

To limit how long a key stays usable if it leaks, set a [key expiration](https://platform.claude.com/docs/en/manage-claude/api-keys#key-expiration) when you create it. To limit where a leaked key works, turn on [IP allowlisting](https://platform.claude.com/docs/en/manage-claude/ip-allowlist), which is in beta.

## Replace a workspace key

A workspace key acts as no one, so it keeps working after the people who set it up have left. Replacing it ties access to an identity, which improves security and observability.

What to replace a workspace key with depends on where the code runs:

* **A workload with an identity provider:** Use Workload Identity Federation, which needs no long-lived key. See [Migrate from API keys](https://platform.claude.com/docs/en/manage-claude/workload-identity-federation#migrate-from-api-keys) on the Workload Identity Federation page.
* **Code that you run on your own computer:** Use CLI sign-in. See the Authentication page’s [Sign in with the CLI](https://platform.claude.com/docs/en/manage-claude/authentication#sign-in-with-the-cli) section.
* **Other code:** Use a personal or service account key.

If you need a new service account, an organization admin creates it on the [Service accounts](https://platform.claude.com/keys/service-accounts) page in the Claude Console. The admin also adds it to the workspace.

To replace a workspace key with a personal or service account key:

1. **Decide the key type.** This page’s [Key types](https://platform.claude.com/docs/en/manage-claude/api-keys#key-types) section says which to use.
2. **Create the new key.** Scope it to the old key’s workspace unless the integration needs more than one workspace. For a service account key, ask an organization admin to create it.
3. **Deploy the new key.** Replace the old key wherever the integration reads it, usually the `ANTHROPIC_API_KEY` environment variable or a secrets manager entry. For a key scoped to the organization, also send the `anthropic-workspace-id` header (see [Select a workspace](https://platform.claude.com/docs/en/manage-claude/api-keys#select-a-workspace)).
4. **Retire the old key.** Disable the workspace key on the [API keys](https://platform.claude.com/keys/api-keys) page in the Claude Console. Confirm that the integration’s requests still succeed, then delete the workspace key.
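
The order in the last step matters because disabling can be undone and deleting can’t. It can be sketched as follows. The `retire_old_key` function and its four callbacks are hypothetical stand-ins for the Console actions and your own health check.

```python
from typing import Callable


def retire_old_key(
    disable: Callable[[], None],
    requests_succeed: Callable[[], bool],
    delete: Callable[[], None],
    reenable: Callable[[], None],
) -> bool:
    """Hypothetical helper. Returns True if the old key was deleted."""
    disable()  # reversible
    if not requests_succeed():
        reenable()  # something still depends on the old key, so roll back
        return False
    delete()  # permanent, so it runs only after the check passes
    return True


steps = []
retire_old_key(
    disable=lambda: steps.append("disable"),
    requests_succeed=lambda: False,  # simulate a caller that still uses the old key
    delete=lambda: steps.append("delete"),
    reenable=lambda: steps.append("re-enable"),
)
print(steps)  # ['disable', 're-enable']
```

The rollback works only while **Allow creating new API keys** is turned on, so check that setting before you disable the old key.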

## Manage keys with the Admin API

Organization admins who automate key management can use the endpoints in the [Admin API reference](https://platform.claude.com/docs/en/api/organization), such as [List API Keys](https://platform.claude.com/docs/en/api/organization/api_keys/list) and [Retrieve API Key](https://platform.claude.com/docs/en/api/organization/api_keys/retrieve). For the credentials these endpoints accept, see [Admin API authentication](https://platform.claude.com/docs/en/manage-claude/admin-api#authentication). To get a Console Admin API key, see [Create a key for a Claude Console organization](https://platform.claude.com/docs/en/manage-claude/admin-api-keys#create-a-key-for-a-claude-console-organization).

These endpoints return a partly hidden hint of a key’s secret, never the secret itself. To get a key, create one on the [API keys](https://platform.claude.com/keys/api-keys) page in the Claude Console.
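
An inventory script might page through List API Keys and print each key’s hint. This sketch assumes cursor pagination with `data`, `has_more`, `last_id`, and an `after_id` parameter, and a hint field named `partial_key_hint`, so check the reference for the exact names. The `iter_keys` function, the `fetch_page` callback, and the sample pages are hypothetical.

```python
from typing import Callable, Iterator, Optional


def iter_keys(fetch_page: Callable[[Optional[str]], dict]) -> Iterator[dict]:
    """Hypothetical helper: yield every key across all pages."""
    after_id = None  # None requests the first page
    while True:
        # Assumed response fields: data, has_more, last_id.
        page = fetch_page(after_id)
        yield from page["data"]
        if not page["has_more"]:
            return
        after_id = page["last_id"]


# Made-up pages keyed by after_id, standing in for real HTTP calls.
pages = {
    None: {
        "data": [{"id": "key_a", "partial_key_hint": "hint-a"}],
        "has_more": True,
        "last_id": "key_a",
    },
    "key_a": {
        "data": [{"id": "key_b", "partial_key_hint": "hint-b"}],
        "has_more": False,
        "last_id": "key_b",
    },
}
for key in iter_keys(lambda after_id: pages[after_id]):
    print(key["id"], key["partial_key_hint"])
```

Passing the fetch step in as a function keeps the credentials in one place and lets you test the loop without network access.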

## Special cases

### If you use Claude Platform on AWS

Claude Platform on AWS uses its own keys, which you create in the AWS Console. To send one, see [API key authentication](https://platform.claude.com/docs/en/build-with-claude/claude-platform-on-aws#api-key-authentication) on the Claude Platform on AWS page.