---
title: Administering Claude
url: https://platform.claude.com/docs/en/manage-claude/administering-claude
description: Find out which kind of Claude organization you have, how its parts fit together, and where to start managing it.
---

The admin pages are for people who manage Claude for a company or team. They cover who can use your organization, what each member can do, what the organization spends, and what happens to its data. There are two kinds of organization: a Claude Console organization is for building with the Claude API, and a Claude Enterprise organization is for using Claude apps such as claude.ai. This page shows how an organization is arranged and where to start. To write code that calls Claude instead, see [Get started with Claude](https://platform.claude.com/docs/en/get-started).

## Which organization you have

The pages that apply to you depend on the kind of organization you have:

* **Claude Console organization:** You manage it in the [Claude Console](https://platform.claude.com/settings/organization).
* **Claude Enterprise organization:** You manage it from [Organization settings](https://claude.ai/admin-settings) in claude.ai.

A company with Claude Enterprise normally also has a **parent organization**. The parent holds linked organizations, which can be Claude Console or Claude Enterprise organizations. Single sign-on is set up once on the parent and covers every linked organization. Some features, such as the Compliance API, are also turned on once for the parent and apply to every linked organization. A Claude Console organization can also stand alone, with no parent.

![With Claude Enterprise, a parent organization holds linked organizations. A Claude Console organization holds workspaces.](https://platform.claude.com/docs/images/admin-organization-structure.svg)

In the diagram, the outer box is the parent organization, which comes with Claude Enterprise and is where single sign-on is set up. It holds two boxes. One is a Claude Enterprise organization, with members, chats, projects, and files. The other is a Claude Console organization, with members, service accounts, and Developer API keys. The Claude Console organization holds two more boxes: the default workspace, with files, batches, and limits, and other workspaces, with members, files, batches, and limits.
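
One way to picture this nesting is as a small data model. The following is a minimal sketch, not Anthropic’s data model: every class, field, and feature name in it is hypothetical.

```python
from dataclasses import dataclass, field
from typing import Optional


# Hypothetical model for illustration only; these names are not part of any API.
@dataclass
class ParentOrganization:
    features: set[str] = field(default_factory=set)  # turned on once, here
    linked: list["Organization"] = field(default_factory=list)

    def link(self, org: "Organization") -> None:
        """Attach a Console or Enterprise organization to this parent."""
        org.parent = self
        self.linked.append(org)


@dataclass
class Organization:
    name: str
    kind: str  # "console" or "enterprise"
    workspaces: list[str] = field(default_factory=list)
    # Excluded from repr and comparison to avoid a parent/child cycle.
    parent: Optional[ParentOrganization] = field(default=None, repr=False, compare=False)

    def __post_init__(self) -> None:
        # Every Console organization has a default workspace.
        if self.kind == "console" and "default" not in self.workspaces:
            self.workspaces.insert(0, "default")


def parent_level_feature_on(org: Organization, feature: str) -> bool:
    """Read a parent-level setting from a linked organization's parent."""
    return feature in org.parent.features


parent = ParentOrganization(features={"sso", "compliance_api"})
apps = Organization("apps", "enterprise")
api = Organization("api", "console")
parent.link(apps)
parent.link(api)

print(parent_level_feature_on(api, "compliance_api"))         # True
print(api.workspaces)                                         # ['default']
```

In this sketch, both linked organizations read the setting from the parent, so turning it on once covers them both.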

If you use Claude through a cloud platform, your cloud account’s access controls, such as identity and access management (IAM), determine who can use Claude. See your platform’s page, listed under [Claude API versus cloud platforms](https://platform.claude.com/docs/en/api/overview#claude-api-vs-cloud-platforms) on the API overview page.

## In a Claude Console organization

* **Members and roles:** Each member has one organization role, such as admin or developer, and a role in each workspace they can use. See the Admin API page’s [Organization roles and permissions](https://platform.claude.com/docs/en/manage-claude/admin-api#organization-roles-and-permissions) section and [Workspace roles and permissions](https://platform.claude.com/docs/en/manage-claude/workspaces#workspace-roles-and-permissions).
* **Workspaces:** Every organization has a default workspace. You can add more, such as one for each team or environment. A workspace you add can have its own members and its own spend and rate limits. Each request to Claude runs in one workspace, and the files and batches the request creates stay there.
* **Keys:** [Developer API keys](https://platform.claude.com/docs/en/manage-claude/api-keys) call Claude in one workspace or several. Console Admin API keys manage the whole organization, and only admins can create them. See [Admin API keys and tokens](https://platform.claude.com/docs/en/manage-claude/admin-api-keys).
* **Service accounts:** A service account is an identity for a program instead of a person. Code that uses Workload Identity Federation or a service account key acts as a service account. See the Workload Identity Federation page’s [Service accounts](https://platform.claude.com/docs/en/manage-claude/workload-identity-federation#service-accounts) section.
* **Usage and cost:** The Claude Console’s [Usage page](https://platform.claude.com/spending/api-usage) and [Cost page](https://platform.claude.com/spending/cost) show what the organization uses and spends.
* **Compliance:** After the [Compliance API](https://platform.claude.com/docs/en/manage-claude/compliance-api) is turned on, a newly created Console Admin API key can use it to read activity records. See [Query the Activity Feed](https://platform.claude.com/docs/en/manage-claude/compliance-activity-feed).
* **Data:** [Data residency](https://platform.claude.com/docs/en/manage-claude/data-residency) sets where inference runs and where data is stored. See [API and data retention](https://platform.claude.com/docs/en/manage-claude/api-and-data-retention) for how long Anthropic keeps data, including zero data retention.
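
The workspace, key, and compliance rules in this list can be sketched as two checks. This is a minimal sketch under stated assumptions, not how the platform enforces them: the class, function, workspace, and file names are hypothetical. It also assumes that a Console Admin API key created before the Compliance API was turned on cannot read activity records.

```python
from dataclasses import dataclass
from datetime import datetime
from typing import Optional


# Hypothetical types for illustration only; they are not SDK classes.
@dataclass(frozen=True)
class DeveloperKey:
    workspaces: frozenset[str]  # one workspace or several


@dataclass(frozen=True)
class ConsoleAdminKey:
    created_at: datetime


def record_request(
    key: DeveloperKey, workspace: str, filename: str, files: dict[str, list[str]]
) -> None:
    """Model one request: it runs in one workspace, and its file stays there."""
    if workspace not in key.workspaces:
        raise PermissionError(f"key cannot call Claude in workspace {workspace!r}")
    files.setdefault(workspace, []).append(filename)


def can_read_activity(key: ConsoleAdminKey, enabled_at: Optional[datetime]) -> bool:
    """Return True if the key was created after the Compliance API was turned on."""
    # Assumption: keys created earlier do not gain access retroactively.
    return enabled_at is not None and key.created_at > enabled_at


files: dict[str, list[str]] = {}
dev_key = DeveloperKey(frozenset({"default", "staging"}))
record_request(dev_key, "staging", "report.pdf", files)
print(files)  # {'staging': ['report.pdf']}

enabled_at = datetime(2025, 6, 1)  # example date
print(can_read_activity(ConsoleAdminKey(datetime(2025, 7, 1)), enabled_at))  # True
print(can_read_activity(ConsoleAdminKey(datetime(2025, 5, 1)), enabled_at))  # False
```

Even though the example key can use two workspaces, the file is recorded only in the workspace where the request ran.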

To set up a Claude Console organization by hand, start with [Workspaces](https://platform.claude.com/docs/en/manage-claude/workspaces). To choose how your code calls Claude, see [Authentication](https://platform.claude.com/docs/en/manage-claude/authentication).

## In a Claude Enterprise organization

* **Members and roles:** Each member has one Claude Enterprise organization role, such as primary owner, organization owner, or user. Groups, which connect members to custom roles, belong to the parent organization. See the User management page’s [Organization roles](https://platform.claude.com/docs/en/manage-claude/user-management#organization-roles) and [Groups and roles](https://platform.claude.com/docs/en/manage-claude/user-management#groups-and-roles) sections.
* **Usage:** The [Analytics dashboard](https://claude.ai/analytics) in claude.ai shows how people use Claude.
* **Compliance:** The [Compliance API](https://platform.claude.com/docs/en/manage-claude/compliance-api) reads activity records, chats, and files for audits.
* **Keys:** An Enterprise Admin API key manages the organization through the APIs its scopes cover. See [Create a key for a Claude Enterprise organization](https://platform.claude.com/docs/en/manage-claude/admin-api-keys#create-a-key-for-a-claude-enterprise-organization).
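
The way roles, groups, and key scopes relate can be sketched as a few lookups. This is a minimal sketch, and every member, group, custom role, and scope name in its code is hypothetical. A member in several groups gets the combined result of the custom roles of all of them, and an API call needs every scope it requires. For example, assigning the `managed` role needs both `write:members` and `write:rbac_groups`.

```python
from dataclasses import dataclass


# Hypothetical model for illustration only; these names are not part of any API.
@dataclass(frozen=True)
class Group:
    """Belongs to the parent organization and connects members to custom roles."""
    members: frozenset[str]
    custom_roles: frozenset[str]


def custom_roles_for(member: str, groups: list[Group]) -> set[str]:
    """Collect custom roles from every group the member is in."""
    # Roles from several groups are combined.
    roles: set[str] = set()
    for group in groups:
        if member in group.members:
            roles |= group.custom_roles
    return roles


def key_covers(key_scopes: set[str], required_scopes: set[str]) -> bool:
    """Return True if the key has every scope the API call requires."""
    # All required scopes must be present, not just one.
    return required_scopes <= key_scopes


# A dict maps each member to exactly one organization role.
org_roles = {"ana": "managed", "ben": "user"}

groups = [
    Group(frozenset({"ana", "ben"}), frozenset({"analyst"})),
    Group(frozenset({"ana"}), frozenset({"auditor"})),
]

print(org_roles["ana"], sorted(custom_roles_for("ana", groups)))
# managed ['analyst', 'auditor']
print(key_covers({"example-members-scope"}, {"example-compliance-scope"}))  # False
```

In this sketch, the organization role is a single value per member, while custom roles come through group membership. A member with the `managed` role gets permissions from the custom roles attached to their groups.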

To set up a Claude Enterprise organization, start in its [Organization settings](https://claude.ai/admin-settings) in claude.ai.

## Manage your organization from code

Get a credential first, then use the API that fits the job:

<CardGroup cols={2}>
  <Card title="Admin API keys and tokens" icon="key" href="https://platform.claude.com/docs/en/manage-claude/admin-api-keys">
    Get the credential a program uses to manage either kind of organization.
  </Card>

  <Card title="Usage and Cost Analytics API" icon="chart" href="https://platform.claude.com/docs/en/manage-claude/usage-cost-analytics-api">
    Report token usage and cost for either kind of organization.
  </Card>

  <Card title="Admin API" icon="settings" href="https://platform.claude.com/docs/en/manage-claude/admin-api">
    Manage a Claude Console organization’s members, workspaces, and Developer API keys.
  </Card>

  <Card title="User management" icon="building" href="https://platform.claude.com/docs/en/manage-claude/user-management">
    Manage a Claude Enterprise organization’s members and groups with the Admin API.
  </Card>

  <Card title="Analytics APIs" icon="gauge" href="https://platform.claude.com/docs/en/manage-claude/analytics-api">
    Report on Claude Code usage, or on how people use Claude in Claude Enterprise.
  </Card>

  <Card title="Compliance API" icon="shield" href="https://platform.claude.com/docs/en/manage-claude/compliance-api">
    Read activity records. In Claude Enterprise, also read chats and files.
  </Card>
</CardGroup>
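
As a minimal sketch of those two steps, the following code reads a Console Admin API key and lists a Claude Console organization’s members with the Admin API. The `build_admin_request` helper is hypothetical.

```python
import json
import os
import urllib.parse
import urllib.request

BASE_URL = "https://api.anthropic.com/v1/organizations"
API_VERSION = "2026-10-21"


def build_admin_request(resource: str, admin_key: str, **params: object) -> urllib.request.Request:
    """Hypothetical helper: build a GET request without sending it."""
    url = f"{BASE_URL}/{resource}"
    if params:
        url += "?" + urllib.parse.urlencode(params)
    # The key and version are sent in these two headers.
    headers = {"x-api-key": admin_key, "anthropic-version": API_VERSION}
    return urllib.request.Request(url, headers=headers, method="GET")


if __name__ == "__main__":
    # Step 1: get the credential.
    admin_key = os.environ.get("ANTHROPIC_ADMIN_KEY")
    if admin_key:
        # Step 2: call the API for the job. "users" lists members.
        request = build_admin_request("users", admin_key, limit=10)
        with urllib.request.urlopen(request, timeout=30) as response:
            print(json.dumps(json.load(response), indent=2))
    else:
        print("Set ANTHROPIC_ADMIN_KEY to send the request.")
```

Reading the key from the environment keeps it out of source control, which matters because a Console Admin API key manages the whole organization.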
