---
title: Admin API keys and tokens
url: https://platform.claude.com/docs/en/manage-claude/admin-api-keys
description: "Get the credential a program uses to manage your Claude Console or Claude Enterprise organization: an Admin API key or a token with the org:admin scope."
---

**Is this the key you need?** Admin API keys and tokens manage an organization. To call Claude instead, for example to send a message, see [Authentication](https://platform.claude.com/docs/en/manage-claude/authentication).

A program that holds an Admin API key or token can manage your organization. Depending on the credential, it can manage members, invites, and workspaces through the [Admin API](https://platform.claude.com/docs/en/manage-claude/admin-api), read activity records through the [Compliance API](https://platform.claude.com/docs/en/manage-claude/compliance-api), or report usage and cost through the [Usage and Cost Analytics API](https://platform.claude.com/docs/en/manage-claude/usage-cost-analytics-api). This page helps you choose the credential and get it.

Which credential you use depends on where you manage your organization: in the Claude Console (`platform.claude.com`) or in Claude Enterprise (`claude.ai`).

| Organization | Use | What it reaches |
| ----- | ----- | ----- |
| A Claude Console organization | A Console Admin API key or a token with the `org:admin` scope | The whole organization |
| A Claude Enterprise organization | An Enterprise Admin API key | What its scopes allow |

On Claude Models on Google Cloud (Anthropic managed) or Claude Platform on AWS, use that platform’s credentials instead of an Admin API key. For the Admin API endpoints you can call on those platforms, see [Cloud platforms](https://platform.claude.com/docs/en/manage-claude/admin-api#cloud-platforms) on the Admin API page. For the Activity Feed on those platforms, see [Set up the Compliance API](https://platform.claude.com/docs/en/manage-claude/compliance-api-access#set-up-the-compliance-api).

There are two kinds of API key, each named for its main job:

| Key | What it works with |
| ----- | ----- |
| **Developer API key** | The APIs that call Claude, such as Messages, Files, and Managed Agents |
| **Admin API key** | The APIs that manage and report on an organization, such as the [Admin API](https://platform.claude.com/docs/en/manage-claude/admin-api) and the [Compliance API](https://platform.claude.com/docs/en/manage-claude/compliance-api) |

An Admin API key can’t call Claude. The Claude Console calls a Developer API key an “API key” and lists these keys on its **API keys** page.

## Claude Console organizations

An individual Console account can’t create an Admin API key. To use the Admin API, set up an organization, as described in [Admin API availability](https://platform.claude.com/docs/en/manage-claude/admin-api#availability) on the Admin API page. Once you have an organization, either of two credentials can manage all of it:

* **A Console Admin API key** fits either an automated job with no [identity provider](https://platform.claude.com/docs/en/manage-claude/authentication#workload-identity-federation) or a tool that takes only a key. The key is a stored secret that belongs to the organization, not to a person. See [Create a key for a Claude Console organization](https://platform.claude.com/docs/en/manage-claude/admin-api-keys#create-a-key-for-a-claude-console-organization).
* **A token with the `org:admin` scope** fits either a person at a terminal or an automated job whose platform has an identity provider. The token is short-lived and acts as a person or a service account. With only this scope, it can’t call Claude. See [Get an access token with the `org:admin` scope](https://platform.claude.com/docs/en/manage-claude/admin-api-keys#get-a-token-with-the-org-admin-scope).

The two credentials differ in these ways:

* Only a Console Admin API key, not a token, reads the Compliance API’s Activity Feed. See [Query the Activity Feed](https://platform.claude.com/docs/en/manage-claude/compliance-activity-feed).
* Only a token with the `org:admin` scope manages service accounts and federation.
* By default, only a token can perform [sensitive actions](https://platform.claude.com/docs/en/manage-claude/sensitive-actions), such as inviting members.
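
These rules can be sketched as a small decision helper that checks the task first and the caller second. The function name and the labels it takes, such as `job-with-idp` and `activity-feed`, are hypothetical and aren’t part of the `ant` CLI. The sketch assumes the default setting for sensitive actions.

```bash
# Hypothetical helper: prints "key" or "token" for a Console organization.
# Usage: choose_console_credential <caller> [task]
choose_console_credential() {
  local caller="$1" task="${2:-other}"

  # Some tasks work with only one credential, whoever the caller is.
  case "$task" in
    activity-feed) echo "key"; return 0 ;;
    service-accounts | federation) echo "token"; return 0 ;;
    # Assumption: the organization keeps the default for sensitive actions.
    sensitive-action) echo "token"; return 0 ;;
  esac

  # For any other task, the caller decides.
  case "$caller" in
    person | job-with-idp) echo "token" ;;
    job-without-idp | key-only-tool) echo "key" ;;
    *) echo "unknown caller: $caller" >&2; return 2 ;;
  esac
}
```

For example, `choose_console_credential person activity-feed` prints `key`, because a token can’t read the Activity Feed even when a person makes the call.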

## Create a key for a Claude Console organization

Before you start:

* You need the admin role in a Claude Console organization. See the Admin API page’s [Organization roles and permissions](https://platform.claude.com/docs/en/manage-claude/admin-api#organization-roles-and-permissions) section.
* If the key needs to read the Activity Feed, enable the Compliance API before you create the key, as [Set up the Compliance API](https://platform.claude.com/docs/en/manage-claude/compliance-api-access#set-up-the-compliance-api) describes. A key created before you enabled the Compliance API can’t read the feed, so replace any such key with a new one.

<Steps>
  <Step title="Open Admin keys settings">
    Sign in to the Claude Console and go to the [Admin keys](https://platform.claude.com/keys/admin-keys) page (`platform.claude.com/keys/admin-keys`).
  </Step>

  <Step title="Create the key">
    <Warning>
      A key that you create while the [Safety Cases API](https://platform.claude.com/docs/en/manage-claude/enterprise-frontier-safeguards/safety-cases-api#get-access) is available to your organization can also read and respond to that organization’s Safety Cases. You can’t leave this access out, so limit who can create and hold a key.
    </Warning>

    Click **Create admin key**, name the key, select a [key expiration](https://platform.claude.com/docs/en/manage-claude/api-keys#key-expiration), and click **Add**.
  </Step>

  <Step title="Copy and store the secret">
    Copy the displayed secret, which starts with `sk-ant-admin01-`, and store it in your secrets manager. The full secret is shown only once.
  </Step>
</Steps>
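
Because the secret is shown only once, it can help to check that you copied the right value before you store it. This minimal sketch checks the `sk-ant-admin01-` prefix and then writes the secret to a file. The `store_admin_key` function is hypothetical, and the file is a stand-in for your secrets manager.

```bash
# Hypothetical helper: reads a secret from stdin, checks its prefix, and stores it.
# Usage: store_admin_key <destination-file>
store_admin_key() {
  local dest="$1" secret=""

  # read fails when the input has no trailing newline but still sets the variable.
  IFS= read -r secret || true

  case "$secret" in
    sk-ant-admin01-?*) ;;
    *) echo "Not a Console Admin API key." >&2; return 1 ;;
  esac

  # Assumption: a local file stands in for your secrets manager.
  # umask 077 makes a newly created file readable and writable only by you.
  (umask 077 && printf '%s\n' "$secret" > "$dest")
}
```

Reading the secret from standard input, rather than taking it as an argument, keeps it out of your shell history. The check covers only the prefix, so it doesn’t prove that the key is complete or valid.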

### What a Console Admin API key works with

A Console Admin API key manages the Claude Console organization it was created in. The key has no scopes to choose, so a program that holds it can call all of these APIs:

| API | Use it to |
| ----- | ----- |
| [Admin API](https://platform.claude.com/docs/en/manage-claude/admin-api) | Manage members, invites, workspaces, and [Developer API keys](https://platform.claude.com/docs/en/manage-claude/api-keys) |
| [Usage and Cost Analytics API](https://platform.claude.com/docs/en/manage-claude/usage-cost-analytics-api) | Report token usage and cost |
| [Usage and Cost API](https://platform.claude.com/docs/en/manage-claude/usage-cost-api) (legacy) | Report usage and cost |
| [Rate Limits API](https://platform.claude.com/docs/en/manage-claude/rate-limits-api) | Read your organization’s rate limits and set workspace limits |
| [Claude Code Analytics API](https://platform.claude.com/docs/en/manage-claude/claude-code-analytics-api) | Report on Claude Code productivity |
| [Compliance API Activity Feed](https://platform.claude.com/docs/en/manage-claude/compliance-activity-feed) | Read organization-wide activity events |
| [Safety Cases API](https://platform.claude.com/docs/en/manage-claude/enterprise-frontier-safeguards/safety-cases-api#get-access) | Read and respond to Safety Cases if you create the key while that API is available |

A Console Admin API key can also read the IP allowlist through endpoints that are in beta. See [Manage the IP allowlist with the Admin API](https://platform.claude.com/docs/en/manage-claude/ip-allowlist-api).

## Get an access token with the `org:admin` scope

How you get the token depends on who makes the calls:

* **A person at a terminal:** Sign in with the `ant` CLI and the `org:admin` scope, as the commands later in this section show.
* **An automated job whose platform has an identity provider:** Use [Workload Identity Federation](https://platform.claude.com/docs/en/manage-claude/workload-identity-federation) (WIF). An admin creates a federation rule that grants the `org:admin` scope. See [Bootstrap a workload to manage WIF](https://platform.claude.com/docs/en/manage-claude/wif-admin-api#bootstrap-a-workload-to-manage-wif) on the Manage WIF with the Admin API page.

A person needs the admin role to sign in with the `org:admin` scope. For the role a service account needs, see [Permission boundaries](https://platform.claude.com/docs/en/manage-claude/wif-reference#permission-boundaries) on the WIF reference page.

You need the latest version of the `ant` CLI. To check yours, compare the output of `ant --version` with the newest release on the CLI’s [GitHub releases page](https://github.com/anthropics/anthropic-cli/releases). To install the latest version, use one of these methods:

<Tabs noDeepLinks>
  <Tab title="curl (macOS, Linux, WSL)">
    ```bash
    curl -fsSL https://platform.claude.com/install/ant.sh | sh
    ```
  </Tab>

  <Tab title="Homebrew (macOS)">
    ```bash
    brew install anthropics/tap/ant
    ```
  </Tab>

  <Tab title="go install">
    You can also install the CLI from source with `go install`, which requires Go 1.26.11 or later.

    ```bash
    go install github.com/anthropics/anthropic-cli/v2/cmd/ant@latest
    ```

    `go install` places the binary in `$(go env GOPATH)/bin`. Add that directory to your `PATH` if it isn’t already there:

    ```bash
    export PATH="$PATH:$(go env GOPATH)/bin"
    ```
  </Tab>
</Tabs>
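
To script the version check, you could compare `ant --version` with the tag of the latest release from GitHub’s REST API. This is a sketch: the `ant_is_latest` function is hypothetical, and it assumes that both the CLI’s output and the release tag contain a version in `X.Y.Z` form.

```bash
# Hypothetical helper: succeeds only if the installed ant CLI matches the latest release.
ant_is_latest() {
  local installed latest

  # Assumption: the first X.Y.Z in the output is the CLI version.
  installed=$(ant --version | grep -oE '[0-9]+\.[0-9]+\.[0-9]+' | head -n 1)

  # Assumption: the tag_name field of the latest release contains an X.Y.Z version.
  latest=$(curl -fsSL \
    https://api.github.com/repos/anthropics/anthropic-cli/releases/latest |
    grep -o '"tag_name": *"[^"]*"' |
    grep -oE '[0-9]+\.[0-9]+\.[0-9]+' | head -n 1)

  if [ -z "$installed" ] || [ -z "$latest" ]; then
    echo "Could not read one of the versions." >&2
    return 2
  fi

  echo "installed=$installed latest=$latest"
  [ "$installed" = "$latest" ]
}
```

If `ant_is_latest` reports two different versions, install the latest release with one of the methods in the tabs.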

On Windows, you can install the CLI inside [Windows Subsystem for Linux (WSL)](https://learn.microsoft.com/windows/wsl/install) with the curl command. If you sign in with the CLI inside WSL, also run your code there so that it finds your sign-in.

Unlike a usual sign-in, which works in one workspace, an admin sign-in can make changes across your organization.

The following commands change environment variables, so run them in a shell that you keep for administration. They list your profiles, unset `ANTHROPIC_API_KEY`, sign in under a separate profile with the `org:admin` scope, and export the token. The `--admin` flag in the `ant auth login` command adds the `org:admin` scope to the scopes that a sign-in already requests.

The sign-in also makes the `admin` profile the CLI’s active profile, and that change applies to your other shells too. Until you switch back, clients in those shells that use the active profile, such as the `ant` CLI, can run as an admin.

```bash CLI
# List your profiles. An asterisk marks the active one.
# Note it, so that you can switch back later:
ant profile list

# Unset the API key variable.
# While that variable is set, the SDK and the CLI use the key and not the token:
unset ANTHROPIC_API_KEY

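# Sign in under a separate profile, with the org:admin scope added:
ant auth login --profile admin --admin

# Export the access token for the SDK and the CLI in this shell:
export ANTHROPIC_AUTH_TOKEN="$(ant auth print-credentials \
  --profile admin --access-token)"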
```

In this shell, the SDK and the `ant` CLI send the exported token on every call, whichever profile is active.

If the sign-in fails with `This organization doesn't allow signing in without an API key`, rerun the commands with `--scope "org:admin"` in place of `--admin`. The resulting token can manage your organization but can’t call Claude.
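
The sign-in and this fallback can be combined in one function. The `admin_sign_in` name is hypothetical. The sketch assumes that `ant` exits with a nonzero status when a command fails, and it retries after any failure rather than matching the error text.

```bash
# Hypothetical helper: signs in as an admin and exports the access token.
admin_sign_in() {
  local token

  # While this variable is set, the SDK and the CLI use the key and not the token.
  unset ANTHROPIC_API_KEY

  # Assumption: a failed sign-in returns a nonzero exit status.
  if ! ant auth login --profile admin --admin; then
    echo "Retrying with only the org:admin scope." >&2
    ant auth login --profile admin --scope "org:admin" || return 1
  fi

  # Assign first and export second, so that a failure here stops the function.
  token=$(ant auth print-credentials --profile admin --access-token) || return 1
  export ANTHROPIC_AUTH_TOKEN="$token"
}
```

Define and call the function in your administration shell. If you run it as a separate script, the exported token disappears when the script exits.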

For organization webhooks, sign in another way, as the [Sign in for organization webhooks](https://platform.claude.com/docs/en/manage-claude/admin-api-keys#sign-in-for-organization-webhooks) section describes.

### Renew the access token and clean up

The token in `ANTHROPIC_AUTH_TOKEN` is short-lived, and nothing updates the variable when the token expires. When requests start to return 401, follow these steps:

1. Rerun the `export` command, which gets a new token if the old one has expired.
2. If requests still return 401, sign in again with the same `ant auth login` command that you used, and rerun the `export` command.
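
These two steps can be sketched as a function that probes an endpoint and escalates only while it keeps getting a 401. The function names are hypothetical. The sketch assumes that you signed in under the `admin` profile with `--admin` and that you pass the URL of a read-only endpoint.

```bash
# Hypothetical helper: prints the HTTP status code of a GET request to the given URL.
probe_admin_url() {
  curl -s -o /dev/null -w '%{http_code}' \
    -H "Authorization: Bearer $ANTHROPIC_AUTH_TOKEN" \
    -H "anthropic-version: 2026-10-21" \
    "$1"
}

# Hypothetical helper: does the same work as the export command.
export_admin_token() {
  local token
  token=$(ant auth print-credentials --profile admin --access-token) || return 1
  export ANTHROPIC_AUTH_TOKEN="$token"
}

# Hypothetical helper. Usage: renew_admin_token <url>
renew_admin_token() {
  local url="$1"

  # Only a 401 triggers a renewal.
  [ "$(probe_admin_url "$url")" = "401" ] || return 0

  # Step 1: export the token again, which replaces an expired one.
  if export_admin_token && [ "$(probe_admin_url "$url")" != "401" ]; then
    return 0
  fi

  # Step 2: sign in again, then export the token.
  # Assumption: the original sign-in used --admin and not --scope.
  ant auth login --profile admin --admin || return 1
  export_admin_token || return 1
  [ "$(probe_admin_url "$url")" != "401" ]
}
```

If you signed in with `--scope "org:admin"` or under another profile name, change the `ant` commands to match.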

When you finish your admin work, undo what the sign-in commands changed. What to run for the active profile depends on whether you have a profile other than the one you signed in under:

* **You have another profile:** Switch back to the profile that was active before you signed in. If it was `default`, run `ant profile activate default`.
* **You have no other profile:** Run `ant auth logout --all` so that the profile you signed in under doesn’t stay active. The command revokes the tokens on the server and removes every profile and credential.

If you switched back, the profile you signed in under keeps its credential on disk. If you won’t need that credential for your next admin session, run `ant auth logout --profile` with the profile’s name, such as `admin`. That revokes its tokens on the server and deletes the credential.

The `unset` and `export` commands changed environment variables only in the shell where you ran them. To undo them, do one of these:

* Close that shell.
* To keep using the shell, unset `ANTHROPIC_AUTH_TOKEN`, and set `ANTHROPIC_API_KEY` again if you use it.
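
The cleanup can be gathered into one function, as in this sketch. The `admin_clean_up` name and its `--no-other-profile` argument are hypothetical. The sketch assumes that you signed in under the `admin` profile and don’t need its credential for your next session.

```bash
# Hypothetical helper.
# Usage: admin_clean_up <previous-profile>
#        admin_clean_up --no-other-profile
admin_clean_up() {
  case "${1:-}" in
    "")
      echo "Pass the previous profile name or --no-other-profile." >&2
      return 2
      ;;
    --no-other-profile)
      # Revokes the tokens and removes every profile and credential.
      ant auth logout --all || return 1
      ;;
    *)
      # Switch back, then revoke and delete the admin credential.
      # Assumption: the profile you signed in under is named "admin".
      ant profile activate "$1" || return 1
      ant auth logout --profile admin || return 1
      ;;
  esac

  # Undo the export in this shell. Set ANTHROPIC_API_KEY again yourself if you use it.
  unset ANTHROPIC_AUTH_TOKEN
}
```

For example, `admin_clean_up default` switches back to the `default` profile. The function requires an explicit argument before it runs `ant auth logout --all`, so a forgotten profile name can’t remove all of your profiles.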

### Sign in for organization webhooks

The [organization webhooks](https://platform.claude.com/docs/en/manage-claude/organization-webhooks) endpoints accept an `org:admin` token. The token must be scoped to the default workspace or to no workspace. See that page’s [Before you start](https://platform.claude.com/docs/en/manage-claude/organization-webhooks#before-you-begin) section. To get a token that isn’t scoped to a workspace, run the sign-in commands earlier on this page with two changes:

* In the `ant auth login` command, pass `--scope "org:admin"` in place of `--admin`.
* Use another profile name, such as `webhooks`, in both the `ant auth login` and `ant auth print-credentials` commands.

With only the `org:admin` scope, that profile can’t call Claude or run your usual commands.
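
With both changes applied, the sign-in might look like this sketch. The `webhooks_sign_in` function is a hypothetical wrapper, and it assumes that `ant` exits with a nonzero status when a command fails.

```bash
# Hypothetical helper: gets an org:admin token that isn't scoped to a workspace.
webhooks_sign_in() {
  local token

  # While this variable is set, the SDK and the CLI use the key and not the token.
  unset ANTHROPIC_API_KEY

  # Change 1: --scope "org:admin" replaces --admin.
  # Change 2: both ant commands use the "webhooks" profile.
  # Assumption: a failed command returns a nonzero exit status.
  ant auth login --profile webhooks --scope "org:admin" || return 1
  token=$(ant auth print-credentials --profile webhooks --access-token) || return 1
  export ANTHROPIC_AUTH_TOKEN="$token"
}
```

When you renew the token or clean up, use `webhooks` as the profile name.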

## Claude Enterprise organizations

In a Claude Enterprise organization, the Admin API and the Compliance API accept an Enterprise Admin API key. So does every other API listed on the [Enterprise Admin API key scopes](https://platform.claude.com/docs/en/manage-claude/enterprise-admin-api-key-scopes) page.

## Create a key for a Claude Enterprise organization

A key that holds only Compliance API scopes is also called a Compliance Access Key. A key that holds only `read:analytics` is also called an Analytics API key.

Before you start:

* You need the primary owner or organization owner role in a Claude Enterprise organization. See the User management page’s [Organization roles](https://platform.claude.com/docs/en/manage-claude/user-management#organization-roles) section.
* A primary owner can select any scope. An organization owner can select only Compliance API scopes and only on a key for their own organization. See [Who can select which scopes](https://platform.claude.com/docs/en/manage-claude/enterprise-admin-api-key-scopes#who-can-select-which-scopes) on the Enterprise Admin API key scopes page.
* If the key needs Compliance API scopes, first enable the Compliance API, as [Set up the Compliance API](https://platform.claude.com/docs/en/manage-claude/compliance-api-access#set-up-the-compliance-api) describes.
* If the key needs `read:analytics`, first get access to the Claude Enterprise Analytics API. See [Get access to the Claude Enterprise Analytics API](https://platform.claude.com/docs/en/manage-claude/analytics-api#get-access-to-the-claude-enterprise-analytics-api).

### Key access

A key that you create in claude.ai is for your organization only. For a key that works across all organizations under your parent organization, see [Keys under Centralized Management](https://platform.claude.com/docs/en/manage-claude/admin-api-keys#keys-under-centralized-management).

### Create the key in claude.ai

<Steps>
  <Step title="Choose the scopes">
    List every scope your program needs. For what a scope allows, see [Enterprise Admin API key scopes](https://platform.claude.com/docs/en/manage-claude/enterprise-admin-api-key-scopes). You can’t add a scope to the key later.
  </Step>

  <Step title="Open API settings">
    Sign in to claude.ai and open the [API settings](https://claude.ai/admin-settings/api-access) page (**API** under **Organization settings**). Find the **Keys** section.
  </Step>

  <Step title="Name the key and select its scopes">
    Click **Create key**, name the key, and select its scopes.
  </Step>

  <Step title="Create the key">
    Click **Create**. If the key has the `delete:compliance_user_data` scope, also click **Confirm and create key**.
  </Step>

  <Step title="Copy and store the secret">
    Copy the displayed secret, which starts with `sk-ant-api01-`, and store it in your secrets manager. The full secret is shown only once.
  </Step>
</Steps>

## Keys under Centralized Management

To create a key that works across all organizations under your parent organization, your parent organization must be enrolled in [Centralized Management](https://support.claude.com/en/articles/18232924-get-started-with-centralized-management) and include a Claude Enterprise organization. Otherwise, create a key in each organization. Existing keys from claude.ai or the Claude Console that work across all organizations keep that access.

Create and delete these keys on the [API keys page of admin.claude.com](https://admin.claude.com/api-keys), under **Identity and access**. The role you need depends on the key’s scopes:

* **Compliance API scopes:** parent organization owner
* **Group scopes only:** parent organization owner or admin

If the key replaces one with the `read:org_audit` scope, select `read:compliance_activities`, `read:compliance_user_data`, `read:compliance_org_data`, and `read:rbac_groups` instead. To read members, invites, or custom roles, also create a `read:members` key in each organization.
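
To plan the scopes for a replacement key, you could expand the old key’s scope list as in this sketch. The `plan_replacement_scopes` function is hypothetical. It only expands `read:org_audit` and leaves out any other scope in the list you give it.

```bash
# Hypothetical helper: prints the scopes to select in place of read:org_audit, one per line.
# Usage: plan_replacement_scopes <scope>...
plan_replacement_scopes() {
  local scope
  for scope in "$@"; do
    if [ "$scope" = "read:org_audit" ]; then
      # Four scopes replace read:org_audit.
      printf '%s\n' read:compliance_activities read:compliance_user_data \
        read:compliance_org_data read:rbac_groups
    fi
  done | awk '!seen[$0]++' # Drop duplicates and keep the first occurrence.
}
```

The output doesn’t include `read:members`, because that scope goes on a separate key in each organization.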

## Create a key for a parent organization

A `read:analytics` key at the parent organization level is available only with Centralized Management. The parent organization also needs at least one organization on the Claude Enterprise plan.

A parent organization owner or admin creates the key under **Identity and access** on the [API keys](https://admin.claude.com/api-keys) page of admin.claude.com. Click **Create key**, name the key, and select the `read:analytics` scope to [report usage and cost across the parent organization](https://platform.claude.com/docs/en/manage-claude/usage-cost-analytics-api#report-across-a-parent-organization).

## Use the key or access token

Send a key or a token in the `Authorization` header as `Bearer <credential>`. A key also works in the `x-api-key` header. Each API’s page has complete request examples.

If a key lacks a scope that an endpoint needs, the call fails with `403 Forbidden`. The error message names the scopes the endpoint accepts.
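
This minimal sketch sends a credential as a bearer value and surfaces the error message on a 403. The `admin_get` function and the `ADMIN_CREDENTIAL` variable are hypothetical. Check the API’s page for the URL and headers it needs. Reading a header with `-H @-` requires curl 7.55.0 or later.

```bash
# Hypothetical helper: sends a GET request with the key or token in ADMIN_CREDENTIAL.
# Usage: admin_get <url>
admin_get() {
  local url="$1" response code body

  # -H @- reads the header from stdin, which keeps the secret out of curl's arguments.
  # -w appends the HTTP status code on its own last line.
  response=$(printf 'Authorization: Bearer %s\n' "$ADMIN_CREDENTIAL" |
    curl -sS -H @- -H "anthropic-version: 2026-10-21" \
      -w '\n%{http_code}' "$url") || return 1

  code=$(printf '%s\n' "$response" | tail -n 1)
  body=$(printf '%s\n' "$response" | sed '$d')

  case "$code" in
    2??) printf '%s\n' "$body" ;;
    403)
      # For a missing scope, the error message names the scopes the endpoint accepts.
      printf 'Forbidden, check the scopes: %s\n' "$body" >&2
      return 1
      ;;
    *)
      printf 'HTTP %s: %s\n' "$code" "$body" >&2
      return 1
      ;;
  esac
}
```

Because the `Authorization` header works for both keys and tokens, the same function serves either credential. To send a key in the other header, change the `printf` format to `'x-api-key: %s\n'`.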

## Replace an Admin API key

An Enterprise Admin API key doesn’t expire. To replace a key of either kind, follow these steps:

1. **Create a new key.** Follow this page’s steps for your kind of organization. To replace a key that reads other organizations too, see [Keys under Centralized Management](https://platform.claude.com/docs/en/manage-claude/admin-api-keys#keys-under-centralized-management).

2. **Switch your program to the new key.** Check that its calls succeed.

3. **Delete the old key.** Where you delete it depends on its kind:

   * **Console Admin API key:** Delete it on the [Admin keys](https://platform.claude.com/keys/admin-keys) page in the Claude Console.
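   * **Enterprise Admin API key:** Delete it on the [API settings](https://claude.ai/admin-settings/api-access) page in claude.ai (**API** under **Organization settings**).
   * **Key created under Centralized Management:** Delete it on the [API keys page of admin.claude.com](https://admin.claude.com/api-keys), under **Identity and access**.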
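
One way to check the new key before you delete the old one is to call each read-only endpoint that your program uses. In this sketch, the `verify_new_key` function and the `NEW_ADMIN_KEY` variable are hypothetical.

```bash
# Hypothetical helper: succeeds only if every URL returns a 2xx status with the new key.
# Usage: verify_new_key <url>...
verify_new_key() {
  local url code failed=0

  if [ "$#" -eq 0 ]; then
    echo "Pass at least one URL." >&2
    return 2
  fi

  for url in "$@"; do
    # curl prints 000 when it gets no response, and the check below counts that as a failure.
    code=$(curl -s -o /dev/null -w '%{http_code}' \
      -H "x-api-key: $NEW_ADMIN_KEY" \
      -H "anthropic-version: 2026-10-21" \
      "$url") || true

    case "$code" in
      2??) echo "ok $url" ;;
      *) echo "failed ($code) $url"; failed=1 ;;
    esac
  done

  return "$failed"
}
```

The function sends only GET requests, so it can’t confirm write access. A 403 on an Enterprise Admin API key can mean a missing scope, and because you can’t add a scope later, the fix is to create another key.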