---
title: Enterprise Admin API key scopes
url: https://platform.claude.com/docs/en/manage-claude/enterprise-admin-api-key-scopes
description: See what Enterprise Admin API key scopes allow, who can select them, and which organizations a key reaches.
---

This page lists the scopes that an [Enterprise Admin API key](https://platform.claude.com/docs/en/manage-claude/admin-api-keys#create-a-key-for-a-claude-enterprise-organization) can hold, what each one allows, and who can select it.

## Who can select which scopes

* **[Primary owner](https://platform.claude.com/docs/en/manage-claude/user-management#organization-roles):** Can select any scope.
* **Organization owner:** Can select only Compliance API scopes, and only on a key for their own organization. For any other scope or organization, they need to ask the primary owner.
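
These two rules can be sketched as a local check, for example in an internal tool that routes key requests to the right person. This is a minimal sketch, not part of any Anthropic SDK. The `can_select_scope` function and the organization names are hypothetical, and the check covers only the two roles listed here.

```python
# The four Compliance API scopes listed on this page.
COMPLIANCE_SCOPES = frozenset({
    "read:compliance_activities",
    "read:compliance_user_data",
    "delete:compliance_user_data",
    "read:compliance_org_data",
})


def can_select_scope(role: str, scope: str, key_org: str, own_org: str) -> bool:
    """Hypothetical helper: can this role select `scope` on a key for `key_org`?"""
    if role == "primary_owner":
        return True
    if role == "owner":  # organization owner
        # Both conditions must hold: a Compliance API scope and the owner's own organization.
        return scope in COMPLIANCE_SCOPES and key_org == own_org
    raise ValueError(f"This check covers only primary_owner and owner, not {role!r}")


print(can_select_scope("owner", "read:compliance_activities", "org-a", "org-a"))  # True
print(can_select_scope("owner", "read:members", "org-a", "org-a"))  # False
```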

## Scopes by API

### Admin API user management

* `read:members`: List and look up members and invites; read roles and their permissions.
* `write:members`: Change member roles, remove members, [sign members out everywhere](https://platform.claude.com/docs/en/manage-claude/user-management#sign-a-member-out-everywhere) (in beta), and create and withdraw invites.
* `read:rbac_groups`: Read groups and their members.
* `write:rbac_groups`: Create, rename, and delete groups; add and remove group members.

For the endpoints these scopes cover, see [User management](https://platform.claude.com/docs/en/manage-claude/user-management).
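
One way to keep a key narrow is to list the tasks an integration performs and select only the scopes those tasks need. The following is a minimal sketch of that lookup for a few user management tasks. The task names and the `scopes_for` function are hypothetical labels, not endpoint names, and the sketch leaves out the `managed` role and invites that assign groups, which need two scopes together.

```python
# Hypothetical task labels, each mapped to the scope described for it on this page.
SCOPE_FOR_TASK = {
    "list_members": "read:members",
    "read_roles": "read:members",
    "change_member_role": "write:members",  # assumes a role other than `managed`
    "remove_member": "write:members",
    "withdraw_invite": "write:members",
    "list_group_members": "read:rbac_groups",
    "create_group": "write:rbac_groups",
    "remove_group_member": "write:rbac_groups",
}


def scopes_for(tasks: list[str]) -> list[str]:
    """Hypothetical helper: return the sorted, deduplicated scopes the tasks need."""
    return sorted({SCOPE_FOR_TASK[task] for task in tasks})


# An offboarding job that finds a member, removes them from groups, then removes them.
print(scopes_for(["list_members", "remove_group_member", "remove_member"]))
# ['read:members', 'write:members', 'write:rbac_groups']
```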

### Admin API project tags

* `read:project_tags`: Read your organization’s tags, each tag’s list of values, and the tags set on each project.
* `write:project_tags`: Add values to a tag’s list; set or remove the tags on each project.

Both scopes act on projects across your organization, private projects included.

The Admin API for project tags is in beta. To check which organizations can use project tags, see [Track spend by cost code with project tags](https://support.claude.com/en/articles/18251257-track-spend-by-cost-code-with-project-tags) in the Claude Help Center.

For the endpoints these scopes cover, see [Classify Claude Enterprise usage and cost with project tags](https://platform.claude.com/docs/en/manage-claude/project-tags).

### Admin API IP allowlist

* `read:ip_allowlist`: Read your organization’s IP allowlist.
* `write:ip_allowlist`: Read and replace your organization’s IP allowlist.

The [IP allowlist endpoints](https://platform.claude.com/docs/en/manage-claude/ip-allowlist-api) are in beta.
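
Because `write:ip_allowlist` includes read access, and `read:org_audit` also covers the read endpoint, three scopes can read the allowlist but only one can replace it. Here is a minimal sketch of that rule; the `ip_allowlist_access` function and the `"read"` and `"replace"` labels are hypothetical.

```python
# Any one of these scopes can read the allowlist.
READ_SCOPES = frozenset({"read:ip_allowlist", "write:ip_allowlist", "read:org_audit"})


def ip_allowlist_access(scopes: set[str]) -> set[str]:
    """Hypothetical helper: return what a key with these scopes can do to the allowlist."""
    access = set()
    if scopes & READ_SCOPES:
        access.add("read")
    if "write:ip_allowlist" in scopes:
        access.add("replace")  # only the write scope can replace the list
    return access


print(sorted(ip_allowlist_access({"write:ip_allowlist"})))  # ['read', 'replace']
print(sorted(ip_allowlist_access({"read:org_audit"})))  # ['read']
```

A key that reads the allowlist and then replaces it therefore needs only `write:ip_allowlist`.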

### Admin API Claude Academy enrollments

With the `read:academy` scope, a key can [read Claude Academy enrollments](https://platform.claude.com/docs/en/manage-claude/academy-enrollments), including members’ email addresses.

### Plugins API

* `read:plugins`: Read plugins and their settings, and download plugin files.
* `write:plugins`: Upload plugins and versions, choose which version members are served, delete plugins (members’ personal plugins included), and change installation settings.

For more on what each scope allows and which organizations it reads, see [Plugins API scopes](https://platform.claude.com/docs/en/manage-claude/plugins-api#scopes).

### Connectors API

* `read:connectors`: Read your organization’s connectors, what each custom role allows on them, members’ connector requests, and blocks.
* `write:connector_requests`: Approve and deny connector requests; set and remove blocks.

The Connectors API is in beta. For what its read endpoints return, see [Read connectors and connector requests](https://platform.claude.com/docs/en/manage-claude/compliance-org-data#read-connectors-and-connector-requests).
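
Besides `read:plugins` and `read:connectors`, two broader scopes on this page, `read:compliance_org_data` and `read:org_audit`, also cover the `GET` endpoints of the Plugins API and the Connectors API. The following is a minimal sketch of that overlap. The `can_call_get` function and the API labels are hypothetical. It assumes that each API’s own read scope covers all of its `GET` endpoints, and that `read:org_audit` reaches them whether or not the Compliance API is enabled.

```python
# Hypothetical API labels, each mapped to that API's own read scope.
OWN_READ_SCOPE = {
    "plugins": "read:plugins",
    "connectors": "read:connectors",
}


def can_call_get(api: str, scopes: set[str], compliance_api_enabled: bool) -> bool:
    """Hypothetical helper: can a key with these scopes call the API's GET endpoints?"""
    # Assumption: the API's own read scope covers all of its GET endpoints.
    if OWN_READ_SCOPE[api] in scopes:
        return True
    # Assumption: read:org_audit doesn't depend on the Compliance API for these two APIs.
    if "read:org_audit" in scopes:
        return True
    # Compliance API scopes work only while the Compliance API is enabled.
    return compliance_api_enabled and "read:compliance_org_data" in scopes


print(can_call_get("connectors", {"read:compliance_org_data"}, True))  # True
print(can_call_get("plugins", {"write:plugins"}, True))  # False
```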

### Claude Tag API

Claude Tag is Claude working as a teammate in Slack. A [Claude Tag Bundle](https://platform.claude.com/docs/en/manage-claude/claude-tag-api/bundles) is a named set of access, such as connectors and repositories, that Claude can use in a Slack channel or workspace.

* `read:claude_tag`: Read Claude Tag’s Slack settings and Bundles.
* `write:claude_tag`: Set up and remove channels; change settings; change Bundles’ instructions, repositories, plugins, credentials, and domains; and attach and detach Bundles.

For the endpoints these scopes cover, see [Claude Tag API](https://platform.claude.com/docs/en/manage-claude/claude-tag-api).

### Claude Code Managed Settings API

* `read:claude_code_managed_settings`: Read these settings:

  * Whether Claude Code managed settings apply organization-wide or by group, and the group order
  * Each group’s settings
  * The default settings for everyone else

* `write:claude_code_managed_settings`: Make these changes:

  * Change whether Claude Code managed settings apply organization-wide or by group, and change the group order
  * Create, replace, and delete each group’s settings
  * Set, replace, and clear the default settings

The [Claude Code Managed Settings API](https://platform.claude.com/docs/en/api/beta/organization/claude_code/managed_settings) is in beta. These scopes act only on the organization you create the key in.

### Spend Limits API

* `read:spend_limits`: Read the spend limit that applies to each member; read members’ increase requests.
* `write:spend_limits`: Set or clear per-user spend limits; approve or deny increase requests.

For the endpoints these scopes cover, see [Spend Limits API](https://platform.claude.com/docs/en/manage-claude/spend-limits-api).

### Analytics APIs

* `read:analytics`: Read reports through these APIs:

  * Engagement, adoption, cost, and usage reports through the [Claude Enterprise Analytics API](https://platform.claude.com/docs/en/manage-claude/analytics-api)
  * Token usage and cost reports through the [Usage and Cost Analytics API](https://platform.claude.com/docs/en/manage-claude/usage-cost-analytics-api)

### Compliance API

* `read:compliance_activities`: Read the [Activity Feed](https://platform.claude.com/docs/en/manage-claude/compliance-activity-feed).

* `read:compliance_user_data`: Read these records:

  * [Chats, files, projects, and artifacts](https://platform.claude.com/docs/en/manage-claude/compliance-content-data)
  * [Session transcripts](https://platform.claude.com/docs/en/manage-claude/compliance-sessions)
  * [Organization users](https://platform.claude.com/docs/en/manage-claude/compliance-org-data#list-organization-users)
  * [User preferences](https://platform.claude.com/docs/en/manage-claude/compliance-org-data#list-user-preferences) (in beta)
  * [Group members](https://platform.claude.com/docs/en/manage-claude/compliance-org-data#list-groups-and-members)

* `delete:compliance_user_data`: Delete chats, files, projects, project documents, and code artifacts, such as Claude Docs documents. Deleting a chat deletes its other artifacts, but not its code artifacts. See [Content that remains after a delete](https://platform.claude.com/docs/en/manage-claude/compliance-content-data#content-that-remains-after-a-delete) on the Retrieve and delete chats, files, and projects page.

* `read:compliance_org_data`: Read these records and call these endpoints:

  * [Organization metadata](https://platform.claude.com/docs/en/manage-claude/compliance-org-data): names, types, roles, and groups
  * Effective settings
  * [Security posture](https://platform.claude.com/docs/en/manage-claude/compliance-security-posture/results-reference)
  * Every Plugins API `GET` endpoint
  * Every [Connectors API](https://platform.claude.com/docs/en/manage-claude/compliance-org-data#read-connectors-and-connector-requests) `GET` endpoint (in beta)

These scopes work only while the Compliance API is enabled. For the endpoints they cover, see [Compliance API](https://platform.claude.com/docs/en/manage-claude/compliance-api).
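
A read succeeds only when the key holds the right scope and the Compliance API is enabled. The following is a minimal sketch of that check for some of the record types listed. The record labels and the `can_read_record` function are hypothetical, and the sketch considers only the Compliance API scopes, not `read:org_audit`.

```python
# Hypothetical record labels, each mapped to the read scope listed for it on this page.
READ_SCOPE_FOR_RECORD = {
    "activity_feed": "read:compliance_activities",
    "chats": "read:compliance_user_data",
    "session_transcripts": "read:compliance_user_data",
    "organization_users": "read:compliance_user_data",
    "group_members": "read:compliance_user_data",
    "organization_metadata": "read:compliance_org_data",
    "effective_settings": "read:compliance_org_data",
    "security_posture": "read:compliance_org_data",
}


def can_read_record(record: str, scopes: set[str], compliance_api_enabled: bool) -> bool:
    """Hypothetical helper: ignores read:org_audit and checks Compliance API scopes only."""
    if not compliance_api_enabled:
        return False  # none of these scopes work while the Compliance API is off
    return READ_SCOPE_FOR_RECORD[record] in scopes


org_only = {"read:compliance_org_data"}
print(can_read_record("organization_metadata", org_only, True))  # True
print(can_read_record("group_members", org_only, True))  # False
```

Groups fall under two scopes: `read:compliance_org_data` covers the groups themselves as organization metadata, while `read:compliance_user_data` covers their members.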

### Across several APIs

* `read:org_audit`: Call these endpoints:

  * Every read endpoint of Admin API user management
  * Every read endpoint of the Compliance API
  * Every Plugins API `GET` endpoint
  * Every [Connectors API](https://platform.claude.com/docs/en/manage-claude/compliance-org-data#read-connectors-and-connector-requests) `GET` endpoint (in beta)
  * The [IP allowlist](https://platform.claude.com/docs/en/manage-claude/ip-allowlist-api) read endpoint (in beta)

In organizations where the Compliance API is enabled, a key with this scope can read members’ chats, files, projects, artifacts, and session transcripts.

`read:org_audit` is read-only and meant for security audits. It doesn’t cover the other APIs on this page, such as the Spend Limits API or the Analytics APIs.
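
Before relying on `read:org_audit` alone, it can help to check an audit job’s planned calls against what the scope covers. This is a minimal sketch, assuming the Compliance API is enabled. The API labels, the `(api, action)` pairs, and the `calls_needing_other_scopes` function are hypothetical.

```python
# Hypothetical labels for the APIs whose read endpoints read:org_audit covers.
AUDIT_READABLE_APIS = frozenset({
    "user_management",
    "compliance",  # assumption: the Compliance API is enabled
    "plugins",
    "connectors",
    "ip_allowlist",
})


def calls_needing_other_scopes(calls: list[tuple[str, str]]) -> list[tuple[str, str]]:
    """Hypothetical helper: return the (api, action) calls read:org_audit doesn't cover."""
    return [
        (api, action)
        for api, action in calls
        # The scope is read-only and limited to the listed APIs.
        if action != "read" or api not in AUDIT_READABLE_APIS
    ]


planned = [("compliance", "read"), ("spend_limits", "read"), ("plugins", "write")]
print(calls_needing_other_scopes(planned))
# [('spend_limits', 'read'), ('plugins', 'write')]
```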

## Scopes that work together or have limits

* **Scopes from several APIs:** One key can hold scopes from several APIs, such as `read:analytics` and `read:spend_limits`.
* **Write and delete scopes:** Except for `write:ip_allowlist`, the write and delete scopes on this page don’t cover read endpoints. To call read endpoints too, also select the matching read scope, such as `read:plugins` with `write:plugins`.
* **The `managed` role:** To assign the [`managed` role](https://platform.claude.com/docs/en/manage-claude/user-management#organization-roles) on a role change or an invite, select both `write:members` and `write:rbac_groups`. The same pair of scopes lets a key assign groups on an invite.
* **Security posture attestations:** A key with `read:org_audit`, or with both `read:compliance_user_data` and `read:compliance_org_data`, can also read who made a [Security posture attestation](https://platform.claude.com/docs/en/manage-claude/compliance-security-posture/results-reference#who-attested-and-comments), as long as the endpoint returns that information for the organization.
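
These rules can be sketched as checks on a set of scopes before you create a key. This is a minimal sketch with hypothetical function names. It assumes that each write or delete scope pairs with the read scope listed in the same section (including `write:connector_requests` with `read:connectors`), and it ignores reads that broader scopes such as `read:org_audit` already cover.

```python
# Assumption: each write or delete scope pairs with the read scope in the same section.
# write:ip_allowlist is absent because it already includes read access.
READ_SCOPE_FOR = {
    "write:members": "read:members",
    "write:rbac_groups": "read:rbac_groups",
    "write:project_tags": "read:project_tags",
    "write:plugins": "read:plugins",
    "write:connector_requests": "read:connectors",
    "write:claude_tag": "read:claude_tag",
    "write:claude_code_managed_settings": "read:claude_code_managed_settings",
    "write:spend_limits": "read:spend_limits",
    "delete:compliance_user_data": "read:compliance_user_data",
}


def missing_read_scopes(scopes: set[str]) -> list[str]:
    """Hypothetical helper: paired read scopes that the key doesn't hold."""
    paired = {READ_SCOPE_FOR[s] for s in scopes if s in READ_SCOPE_FOR}
    return sorted(paired - scopes)


def can_assign_managed_role(scopes: set[str]) -> bool:
    """Hypothetical helper: both write scopes are required."""
    return {"write:members", "write:rbac_groups"} <= scopes


def can_read_attester(scopes: set[str]) -> bool:
    """Hypothetical helper: checks scopes only, not whether the endpoint returns the attester."""
    both = {"read:compliance_user_data", "read:compliance_org_data"}
    return "read:org_audit" in scopes or both <= scopes


key = {"write:plugins", "write:ip_allowlist", "write:members"}
print(missing_read_scopes(key))  # ['read:members', 'read:plugins']
print(can_assign_managed_role(key))  # False
```

A missing read scope matters only if the integration calls read endpoints, so treat the result as a prompt to review rather than an error.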

## Which organizations a key reaches

Most scopes act only on the organization you create the key in. A Claude Enterprise organization normally belongs to a [parent organization](https://platform.claude.com/docs/en/manage-claude/administering-claude#which-organization-you-have), which can hold several linked organizations. Keys with Compliance API, group, or audit scopes can reach further:

* **Compliance API scopes:** On a new key, these scopes reach all linked organizations only if you create the key at admin.claude.com. See [Keys under Centralized Management](https://platform.claude.com/docs/en/manage-claude/admin-api-keys#keys-under-centralized-management).
* **Group scopes (`read:rbac_groups` and `write:rbac_groups`):** These scopes act on groups. Groups belong to the parent organization, and its linked organizations share them. For which keys can hold these scopes, see [Groups and roles](https://platform.claude.com/docs/en/manage-claude/user-management#groups-and-roles) on the User management page.
* **Audit scope (`read:org_audit`):** Only the primary owner can create a key with this scope. A new key reaches only the organization you create it in. A key that reaches all linked organizations can read the Compliance API of every linked organization, and the Plugins API of any linked organization that has access to that API. See [Reading another organization under the same parent](https://platform.claude.com/docs/en/manage-claude/plugins-api#reading-another-organization-under-the-same-parent) on the Plugins API page.
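
For a new key, these rules can be sketched as a lookup from scope to reach. This is a minimal sketch; the `Reach` enum and the `new_key_reach` function are hypothetical. It assumes that Compliance API scopes on a key created anywhere other than admin.claude.com reach only the organization you create the key in, and that every scope not called out here does the same.

```python
from enum import Enum


class Reach(Enum):
    """Hypothetical labels for what a scope acts on."""
    CREATING_ORG = "the organization you create the key in"
    ALL_LINKED_ORGS = "all linked organizations"
    SHARED_GROUPS = "the parent organization's groups, shared by its linked organizations"


COMPLIANCE_SCOPES = frozenset({
    "read:compliance_activities",
    "read:compliance_user_data",
    "delete:compliance_user_data",
    "read:compliance_org_data",
})
GROUP_SCOPES = frozenset({"read:rbac_groups", "write:rbac_groups"})


def new_key_reach(scope: str, created_at_admin_claude_com: bool) -> Reach:
    """Hypothetical helper: what `scope` reaches on a newly created key."""
    if scope in COMPLIANCE_SCOPES and created_at_admin_claude_com:
        return Reach.ALL_LINKED_ORGS
    if scope in GROUP_SCOPES:
        return Reach.SHARED_GROUPS
    # read:org_audit on a new key lands here.
    # Assumption: so do Compliance API scopes created elsewhere and all other scopes.
    return Reach.CREATING_ORG


print(new_key_reach("read:compliance_activities", True).name)  # ALL_LINKED_ORGS
print(new_key_reach("read:org_audit", False).name)  # CREATING_ORG
```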