---
title: Sensitive actions in the Admin API
url: https://platform.claude.com/docs/en/manage-claude/sensitive-actions
description: Look up which Admin API requests need an access token by default, which credentials can manage admins, and what to do about the errors.
---

In a Claude Console organization, some [Admin API](https://platform.claude.com/docs/en/manage-claude/admin-api) requests are sensitive actions: they can change who has access, weaken your organization’s protections, or move its data. Send them with an [access token that has the `org:admin` scope](https://platform.claude.com/docs/en/manage-claude/admin-api-keys#get-a-token-with-the-org-admin-scope). The token is short-lived, which limits the harm if it leaks.

## Requests that are sensitive actions

To keep the lists short, each path starts after `https://api.anthropic.com/v1/organizations`. For example, `POST /invites` stands for `POST https://api.anthropic.com/v1/organizations/invites`. The one exception is the user profile request, whose path is shown in full because it isn’t under `/v1/organizations`.
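
The following minimal sketch applies this path convention and attaches an access token to a request. It builds the request without sending it. The helper names are hypothetical.

```python
import json
import urllib.request

API_ROOT = "https://api.anthropic.com"


def full_url(path: str) -> str:
    """Hypothetical helper: expand a listed path into a full URL."""
    if path.startswith("/v1/"):  # The user profile path is already shown in full.
        return API_ROOT + path
    return f"{API_ROOT}/v1/organizations{path}"


def build_request(method: str, path: str, token: str, body=None):
    """Hypothetical helper: build, but don't send, a request that uses a token."""
    headers = {
        "Authorization": f"Bearer {token}",
        "anthropic-version": "2026-10-21",
    }
    data = None
    if body is not None:
        data = json.dumps(body).encode("utf-8")
        headers["Content-Type"] = "application/json"
    return urllib.request.Request(
        full_url(path), data=data, headers=headers, method=method
    )


# The token is a placeholder.
invite = build_request(
    "POST",
    "/invites",
    "example-token",
    {"email": "new.member@example.com", "role": "developer"},
)
print(invite.get_method(), invite.full_url)
# POST https://api.anthropic.com/v1/organizations/invites
```

To send the request, you could pass it to `urllib.request.urlopen` with a real token in place of the placeholder.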

### People and access

These requests change who has access:

* **Invite someone:** `POST /invites`
* **Change a member’s role:** `POST /users/{user_id}`
* **Remove a member:** `DELETE /users/{user_id}`
* **Add a workspace member:** `POST /workspaces/{workspace_id}/members`
* **Change a workspace member’s role:** `POST /workspaces/{workspace_id}/members/{user_id}`
* **Remove a workspace member:** `DELETE /workspaces/{workspace_id}/members/{user_id}`
* **Enable an API key:** `POST /api_keys/{api_key_id}/enable`, or `POST /api_keys/{api_key_id}` with `"status": "active"`
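
Enabling an API key has two forms, and the second depends on the request body as well as the path. This sketch shows one way to recognize both. The function name and the key ID are hypothetical, and the `"inactive"` status is an assumed value used only for contrast.

```python
import re


def enables_api_key(method: str, path: str, body=None) -> bool:
    """Hypothetical helper: True if the request enables an API key."""
    if method != "POST":
        return False
    # The dedicated endpoint matches regardless of the body.
    if re.fullmatch(r"/api_keys/[^/]+/enable", path):
        return True
    # The update endpoint matches only when it sets the status to active.
    if re.fullmatch(r"/api_keys/[^/]+", path):
        return (body or {}).get("status") == "active"
    return False


# "key_1" is a hypothetical ID, and "inactive" is an assumed status value.
print(enables_api_key("POST", "/api_keys/key_1/enable"))  # True
print(enables_api_key("POST", "/api_keys/key_1", {"status": "active"}))  # True
print(enables_api_key("POST", "/api_keys/key_1", {"status": "inactive"}))  # False
```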

### Storage and encryption

These requests change where your data is stored or how it’s protected:

* **Create or change an [external key](https://platform.claude.com/docs/en/manage-claude/cmek-admin-api):** `POST /external_keys` or `POST /external_keys/{external_key_id}`
* **Set a workspace’s external key:** `POST /workspaces` or `POST /workspaces/{workspace_id}`, with `external_key_id`
* **Create, change, or activate [External Storage](https://platform.claude.com/docs/en/manage-claude/enterprise-frontier-safeguards/external-storage):** `POST /external_storage`, `POST /external_storage/{external_storage_id}`, or `POST /external_storage/{external_storage_id}/activate`
* **Set a workspace’s External Storage or [human review](https://platform.claude.com/docs/en/manage-claude/enterprise-frontier-safeguards/human-review-and-access-transparency):** `POST /workspaces` or `POST /workspaces/{workspace_id}`, with `inference_data_privacy`
* **Archive a workspace that has External Storage attached:** `POST /workspaces/{workspace_id}/archive`
* **Set the encryption keys or buckets for [Claude Models on Google Cloud (Google managed)](https://platform.claude.com/docs/en/manage-claude/enterprise-frontier-safeguards/setup-google-cloud-agent-platform):** `POST /providers/google/projects/{project_number}/data_controls`
* **Set the encryption keys or buckets for one user profile:** `POST /v1/user_profiles/{user_profile_id}/providers/google/data_controls`. For this request, the token needs the `user:developer` or `workspace:developer` scope instead of `org:admin`.
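
Two details in this list are easy to miss in a script: creating or updating a workspace is listed only with certain fields, and the user profile request takes a different scope. The sketch below checks both. The helper names, IDs, and the `name` field are hypothetical, and it assumes that `external_key_id` and `inference_data_privacy` are top-level fields of the JSON body.

```python
import re

# Assumption: both fields sit at the top level of the request body.
SENSITIVE_WORKSPACE_FIELDS = {"external_key_id", "inference_data_privacy"}
USER_PROFILE_PATH = r"/v1/user_profiles/[^/]+/providers/google/data_controls"


def sensitive_workspace_fields(path: str, body: dict) -> set:
    """Hypothetical helper: fields that make a workspace POST sensitive."""
    if not re.fullmatch(r"/workspaces(/[^/]+)?", path):
        return set()
    return SENSITIVE_WORKSPACE_FIELDS & set(body)


def accepted_scopes(path: str) -> set:
    """Hypothetical helper: the token needs one of the returned scopes."""
    if re.fullmatch(USER_PROFILE_PATH, path):
        return {"user:developer", "workspace:developer"}
    return {"org:admin"}


# The IDs and the "name" field are hypothetical.
body = {"name": "Research", "external_key_id": "key_1"}
print(sensitive_workspace_fields("/workspaces/ws_1", body))  # {'external_key_id'}
print(accepted_scopes("/external_keys"))  # {'org:admin'}
```

The archive request can’t be classified from its path and body alone, because it depends on whether the workspace has External Storage attached.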

### Security and monitoring

These requests affect how your organization is protected or monitored:

* **Replace the [IP allowlist](https://platform.claude.com/docs/en/manage-claude/ip-allowlist-api):** `POST /ip_allowlist`
* **Turn the [Compliance API](https://platform.claude.com/docs/en/manage-claude/compliance-api) on or off:** `POST /compliance_settings`
* **Add, change, or delete an [OpenTelemetry destination](https://platform.claude.com/docs/en/manage-claude/opentelemetry/api#admin-api-and-cli):** `POST /telemetry_destinations`, `POST /telemetry_destinations/{destination_id}`, or `DELETE /telemetry_destinations/{destination_id}`
* **Add or remove a workspace on an OpenTelemetry destination:** `POST /telemetry_destinations/{destination_id}/workspaces/{workspace_id}` or `DELETE /telemetry_destinations/{destination_id}/workspaces/{workspace_id}`
* **Test an OpenTelemetry destination:** `POST /telemetry_destinations/{destination_id}/test`
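
To find scripts that make these requests, you could match their methods and paths against the templates in this list. This is a minimal sketch with hypothetical helper names and IDs, and it assumes that each placeholder fills exactly one path segment.

```python
import re

SECURITY_ROUTES = [
    ("POST", "/ip_allowlist"),
    ("POST", "/compliance_settings"),
    ("POST", "/telemetry_destinations"),
    ("POST", "/telemetry_destinations/{destination_id}"),
    ("DELETE", "/telemetry_destinations/{destination_id}"),
    ("POST", "/telemetry_destinations/{destination_id}/workspaces/{workspace_id}"),
    ("DELETE", "/telemetry_destinations/{destination_id}/workspaces/{workspace_id}"),
    ("POST", "/telemetry_destinations/{destination_id}/test"),
]


def compile_template(template: str):
    """Hypothetical helper: turn a path template into a regular expression."""
    literals = re.split(r"\{[^}]+\}", template)
    # Assumption: a placeholder is one segment, so it can't contain a slash.
    return re.compile("[^/]+".join(re.escape(part) for part in literals))


COMPILED = [(method, compile_template(path)) for method, path in SECURITY_ROUTES]


def is_security_action(method: str, path: str) -> bool:
    """Hypothetical helper: True if both the method and the path match a route."""
    return any(m == method and pattern.fullmatch(path) for m, pattern in COMPILED)


# "dest_1" is a hypothetical ID.
print(is_security_action("POST", "/telemetry_destinations/dest_1/test"))  # True
print(is_security_action("GET", "/ip_allowlist"))  # False
```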

## Credentials for managing admins

Only some credentials can invite an admin, give a member the admin role, or change or remove an admin.

| Credential | Can it manage admins? |
| ----- | ----- |
| Access token that you get by signing in with the `ant` CLI | Yes, if you’re an admin. If [IP allowlisting](https://platform.claude.com/docs/en/manage-claude/ip-allowlist) is on, use the token from an address on the list. |
| Access token from a [federation rule](https://platform.claude.com/docs/en/manage-claude/workload-identity-federation) with the `org:admin` scope | No |
| API key | Only if an admin turns on the [exception for API keys](https://platform.claude.com/docs/en/manage-claude/sensitive-actions#allow-api-keys). For a personal key or service account key, the linked account must also be an admin. |

If a request that you send with one of these credentials returns a 400 error, see [Errors for sensitive actions](https://platform.claude.com/docs/en/manage-claude/sensitive-actions#errors).
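
The table can be read as a set of conditions. The sketch below models only what the table states, so treat it as a checklist and not as the check that the API runs. The credential labels, the function, and its parameters are all hypothetical.

```python
def can_manage_admins(
    kind: str,
    *,
    account_is_admin: bool = False,
    ip_allowlisting_on: bool = False,
    ip_on_list: bool = False,
    api_key_exception_on: bool = False,
) -> bool:
    """Hypothetical helper that mirrors the table. The labels are made up."""
    if kind == "cli_token":
        # The address matters only when IP allowlisting is on.
        return account_is_admin and (not ip_allowlisting_on or ip_on_list)
    if kind == "federation_token":
        return False  # Not even with the org:admin scope.
    if kind in ("personal_key", "service_account_key"):
        return api_key_exception_on and account_is_admin
    if kind == "console_admin_key":
        # No linked user or service account, so only the exception applies.
        return api_key_exception_on
    raise ValueError(f"unknown credential kind: {kind}")


print(can_manage_admins("cli_token", account_is_admin=True))  # True
print(can_manage_admins("personal_key", api_key_exception_on=True))  # False
```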

<Warning>
  Some scripts copy members and their roles to your organization from another system, such as an identity provider or an HR system. If a script’s credential can manage admins, check how the script treats existing admins, because it can remove them or take away their admin role.
</Warning>
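
One way to limit this risk is to have the script set aside any change that involves an admin, so a person can review it first. This sketch only plans the requests for existing members: it doesn’t send them or handle invites. The function and user IDs are hypothetical, and the role names and the `role` body field are assumptions.

```python
def plan_sync(current: dict, source: dict):
    """Hypothetical helper: split changes into (apply_now, needs_review).

    Both arguments map a user ID to a role.
    """
    apply_now, needs_review = [], []
    for user_id, role in current.items():
        wanted = source.get(user_id)
        if wanted == role:
            continue  # Already in sync.
        if wanted is None:
            change = ("DELETE", f"/users/{user_id}", None)
        else:
            # Assumption: the body field is named "role".
            change = ("POST", f"/users/{user_id}", {"role": wanted})
        # Hold removals, demotions, and promotions that involve an admin.
        if "admin" in (role, wanted):
            needs_review.append(change)
        else:
            apply_now.append(change)
    return apply_now, needs_review


# Hypothetical user IDs and assumed role names. The source system omits u1.
current = {"u1": "admin", "u2": "user", "u3": "developer"}
source = {"u2": "developer", "u3": "developer"}
apply_now, needs_review = plan_sync(current, source)
print(apply_now)  # [('POST', '/users/u2', {'role': 'developer'})]
print(needs_review)  # [('DELETE', '/users/u1', None)]
```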

## Errors for sensitive actions

When a response includes an error code, it’s in the `error.details.error_code` field.

* **403 with `api_key_sensitive_actions_disabled`:** You sent an API key. Send an access token instead and unset `ANTHROPIC_API_KEY`. When both a key and a token are set, the SDK and the `ant` CLI send the key.
* **400 with `cannot_remove_last_rbac_role`:** The request would leave your organization without an admin. Make someone else an admin first.
* **400 with no code, on a request about an admin:** Check that your credential and the address that you send it from meet the conditions in [Credentials for managing admins](https://platform.claude.com/docs/en/manage-claude/sensitive-actions#manage-admins). If they do, your organization might not support managing admins through the API. Try the Claude Console instead.
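
A script can map these errors to a next step by reading the status and the code together. This is a minimal sketch: the function and its messages are hypothetical.

```python
import json


def next_step(status: int, raw_body: str, about_admin: bool = False) -> str:
    """Hypothetical helper: suggest what to do about an error response."""
    error = json.loads(raw_body).get("error") or {}
    code = (error.get("details") or {}).get("error_code")

    if status == 403 and code == "api_key_sensitive_actions_disabled":
        return "Unset ANTHROPIC_API_KEY and send an access token."
    if status == 400 and code == "cannot_remove_last_rbac_role":
        return "Make someone else an admin first."
    if status == 400 and code is None and about_admin:
        return "Check the credential and address, then try the Claude Console."
    return "Not one of the errors for sensitive actions."


# A trimmed example body that holds only the field read above.
raw = '{"error": {"details": {"error_code": "cannot_remove_last_rbac_role"}}}'
print(next_step(400, raw))  # Make someone else an admin first.
```

The caller passes `about_admin` because a 400 response with no code might have another cause, such as an invalid request body.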

## Exception for API keys

By default, no type of API key can perform sensitive actions. An admin can make an exception if a tool can’t send an access token or if an automated job has to manage admins.

<Warning>
  With the exception on, someone who finds a leaked key can perform sensitive actions too. For example, they could use a Console Admin API key to invite themselves as an admin, and deleting the key wouldn’t remove them.
</Warning>

To make the exception, turn on **Allow API keys to perform sensitive actions** on the [Security](https://platform.claude.com/settings/security) page in the Claude Console. Anthropic turned this setting on in some organizations to keep existing scripts working, so check whether it’s on in yours. Turn it off once nothing needs it.

The Compliance API’s [Activity Feed](https://platform.claude.com/docs/en/manage-claude/compliance-activity-feed) records a change to this setting as an `api_key_sensitive_actions_enabled` update in `claude_organization_settings_updated`.

Even with the setting on, a Console Admin API key can’t do any of the following, because the key doesn’t belong to a user or service account:

* Set a workspace’s External Storage or human review
* Add, change, or delete an OpenTelemetry destination, or change which workspaces it covers
* Send the `data_controls` requests

For these requests, use an access token. If your tool takes only an API key, use a personal key or service account key that’s scoped to the organization. See [Key types](https://platform.claude.com/docs/en/manage-claude/api-keys#key-types).
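
A tool that uses a Console Admin API key could check for these requests before it sends them. The sketch below pairs the three limits with the paths listed earlier on this page. The function and IDs are hypothetical, and it assumes that `inference_data_privacy` is a top-level body field.

```python
import re


def blocked_for_console_admin_key(method: str, path: str, body=None) -> bool:
    """Hypothetical helper: True if the request needs another credential."""
    if method not in ("POST", "DELETE"):
        return False
    # External Storage or human review on a workspace.
    if method == "POST" and re.fullmatch(r"/workspaces(/[^/]+)?", path):
        # Assumption: the field is at the top level of the body.
        return "inference_data_privacy" in (body or {})
    # A destination or one of its workspaces. The /test path doesn't match.
    if re.fullmatch(r"/telemetry_destinations(/[^/]+(/workspaces/[^/]+)?)?", path):
        return True
    # The project and user profile data_controls requests.
    return method == "POST" and path.endswith("/data_controls")


# "dest_1" is a hypothetical ID.
print(blocked_for_console_admin_key("DELETE", "/telemetry_destinations/dest_1"))  # True
print(blocked_for_console_admin_key("POST", "/invites"))  # False
```

A result of `False` means only that the request isn’t one of these three kinds. A sensitive action such as `POST /invites` still fails with an API key unless the exception is on.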
