---
title: Admin API
url: https://platform.claude.com/docs/en/manage-claude/admin-api
description: Manage organization members, workspaces, invites, and API keys programmatically with the Admin API, using an Admin API key, an `org:admin` access token, or a personal or service account key.
---

The [Admin API](https://platform.claude.com/docs/en/api/organization) lets you manage your organization’s members, workspaces, invites, and API keys programmatically instead of by hand in the [Claude Console](https://platform.claude.com/).

The Admin API is for Claude Console and Claude Enterprise organizations. Most of this page applies only to Claude Console organizations. See [Admin API availability](https://platform.claude.com/docs/en/manage-claude/admin-api#availability).

## How the Admin API works

Authenticate with a credential from [Admin API authentication](https://platform.claude.com/docs/en/manage-claude/admin-api#authentication), then manage the following resources:

* Organization members and their roles
* Organization invites
* Workspaces and their members
* API keys
* Service accounts, federation issuers, and federation rules (`org:admin` access token only)

Common uses include automating onboarding and offboarding, managing workspace access, and auditing API keys.

## Organization roles and permissions

Claude Console organizations have five organization-level roles. For details, see [API Console roles and permissions](https://support.claude.com/en/articles/10186004-api-console-roles-and-permissions).

| Role | Permissions |
| ----- | ----- |
| `user` | Can use the playground |
| `claude_code_user` | Can use the playground and [Claude Code](https://code.claude.com/docs/en/overview) |
| `developer` | Can use the playground and manage API keys |
| `billing` | Can use the playground and manage billing details |
| `admin` | Can do all of the preceding, plus manage users |
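
An onboarding script often has to pick a role that grants a given permission. This minimal sketch encodes the table as data. The permission labels and the `roles_with` helper are hypothetical names for illustration, not API values.

```python
# Hypothetical permission labels that mirror the table. The API doesn't define them.
ROLE_PERMISSIONS = {
    "user": {"playground"},
    "claude_code_user": {"playground", "claude_code"},
    "developer": {"playground", "manage_api_keys"},
    "billing": {"playground", "manage_billing"},
}
# An admin can do everything the other roles can, plus manage users.
ROLE_PERMISSIONS["admin"] = set().union(*ROLE_PERMISSIONS.values()) | {"manage_users"}


def roles_with(permission: str) -> list[str]:
    """Return the roles that grant a permission, in table order."""
    return [role for role, granted in ROLE_PERMISSIONS.items() if permission in granted]
```

For example, `roles_with("manage_api_keys")` returns `["developer", "admin"]`, so `developer` is enough for someone who only manages keys.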

Claude Enterprise organizations have a different set of roles, including owners and a primary owner. See [Organization roles](https://platform.claude.com/docs/en/manage-claude/user-management#organization-roles).

## Authentication

The Admin API accepts any of these three credentials:

* A **Console Admin API key** (starting with `sk-ant-admin...`) sent in the `x-api-key` header or the `authorization: Bearer` header. Only organization members with the admin role can provision one. See [Admin API keys and tokens](https://platform.claude.com/docs/en/manage-claude/admin-api-keys).
* An **access token** with the `org:admin` scope, sent in the `authorization: Bearer` header. A user needs the admin role to obtain one. See [Access token](https://platform.claude.com/docs/en/manage-claude/admin-api#oauth-bearer-token). For the role a service account needs, see [Permission boundaries](https://platform.claude.com/docs/en/manage-claude/wif-reference#permission-boundaries) on the Workload Identity Federation (WIF) reference page.
* A **personal key** or **service account key** scoped to the organization, sent in the `x-api-key` header or the `authorization: Bearer` header. The key has the permissions of its linked account. See [Key types](https://platform.claude.com/docs/en/manage-claude/api-keys#key-types) on the Developer API keys page.
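
If you call the API without an SDK, the credential type decides which header you can use. A minimal sketch of that choice follows. The `admin_headers` helper and its `kind` labels are hypothetical, and sending keys in `x-api-key` instead of `authorization: Bearer` is only a preference.

```python
API_VERSION = "2026-10-21"  # The version that this page's cURL examples send.

# Hypothetical labels for the key types. The API doesn't define these names.
KEY_KINDS = {"admin_key", "personal_key", "service_account_key"}


def admin_headers(credential: str, kind: str) -> dict[str, str]:
    """Build the headers for a raw Admin API request."""
    headers = {"anthropic-version": API_VERSION}
    if kind == "access_token":
        # Access tokens go in the authorization header.
        headers["authorization"] = f"Bearer {credential}"
    elif kind in KEY_KINDS:
        # Keys work in either header. This sketch picks x-api-key.
        headers["x-api-key"] = credential
    else:
        raise ValueError(f"unknown credential kind: {kind}")
    return headers
```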

The service-account, federation-issuer, and federation-rule endpoints accept only an `org:admin` access token. By default, so do [sensitive actions](https://platform.claude.com/docs/en/manage-claude/sensitive-actions) in a Claude Console organization, such as inviting a member. The following examples call the [organization info endpoint](https://platform.claude.com/docs/en/manage-claude/admin-api#accessing-organization-info) with an access token and with an Admin API key.

The SDKs expose the endpoints on this page under `client.organization` (C# and Go: `client.Organization`; Java and Rust: `client.organization()`; PHP: `$client->organization`), and the `ant` CLI exposes them under `ant organization`. The examples on this page use the default client, which reads an Admin API key from `ANTHROPIC_API_KEY` or an access token from `ANTHROPIC_AUTH_TOKEN`. Most SDK examples omit imports and other setup code. The comments in each list example say whether it fetches more pages or reads only the first. For each endpoint’s parameters and responses, see the [Admin API reference](https://platform.claude.com/docs/en/api/organization).

### Access token

You need the latest version of the `ant` CLI. To install it, see [Installation](https://platform.claude.com/docs/en/cli-sdks-libraries/cli/quickstart#installation) in the CLI quickstart.

Unlike a usual sign-in, which works in one workspace, an admin sign-in can make changes across your organization.

The following commands change environment variables, so run them in a shell that you keep for administration. They list your profiles, unset `ANTHROPIC_API_KEY`, sign in under a separate profile with the `org:admin` scope, and export the token. The `--admin` flag in the `ant auth login` command adds the `org:admin` scope to the scopes that a sign-in already requests.

The sign-in also makes `admin` the CLI’s active profile in every shell, not only this one. Until you switch back, clients in other shells that use the active profile, such as the `ant` CLI, can run as an admin.

```bash CLI
# List your profiles. An asterisk marks the active one.
# Note it, so that you can switch back later:
ant profile list

# Unset the API key variable.
# While that variable is set, the SDK and the CLI use the key and not the token:
unset ANTHROPIC_API_KEY

ant auth login --profile admin --admin
export ANTHROPIC_AUTH_TOKEN=$(ant auth print-credentials \
  --profile admin --access-token)
```

In this shell, the SDK and the `ant` CLI send the exported token on every call, whichever profile is active.

If the sign-in fails with `This organization doesn't allow signing in without an API key`, rerun the commands with `--scope "org:admin"` in place of `--admin`. The resulting token can manage your organization but can’t call Claude.

Organization webhooks need a different sign-in. See [Sign in for organization webhooks](https://platform.claude.com/docs/en/manage-claude/admin-api-keys#sign-in-for-organization-webhooks).

Call the Admin API with the exported token:

<CodeGroup>
  ```bash cURL
  curl --fail-with-body -sS "https://api.anthropic.com/v1/organizations/me" \
    -H "authorization: Bearer $ANTHROPIC_AUTH_TOKEN" \
    -H "anthropic-version: 2026-10-21"
  ```

  ```bash CLI
  ant organization retrieve
  ```

  ```python Python
  import anthropic

  client = anthropic.Anthropic()

  organization = client.organization.retrieve()

  print(f"id: {organization.id}")
  print(f"name: {organization.name}")
  ```

  ```typescript TypeScript
  import Anthropic from "@anthropic-ai/sdk";

  const client = new Anthropic();

  const organization = await client.organization.retrieve();

  console.log(`id: ${organization.id}`);
  console.log(`name: ${organization.name}`);
  ```

  ```csharp C#
  AnthropicClient client = new();

  var organization = await client.Organization.Retrieve();

  Console.WriteLine($"id: {organization.ID}");
  Console.WriteLine($"name: {organization.Name}");
  ```

  ```go Go
  client := anthropic.NewClient()

  organization, err := client.Organization.Get(context.Background())
  if err != nil {
  	log.Fatal(err)
  }

  fmt.Printf("id: %s\n", organization.ID)
  fmt.Printf("name: %s\n", organization.Name)
  ```

  ```java Java
  AnthropicClient client = AnthropicOkHttpClient.fromEnv();

  var organization = client.organization().retrieve();

  IO.println("id: " + organization.id());
  IO.println("name: " + organization.name());
  ```

  ```php PHP
  $client = new Client();

  $organization = $client->organization->retrieve();

  echo "id: {$organization->id}\n";
  echo "name: {$organization->name}\n";
  ```

  ```ruby Ruby
  client = Anthropic::Client.new

  organization = client.organization.retrieve

  puts "id: #{organization.id}"
  puts "name: #{organization.name}"
  ```

  ```rust Rust
  // cargo add anthropic --features admin
  let client = Client::from_env()?;

  let params = OrganizationRetrieveParams::new();
  let organization = client.organization().retrieve(params).await?;

  println!("id: {}", organization.id);
  println!("name: {}", organization.name);
  ```
</CodeGroup>

The token in `ANTHROPIC_AUTH_TOKEN` is short-lived, and nothing renews it there. When requests start to return 401, follow these steps:

1. Rerun the `export` command, which gets a new token if the old one has expired.
2. If requests still return 401, sign in again with the same `ant auth login` command that you used, and rerun the `export` command.
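
A script can handle the first step itself and stop at the second, which needs an interactive sign-in. This is a minimal sketch, assuming you signed in under the `admin` profile. The helper names are hypothetical, and `send` stands for any function of yours that makes a request with a token and returns the status code and body.

```python
import subprocess
from typing import Callable


def fresh_token(profile: str = "admin") -> str:
    """Run the same CLI command that the export step uses."""
    result = subprocess.run(
        ["ant", "auth", "print-credentials", "--profile", profile, "--access-token"],
        check=True,
        capture_output=True,
        text=True,
    )
    return result.stdout.strip()


def call_with_refresh(
    send: Callable[[str], tuple[int, str]],  # Hypothetical request function.
    token: str,
    refresh: Callable[[], str] = fresh_token,
) -> tuple[int, str, str]:
    """Send a request, and retry once with a new token after a 401."""
    status, body = send(token)
    if status == 401:
        # Step 1: get a new token and try again.
        token = refresh()
        status, body = send(token)
        if status == 401:
            # Step 2 is interactive, so hand control back to the user.
            raise RuntimeError("Sign in again with the same `ant auth login` command.")
    # Return the token too, so that later calls reuse the one that worked.
    return status, body, token
```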

When you finish your admin work, undo what the sign-in commands changed. How you reset the active profile depends on whether you have a profile other than the one you signed in under:

* **You have another profile:** Switch back to the profile that was active before you signed in. If it was `default`, run `ant profile activate default`.
* **You have no other profile:** Run `ant auth logout --all` so that the profile you signed in under doesn’t stay active. The command revokes the tokens on the server and removes every profile and credential.

If you switched back, the profile you signed in under keeps its credential on disk. If you won’t need that credential for your next admin session, run `ant auth logout --profile` with the profile’s name, such as `admin`. That revokes its tokens on the server and deletes the credential.
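
These profile cleanup rules can be sketched as a function that returns the commands to run. The function and its parameters are hypothetical, and it assumes that `ant profile activate` accepts any profile name that `ant profile list` shows.

```python
from typing import Optional


def cleanup_commands(
    previous_profile: Optional[str],
    admin_profile: str = "admin",
    keep_credential: bool = False,
) -> list[list[str]]:
    """Hypothetical helper: list the commands that end an admin session."""
    if previous_profile is None:
        # No other profile: revoke the tokens and remove every profile.
        return [["ant", "auth", "logout", "--all"]]
    # Assumption: `activate` accepts any listed profile name, not only `default`.
    commands = [["ant", "profile", "activate", previous_profile]]
    if not keep_credential:
        # Revoke the admin profile's tokens and delete its credential.
        commands.append(["ant", "auth", "logout", "--profile", admin_profile])
    return commands
```

Returning the commands instead of running them lets you review them first, which matters because `--all` removes every profile.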

The `unset` and `export` commands changed environment variables only in the shell where you ran them. To undo those changes, do one of the following:

* Close that shell.
* To keep using the shell, unset `ANTHROPIC_AUTH_TOKEN`, and set `ANTHROPIC_API_KEY` again if you use it.
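
A script can avoid changing its own variables by passing a modified environment to a child process. This is a minimal sketch with hypothetical helper names. It covers only the environment variables, so you still need to reset the active profile.

```python
import os
import subprocess
from typing import Mapping, Optional


def admin_env(token: str, base: Optional[Mapping[str, str]] = None) -> dict[str, str]:
    """Hypothetical helper: copy an environment and set it up for the token."""
    env = dict(os.environ if base is None else base)
    # While the key is set, the SDK and the CLI use it and not the token.
    env.pop("ANTHROPIC_API_KEY", None)
    env["ANTHROPIC_AUTH_TOKEN"] = token
    return env


def run_as_admin(args: list[str], token: str) -> str:
    """Run one command with the token. The caller's environment doesn't change."""
    result = subprocess.run(
        args, env=admin_env(token), check=True, capture_output=True, text=True
    )
    return result.stdout
```

For example, `run_as_admin(["ant", "organization", "retrieve"], token)` sends the token for that one command only.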

For CI and other non-interactive workloads, mint the token with Workload Identity Federation instead of signing in interactively. See [Manage WIF with the Admin API](https://platform.claude.com/docs/en/manage-claude/wif-admin-api#workload-ci-and-automation).

### Admin API key

To create an Admin API key for your organization type, see [Admin API keys and tokens](https://platform.claude.com/docs/en/manage-claude/admin-api-keys). Set `ANTHROPIC_API_KEY` to the key, then call the Admin API:

<CodeGroup>
  ```bash cURL
  curl --fail-with-body -sS "https://api.anthropic.com/v1/organizations/me" \
    -H "x-api-key: $ANTHROPIC_API_KEY" \
    -H "anthropic-version: 2026-10-21"
  ```

  ```bash CLI
  ant organization retrieve
  ```

  ```python Python
  import anthropic

  client = anthropic.Anthropic()

  organization = client.organization.retrieve()

  print(f"id: {organization.id}")
  print(f"name: {organization.name}")
  ```

  ```typescript TypeScript
  import Anthropic from "@anthropic-ai/sdk";

  const client = new Anthropic();

  const organization = await client.organization.retrieve();

  console.log(`id: ${organization.id}`);
  console.log(`name: ${organization.name}`);
  ```

  ```csharp C#
  AnthropicClient client = new();

  var organization = await client.Organization.Retrieve();

  Console.WriteLine($"id: {organization.ID}");
  Console.WriteLine($"name: {organization.Name}");
  ```

  ```go Go
  client := anthropic.NewClient()

  organization, err := client.Organization.Get(context.Background())
  if err != nil {
  	log.Fatal(err)
  }

  fmt.Printf("id: %s\n", organization.ID)
  fmt.Printf("name: %s\n", organization.Name)
  ```

  ```java Java
  AnthropicClient client = AnthropicOkHttpClient.fromEnv();

  var organization = client.organization().retrieve();

  IO.println("id: " + organization.id());
  IO.println("name: " + organization.name());
  ```

  ```php PHP
  $client = new Client();

  $organization = $client->organization->retrieve();

  echo "id: {$organization->id}\n";
  echo "name: {$organization->name}\n";
  ```

  ```ruby Ruby
  client = Anthropic::Client.new

  organization = client.organization.retrieve

  puts "id: #{organization.id}"
  puts "name: #{organization.name}"
  ```

  ```rust Rust
  let client = Client::from_env()?;

  let params = OrganizationRetrieveParams::new();
  let organization = client.organization().retrieve(params).await?;

  println!("id: {}", organization.id);
  println!("name: {}", organization.name);
  ```
</CodeGroup>

## Key concepts

The examples that invite people or that add, change, or remove members send an [access token](https://platform.claude.com/docs/en/manage-claude/admin-api#oauth-bearer-token) from `ANTHROPIC_AUTH_TOKEN`. How you run them depends on your organization type:

* **Claude Console:** Set `ANTHROPIC_AUTH_TOKEN` and unset `ANTHROPIC_API_KEY`. When both are set, the SDK and the `ant` CLI send the API key.
* **Claude Enterprise:** Use the examples on the [User management](https://platform.claude.com/docs/en/manage-claude/user-management) page instead.
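
Because the API key wins when both variables are set, a Claude Console script can check its environment before it changes any members. This minimal sketch uses a hypothetical `require_access_token` helper.

```python
import os
from typing import Mapping


def require_access_token(env: Mapping[str, str] = os.environ) -> None:
    """Hypothetical check: fail early unless the client would send the access token."""
    if "ANTHROPIC_API_KEY" in env:
        # The key takes precedence over the token, so stop here.
        raise RuntimeError("Unset ANTHROPIC_API_KEY to use the access token.")
    if not env.get("ANTHROPIC_AUTH_TOKEN"):
        raise RuntimeError("Set ANTHROPIC_AUTH_TOKEN to an org:admin access token.")
```

Call `require_access_token()` before you create the client.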

### Organization members

List [organization members](https://platform.claude.com/docs/en/api/organization/users/retrieve), update their roles, and remove them.

List the members of your organization:

<CodeGroup>
  ```bash cURL
  # Returns one page.
  curl "https://api.anthropic.com/v1/organizations/users?limit=10" \
    -H "x-api-key: $ANTHROPIC_API_KEY" \
    -H "anthropic-version: 2026-10-21"
  ```

  ```bash CLI
  # At a terminal, the view fetches more pages as you scroll. When piped or with `--format json`, `--limit` caps the results.
  ant organization:users list --limit 10
  ```

  ```python Python
  import anthropic

  client = anthropic.Anthropic()

  users = client.organization.users.list(limit=10)

  # Automatically fetches more pages as needed, so `limit` sets the page size, not the total.
  for user in users:
      print(f"{user.id}: {user.email} ({user.role})")
  ```

  ```typescript TypeScript
  import Anthropic from "@anthropic-ai/sdk";

  const client = new Anthropic();

  const users = await client.organization.users.list({ limit: 10 });

  // Automatically fetches more pages as needed, so `limit` sets the page size, not the total.
  for await (const user of users) {
    console.log(`${user.id}: ${user.email} (${user.role})`);
  }
  ```

  ```csharp C#
  AnthropicClient client = new();

  var page = await client.Organization.Users.List(new() { Limit = 10 });

  // Automatically fetches more pages as needed, so `limit` sets the page size, not the total.
  await foreach (var user in page.Paginate())
  {
      Console.WriteLine($"{user.ID}: {user.Email} ({user.Role.Raw()})");
  }
  ```

  ```go Go
  client := anthropic.NewClient()

  users := client.Organization.Users.ListAutoPaging(context.Background(), anthropic.OrganizationUserListParams{
  	Limit: anthropic.Int(10),
  })

  // Automatically fetches more pages as needed, so `limit` sets the page size, not the total.
  for users.Next() {
  	user := users.Current()
  	fmt.Printf("%s: %s (%s)\n", user.ID, user.Email, user.Role)
  }
  if err := users.Err(); err != nil {
  	log.Fatal(err)
  }
  ```

  ```java Java
  import com.anthropic.models.organization.users.UserListParams;

  void main() {
      AnthropicClient client = AnthropicOkHttpClient.fromEnv();

      var params = UserListParams.builder()
          .limit(10)
          .build();
      var users = client.organization().users().list(params);

      // Automatically fetches more pages as needed, so `limit` sets the page size, not the total.
      for (var user : users.autoPager()) {
          IO.println(user.id() + ": " + user.email() + " (" + user.role().asString() + ")");
      }
  }
  ```

  ```php PHP
  $client = new Client();

  $users = $client->organization->users->list(limit: 10);

  // Reads only the first page.
  foreach ($users->getItems() as $user) {
      echo "{$user->id}: {$user->email} ({$user->role})\n";
  }
  ```

  ```ruby Ruby
  client = Anthropic::Client.new

  users = client.organization.users.list(limit: 10)

  # Reads only the first page.
  users.data.each do |user|
    puts "#{user.id}: #{user.email} (#{user.role})"
  end
  ```

  ```rust Rust
  let client = Client::from_env()?;

  let params = UserListParams::new().limit(10);
  let mut users = client.organization().users().list(params).auto_pager();

  // Automatically fetches more pages as needed, so `limit` sets the page size, not the total.
  while let Some(user) = users.try_next().await? {
      println!("{}: {} ({})", user.id, user.email, user.role);
  }
  ```
</CodeGroup>
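
A raw HTTP request returns one page, so you have to follow the cursor yourself. A minimal sketch follows, assuming the response has `data`, `has_more`, and `last_id` fields and the endpoint accepts an `after_id` parameter. Check those names in the Admin API reference. The function names are hypothetical.

```python
import json
import os
import urllib.parse
import urllib.request
from typing import Callable, Iterator

USERS_URL = "https://api.anthropic.com/v1/organizations/users"


def fetch_page(params: dict) -> dict:
    """Request one page of members with an Admin API key."""
    request = urllib.request.Request(
        f"{USERS_URL}?{urllib.parse.urlencode(params)}",
        headers={
            "x-api-key": os.environ["ANTHROPIC_API_KEY"],
            "anthropic-version": "2026-10-21",
        },
    )
    with urllib.request.urlopen(request) as response:
        return json.load(response)


def list_all_users(
    fetch: Callable[[dict], dict] = fetch_page, limit: int = 10
) -> Iterator[dict]:
    """Yield every member. `limit` sets the page size, not the total."""
    params = {"limit": limit}
    while True:
        page = fetch(params)
        # Assumption: data, has_more, last_id, and after_id are the paging names.
        yield from page["data"]
        if not page.get("has_more"):
            return
        params = {"limit": limit, "after_id": page["last_id"]}
```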

Update a member’s role:

<CodeGroup>
  ```bash cURL
  curl "https://api.anthropic.com/v1/organizations/users/user_01WxYzAbCdEfGhJkMnPqRsTu" \
    -H "authorization: Bearer $ANTHROPIC_AUTH_TOKEN" \
    -H "anthropic-version: 2026-10-21" \
    -H "content-type: application/json" \
    -d '{"role": "developer"}'
  ```

  ```bash CLI
  ant organization:users update \
    --user-id user_01WxYzAbCdEfGhJkMnPqRsTu \
    --role developer
  ```

  ```python Python
  import anthropic

  client = anthropic.Anthropic()

  user = client.organization.users.update(
      "user_01WxYzAbCdEfGhJkMnPqRsTu", role="developer"
  )

  print(f"id: {user.id}")
  print(f"role: {user.role}")
  ```

  ```typescript TypeScript
  import Anthropic from "@anthropic-ai/sdk";

  const client = new Anthropic();

  const user = await client.organization.users.update("user_01WxYzAbCdEfGhJkMnPqRsTu", {
    role: "developer"
  });

  console.log(`id: ${user.id}`);
  console.log(`role: ${user.role}`);
  ```

  ```csharp C#
  using Anthropic.Models.Organization.Users;
  // ...

  AnthropicClient client = new();

  var user = await client.Organization.Users.Update(
      "user_01WxYzAbCdEfGhJkMnPqRsTu",
      new() { Role = Role.Developer }
  );

  Console.WriteLine($"id: {user.ID}");
  Console.WriteLine($"role: {user.Role.Raw()}");
  ```

  ```go Go
  client := anthropic.NewClient()

  user, err := client.Organization.Users.Update(
  	context.Background(),
  	"user_01WxYzAbCdEfGhJkMnPqRsTu",
  	anthropic.OrganizationUserUpdateParams{
  		Role: anthropic.OrganizationUserUpdateParamsRoleDeveloper,
  	},
  )
  if err != nil {
  	log.Fatal(err)
  }

  fmt.Printf("id: %s\n", user.ID)
  fmt.Printf("role: %s\n", user.Role)
  ```

  ```java Java
  import com.anthropic.models.organization.users.UserUpdateParams;

  void main() {
      AnthropicClient client = AnthropicOkHttpClient.fromEnv();

      var params = UserUpdateParams.builder()
          .role(UserUpdateParams.Role.DEVELOPER)
          .build();
      var user = client.organization().users()
          .update("user_01WxYzAbCdEfGhJkMnPqRsTu", params);

      IO.println("id: " + user.id());
      IO.println("role: " + user.role().asString());
  }
  ```

  ```php PHP
  use Anthropic\Organization\Users\UserUpdateParams\Role;
  // ...

  $client = new Client();

  $user = $client->organization->users->update(
      userID: 'user_01WxYzAbCdEfGhJkMnPqRsTu',
      role: Role::DEVELOPER,
  );

  echo "id: {$user->id}\n";
  echo "role: {$user->role}\n";
  ```

  ```ruby Ruby
  client = Anthropic::Client.new

  user_id = "user_01WxYzAbCdEfGhJkMnPqRsTu"
  user = client.organization.users.update(user_id, role: :developer)

  puts "id: #{user.id}"
  puts "role: #{user.role}"
  ```

  ```rust Rust
  use anthropic::{
      Client,
      types::organization::users::{UserUpdateParams, UserUpdateRole},
  };

  #[tokio::main]
  async fn main() -> anthropic::Result<()> {
      let client = Client::from_env()?;

      let params = UserUpdateParams::builder()
          .user_id("user_01WxYzAbCdEfGhJkMnPqRsTu")
          .role(UserUpdateRole::Developer)
          .build();
      let user = client.organization().users().update(params).await?;

      println!("id: {}", user.id);
      println!("role: {}", user.role);
      Ok(())
  }
  ```
</CodeGroup>

Remove a member from the organization:

<CodeGroup>
  ```bash cURL
  curl -X DELETE "https://api.anthropic.com/v1/organizations/users/user_01WxYzAbCdEfGhJkMnPqRsTu" \
    -H "authorization: Bearer $ANTHROPIC_AUTH_TOKEN" \
    -H "anthropic-version: 2026-10-21"
  ```

  ```bash CLI
  ant organization:users remove --user-id user_01WxYzAbCdEfGhJkMnPqRsTu
  ```

  ```python Python
  import anthropic

  client = anthropic.Anthropic()

  removed_user = client.organization.users.remove("user_01WxYzAbCdEfGhJkMnPqRsTu")

  print(f"id: {removed_user.id}")
  ```

  ```typescript TypeScript
  import Anthropic from "@anthropic-ai/sdk";

  const client = new Anthropic();

  const removedUser = await client.organization.users.remove("user_01WxYzAbCdEfGhJkMnPqRsTu");

  console.log(`id: ${removedUser.id}`);
  ```

  ```csharp C#
  AnthropicClient client = new();

  var removedUser = await client.Organization.Users.Remove("user_01WxYzAbCdEfGhJkMnPqRsTu");

  Console.WriteLine($"id: {removedUser.ID}");
  ```

  ```go Go
  client := anthropic.NewClient()

  removedUser, err := client.Organization.Users.Remove(context.Background(), "user_01WxYzAbCdEfGhJkMnPqRsTu")
  if err != nil {
  	log.Fatal(err)
  }

  fmt.Printf("id: %s\n", removedUser.ID)
  ```

  ```java Java
  AnthropicClient client = AnthropicOkHttpClient.fromEnv();

  var removedUser = client.organization().users()
      .remove("user_01WxYzAbCdEfGhJkMnPqRsTu");

  IO.println("id: " + removedUser.id());
  ```

  ```php PHP
  $client = new Client();

  $removedUser = $client->organization->users->remove(
      userID: 'user_01WxYzAbCdEfGhJkMnPqRsTu',
  );

  echo "id: {$removedUser->id}\n";
  ```

  ```ruby Ruby
  client = Anthropic::Client.new

  user_id = "user_01WxYzAbCdEfGhJkMnPqRsTu"
  removed_user = client.organization.users.remove(user_id)

  puts "id: #{removed_user.id}"
  ```

  ```rust Rust
  let client = Client::from_env()?;

  let removed_user = client
      .organization()
      .users()
      .remove("user_01WxYzAbCdEfGhJkMnPqRsTu")
      .await?;

  println!("id: {}", removed_user.user_id);
  ```
</CodeGroup>
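
Removing a member takes a user ID, but offboarding often starts from an email address. This minimal sketch combines the list and remove calls. The `offboard` helper is hypothetical, and it assumes that comparing addresses without regard to case is right for your organization.

```python
from typing import Optional


def offboard(client, email: str) -> Optional[str]:
    """Hypothetical helper: remove the member with this email and return their ID."""
    # The Python SDK fetches more pages as the loop needs them.
    for user in client.organization.users.list(limit=10):
        # Assumption: addresses match without regard to case.
        if user.email.lower() == email.lower():
            return client.organization.users.remove(user.id).id
    # No member has this address, so nothing was removed.
    return None
```

With `ANTHROPIC_AUTH_TOKEN` set and `ANTHROPIC_API_KEY` unset, call `offboard(anthropic.Anthropic(), "user@example.com")`.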

### Organization invites

Invite users to your organization and manage pending [invites](https://platform.claude.com/docs/en/api/organization/invites/retrieve).

Invite a user to your organization:

<CodeGroup>
  ```bash cURL
  curl "https://api.anthropic.com/v1/organizations/invites" \
    -H "authorization: Bearer $ANTHROPIC_AUTH_TOKEN" \
    -H "anthropic-version: 2026-10-21" \
    -H "content-type: application/json" \
    -d '{
      "email": "user@example.com",
      "role": "developer"
    }'
  ```

  ```bash CLI
  ant organization:invites create --email user@example.com --role developer
  ```

  ```python Python
  import anthropic

  client = anthropic.Anthropic()

  invite = client.organization.invites.create(email="user@example.com", role="developer")

  print(f"id: {invite.id}")
  print(f"email: {invite.email}")
  print(f"status: {invite.status}")
  print(f"expires_at: {invite.expires_at}")
  ```

  ```typescript TypeScript
  import Anthropic from "@anthropic-ai/sdk";

  const client = new Anthropic();

  const invite = await client.organization.invites.create({
    email: "user@example.com",
    role: "developer"
  });

  console.log(`id: ${invite.id}`);
  console.log(`email: ${invite.email}`);
  console.log(`status: ${invite.status}`);
  console.log(`expires_at: ${invite.expires_at}`);
  ```

  ```csharp C#
  using Anthropic.Models.Organization.Invites;
  // ...

  AnthropicClient client = new();

  var invite = await client.Organization.Invites.Create(new()
  {
      Email = "user@example.com",
      Role = Role.Developer
  });

  Console.WriteLine($"id: {invite.ID}");
  Console.WriteLine($"email: {invite.Email}");
  Console.WriteLine($"status: {invite.Status.Raw()}");
  Console.WriteLine($"expires_at: {invite.ExpiresAt:O}");
  ```

  ```go Go
  client := anthropic.NewClient()

  invite, err := client.Organization.Invites.New(context.Background(), anthropic.OrganizationInviteNewParams{
  	Email: "user@example.com",
  	Role:  anthropic.OrganizationInviteNewParamsRoleDeveloper,
  })
  if err != nil {
  	log.Fatal(err)
  }

  fmt.Printf("id: %s\n", invite.ID)
  fmt.Printf("email: %s\n", invite.Email)
  fmt.Printf("status: %s\n", invite.Status)
  fmt.Printf("expires_at: %s\n", invite.ExpiresAt.Format(time.RFC3339))
  ```

  ```java Java
  import com.anthropic.models.organization.invites.InviteCreateParams;

  void main() {
      AnthropicClient client = AnthropicOkHttpClient.fromEnv();

      var params = InviteCreateParams.builder()
          .email("user@example.com")
          .role(InviteCreateParams.Role.DEVELOPER)
          .build();
      var invite = client.organization().invites().create(params);

      IO.println("id: " + invite.id());
      IO.println("email: " + invite.email());
      IO.println("status: " + invite.status().asString());
      IO.println("expires_at: " + invite.expiresAt());
  }
  ```

  ```php PHP
  use Anthropic\Organization\Invites\InviteCreateParams\Role;
  // ...

  $client = new Client();

  $invite = $client->organization->invites->create(
      email: 'user@example.com',
      role: Role::DEVELOPER,
  );

  echo "id: {$invite->id}\n";
  echo "email: {$invite->email}\n";
  echo "status: {$invite->status}\n";
  echo "expires_at: {$invite->expiresAt->format(DATE_ATOM)}\n";
  ```

  ```ruby Ruby
  client = Anthropic::Client.new

  invite = client.organization.invites.create(email: "user@example.com", role: :developer)

  puts "id: #{invite.id}"
  puts "email: #{invite.email}"
  puts "status: #{invite.status}"
  puts "expires_at: #{invite.expires_at.iso8601}"
  ```

  ```rust Rust
  use anthropic::{
      Client,
      types::organization::invites::{InviteCreateParams, InviteCreateRole},
  };

  #[tokio::main]
  async fn main() -> anthropic::Result<()> {
      let client = Client::from_env()?;

      let params = InviteCreateParams::builder()
          .email("user@example.com")
          .role(InviteCreateRole::Developer)
          .build();
      let invite = client.organization().invites().create(params).await?;

      println!("id: {}", invite.id);
      println!("email: {}", invite.email);
      println!("status: {}", invite.status);
      println!("expires_at: {}", invite.expires_at);
      Ok(())
  }
  ```
</CodeGroup>

List pending, accepted, and expired invites:

<CodeGroup>
  ```bash cURL
  # Returns one page.
  curl "https://api.anthropic.com/v1/organizations/invites?limit=10" \
    -H "x-api-key: $ANTHROPIC_API_KEY" \
    -H "anthropic-version: 2026-10-21"
  ```

  ```bash CLI
  # At a terminal, the view fetches more pages as you scroll. When piped or with `--format json`, `--limit` caps the results.
  ant organization:invites list --limit 10
  ```

  ```python Python
  import anthropic

  client = anthropic.Anthropic()

  invites = client.organization.invites.list(limit=10)

  # Automatically fetches more pages as needed, so `limit` sets the page size, not the total.
  for invite in invites:
      print(f"{invite.id}: {invite.email} ({invite.status})")
  ```

  ```typescript TypeScript
  import Anthropic from "@anthropic-ai/sdk";

  const client = new Anthropic();

  const invites = await client.organization.invites.list({ limit: 10 });

  // Automatically fetches more pages as needed, so `limit` sets the page size, not the total.
  for await (const invite of invites) {
    console.log(`${invite.id}: ${invite.email} (${invite.status})`);
  }
  ```

  ```csharp C#
  AnthropicClient client = new();

  var page = await client.Organization.Invites.List(new() { Limit = 10 });

  // Automatically fetches more pages as needed, so `limit` sets the page size, not the total.
  await foreach (var invite in page.Paginate())
  {
      Console.WriteLine($"{invite.ID}: {invite.Email} ({invite.Status.Raw()})");
  }
  ```

  ```go Go
  client := anthropic.NewClient()

  invites := client.Organization.Invites.ListAutoPaging(context.Background(), anthropic.OrganizationInviteListParams{
  	Limit: anthropic.Int(10),
  })

  // Automatically fetches more pages as needed, so `limit` sets the page size, not the total.
  for invites.Next() {
  	invite := invites.Current()
  	fmt.Printf("%s: %s (%s)\n", invite.ID, invite.Email, invite.Status)
  }
  if err := invites.Err(); err != nil {
  	log.Fatal(err)
  }
  ```

  ```java Java
  import com.anthropic.models.organization.invites.InviteListParams;

  void main() {
      AnthropicClient client = AnthropicOkHttpClient.fromEnv();

      var params = InviteListParams.builder()
          .limit(10)
          .build();
      var invites = client.organization().invites().list(params);

      // Automatically fetches more pages as needed, so `limit` sets the page size, not the total.
      for (var invite : invites.autoPager()) {
          IO.println(invite.id() + ": " + invite.email() + " (" + invite.status().asString() + ")");
      }
  }
  ```

  ```php PHP
  $client = new Client();

  $invites = $client->organization->invites->list(limit: 10);

  // Reads only the first page.
  foreach ($invites->getItems() as $invite) {
      echo "{$invite->id}: {$invite->email} ({$invite->status})\n";
  }
  ```

  ```ruby Ruby
  client = Anthropic::Client.new

  invites = client.organization.invites.list(limit: 10)

  # Reads only the first page.
  invites.data.each do |invite|
    puts "#{invite.id}: #{invite.email} (#{invite.status})"
  end
  ```

  ```rust Rust
  let client = Client::from_env()?;

  let params = InviteListParams::new().limit(10);
  let mut invites = client.organization().invites().list(params).auto_pager();

  // Automatically fetches more pages as needed, so `limit` sets the page size, not the total.
  while let Some(invite) = invites.try_next().await? {
      println!("{}: {} ({})", invite.id, invite.email, invite.status);
  }
  ```
</CodeGroup>
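
An onboarding script can use the member and invite lists to skip people who already joined or who have an open invite. This is a minimal sketch with a hypothetical `invite_new` helper. It assumes that an open invite has the status `"pending"` and that addresses match without regard to case.

```python
def invite_new(client, emails: list[str], role: str = "developer") -> list[str]:
    """Hypothetical helper: invite only new addresses and return them."""
    org = client.organization
    # Assumption: addresses match without regard to case.
    known = {user.email.lower() for user in org.users.list(limit=10)}
    # Assumption: open invites report the status "pending".
    known |= {
        invite.email.lower()
        for invite in org.invites.list(limit=10)
        if invite.status == "pending"
    }

    invited = []
    for email in emails:
        if email.lower() in known:
            continue
        org.invites.create(email=email, role=role)
        # Record the address so that a duplicate in the input is skipped.
        known.add(email.lower())
        invited.append(email)
    return invited
```

Expired invites don’t count as known, so people whose invites expired get a new one.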

Delete an invite:

<CodeGroup>
  ```bash cURL
  curl -X DELETE "https://api.anthropic.com/v1/organizations/invites/invite_015gWxHNr6h6TdRPZTmuCGnn" \
    -H "x-api-key: $ANTHROPIC_API_KEY" \
    -H "anthropic-version: 2026-10-21"
  ```

  ```bash CLI
  ant organization:invites delete --invite-id invite_015gWxHNr6h6TdRPZTmuCGnn
  ```

  ```python Python
  import anthropic

  client = anthropic.Anthropic()

  deleted_invite = client.organization.invites.delete("invite_015gWxHNr6h6TdRPZTmuCGnn")

  print(f"id: {deleted_invite.id}")
  ```

  ```typescript TypeScript
  import Anthropic from "@anthropic-ai/sdk";

  const client = new Anthropic();

  const deletedInvite = await client.organization.invites.delete(
    "invite_015gWxHNr6h6TdRPZTmuCGnn"
  );

  console.log(`id: ${deletedInvite.id}`);
  ```

  ```csharp C#
  AnthropicClient client = new();

  var deletedInvite = await client.Organization.Invites.Delete(
      "invite_015gWxHNr6h6TdRPZTmuCGnn"
  );

  Console.WriteLine($"id: {deletedInvite.ID}");
  ```

  ```go Go
  client := anthropic.NewClient()

  deletedInvite, err := client.Organization.Invites.Delete(context.Background(), "invite_015gWxHNr6h6TdRPZTmuCGnn")
  if err != nil {
  	log.Fatal(err)
  }

  fmt.Printf("id: %s\n", deletedInvite.ID)
  ```

  ```java Java
  AnthropicClient client = AnthropicOkHttpClient.fromEnv();

  var deletedInvite = client.organization().invites()
      .delete("invite_015gWxHNr6h6TdRPZTmuCGnn");

  IO.println("id: " + deletedInvite.id());
  ```

  ```php PHP
  $client = new Client();

  $deletedInvite = $client->organization->invites->delete(
      inviteID: 'invite_015gWxHNr6h6TdRPZTmuCGnn',
  );

  echo "id: {$deletedInvite->id}\n";
  ```

  ```ruby Ruby
  client = Anthropic::Client.new

  invite_id = "invite_015gWxHNr6h6TdRPZTmuCGnn"
  deleted_invite = client.organization.invites.delete(invite_id)

  puts "id: #{deleted_invite.id}"
  ```

  ```rust Rust
  let client = Client::from_env()?;

  let deleted_invite = client
      .organization()
      .invites()
      .delete("invite_015gWxHNr6h6TdRPZTmuCGnn")
      .await?;

  println!("id: {}", deleted_invite.invite_id);
  ```
</CodeGroup>
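
The list and delete calls together can clear out pending invites. This minimal sketch uses a hypothetical `delete_pending_invites` helper.

```python
def delete_pending_invites(client) -> list[str]:
    """Hypothetical helper: delete pending invites and return their IDs."""
    invites = client.organization.invites
    # Read every page first, so that deletes don't happen in the middle of paging.
    pending_ids = [
        invite.id for invite in invites.list(limit=10) if invite.status == "pending"
    ]
    return [invites.delete(invite_id).id for invite_id in pending_ids]
```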

### Workspaces

See [Workspaces](https://platform.claude.com/docs/en/manage-claude/workspaces) for Console and API examples.

### Workspace members

Manage [user access to specific workspaces](https://platform.claude.com/docs/en/api/organization/workspaces/members/retrieve).

Add a member to a workspace:

<CodeGroup>
  ```bash cURL
  curl "https://api.anthropic.com/v1/organizations/workspaces/wrkspc_01JwQvzr7rXLA5AGx3HKfFUJ/members" \
    -H "authorization: Bearer $ANTHROPIC_AUTH_TOKEN" \
    -H "anthropic-version: 2026-10-21" \
    -H "content-type: application/json" \
    -d '{
      "user_id": "user_01WxYzAbCdEfGhJkMnPqRsTu",
      "workspace_role": "workspace_developer"
    }'
  ```

  ```bash CLI
  ant organization:workspaces:members add \
    --workspace-id wrkspc_01JwQvzr7rXLA5AGx3HKfFUJ \
    --user-id user_01WxYzAbCdEfGhJkMnPqRsTu \
    --workspace-role workspace_developer
  ```

  ```python Python
  client = anthropic.Anthropic()

  member = client.organization.workspaces.members.add(
      "wrkspc_01JwQvzr7rXLA5AGx3HKfFUJ",
      user_id="user_01WxYzAbCdEfGhJkMnPqRsTu",
      workspace_role="workspace_developer",
  )

  print(f"user_id: {member.user_id}")
  print(f"workspace_role: {member.workspace_role}")
  ```

  ```typescript TypeScript
  const client = new Anthropic();

  const member = await client.organization.workspaces.members.add(
    "wrkspc_01JwQvzr7rXLA5AGx3HKfFUJ",
    {
      user_id: "user_01WxYzAbCdEfGhJkMnPqRsTu",
      workspace_role: "workspace_developer"
    }
  );

  console.log(`user_id: ${member.user_id}`);
  console.log(`workspace_role: ${member.workspace_role}`);
  ```

  ```csharp C#
  using Anthropic.Models.Organization.Workspaces;

  AnthropicClient client = new();

  var member = await client.Organization.Workspaces.Members.Add(
      "wrkspc_01JwQvzr7rXLA5AGx3HKfFUJ",
      new()
      {
          UserID = "user_01WxYzAbCdEfGhJkMnPqRsTu",
          WorkspaceRole = NoBillingWorkspaceRole.WorkspaceDeveloper
      }
  );

  Console.WriteLine($"user_id: {member.UserID}");
  Console.WriteLine($"workspace_role: {member.WorkspaceRole.Raw()}");
  ```

  ```go Go
  client := anthropic.NewClient()

  member, err := client.Organization.Workspaces.Members.Add(
  	context.Background(),
  	"wrkspc_01JwQvzr7rXLA5AGx3HKfFUJ",
  	anthropic.OrganizationWorkspaceMemberAddParams{
  		UserID:        "user_01WxYzAbCdEfGhJkMnPqRsTu",
  		WorkspaceRole: anthropic.NoBillingWorkspaceRoleWorkspaceDeveloper,
  	},
  )
  if err != nil {
  	log.Fatal(err)
  }

  fmt.Printf("user_id: %s\n", member.UserID)
  fmt.Printf("workspace_role: %s\n", member.WorkspaceRole)
  ```

  ```java Java
  import com.anthropic.models.organization.workspaces.NoBillingWorkspaceRole;
  import com.anthropic.models.organization.workspaces.members.MemberAddParams;

  void main() {
      AnthropicClient client = AnthropicOkHttpClient.fromEnv();

      var params = MemberAddParams.builder()
          .userId("user_01WxYzAbCdEfGhJkMnPqRsTu")
          .workspaceRole(NoBillingWorkspaceRole.WORKSPACE_DEVELOPER)
          .build();
      var member = client.organization().workspaces().members()
          .add("wrkspc_01JwQvzr7rXLA5AGx3HKfFUJ", params);

      IO.println("user_id: " + member.userId());
      IO.println("workspace_role: " + member.workspaceRole().asString());
  }
  ```

  ```php PHP
  use Anthropic\Organization\Workspaces\NoBillingWorkspaceRole;
  // ...

  $client = new Client();

  $member = $client->organization->workspaces->members->add(
      workspaceID: 'wrkspc_01JwQvzr7rXLA5AGx3HKfFUJ',
      userID: 'user_01WxYzAbCdEfGhJkMnPqRsTu',
      workspaceRole: NoBillingWorkspaceRole::WORKSPACE_DEVELOPER,
  );

  echo "user_id: {$member->userID}\n";
  echo "workspace_role: {$member->workspaceRole}\n";
  ```

  ```ruby Ruby
  client = Anthropic::Client.new

  workspace_id = "wrkspc_01JwQvzr7rXLA5AGx3HKfFUJ"
  member = client.organization.workspaces.members.add(
    workspace_id,
    user_id: "user_01WxYzAbCdEfGhJkMnPqRsTu",
    workspace_role: :workspace_developer
  )

  puts "user_id: #{member.user_id}"
  puts "workspace_role: #{member.workspace_role}"
  ```

  ```rust Rust
  use anthropic::{
      Client,
      types::organization::workspaces::{NoBillingWorkspaceRole, members::MemberAddParams},
  };

  #[tokio::main]
  async fn main() -> anthropic::Result<()> {
      let client = Client::from_env()?;

      let params = MemberAddParams::builder()
          .workspace_id("wrkspc_01JwQvzr7rXLA5AGx3HKfFUJ")
          .user_id("user_01WxYzAbCdEfGhJkMnPqRsTu")
          .workspace_role(NoBillingWorkspaceRole::WorkspaceDeveloper)
          .build();
      let member = client
          .organization()
          .workspaces()
          .members()
          .add(params)
          .await?;

      println!("user_id: {}", member.user_id);
      println!("workspace_role: {}", member.workspace_role);
      Ok(())
  }
  ```
</CodeGroup>

List the members of a workspace:

<CodeGroup>
  ```bash cURL
  # Returns one page.
  curl "https://api.anthropic.com/v1/organizations/workspaces/wrkspc_01JwQvzr7rXLA5AGx3HKfFUJ/members?limit=10" \
    -H "x-api-key: $ANTHROPIC_API_KEY" \
    -H "anthropic-version: 2026-10-21"
  ```

  ```bash CLI
  # At a terminal, the view fetches more pages as you scroll. When piped or with `--format json`, `--limit` caps the results.
  ant organization:workspaces:members list \
    --workspace-id wrkspc_01JwQvzr7rXLA5AGx3HKfFUJ \
    --limit 10
  ```

  ```python Python
  client = anthropic.Anthropic()

  members = client.organization.workspaces.members.list(
      "wrkspc_01JwQvzr7rXLA5AGx3HKfFUJ", limit=10
  )

  # Automatically fetches more pages as needed, so `limit` sets the page size, not the total.
  for member in members:
      print(f"{member.user_id}: {member.workspace_role}")
  ```

  ```typescript TypeScript
  const client = new Anthropic();

  const members = await client.organization.workspaces.members.list(
    "wrkspc_01JwQvzr7rXLA5AGx3HKfFUJ",
    { limit: 10 }
  );

  // Automatically fetches more pages as needed, so `limit` sets the page size, not the total.
  for await (const member of members) {
    console.log(`${member.user_id}: ${member.workspace_role}`);
  }
  ```

  ```csharp C#
  AnthropicClient client = new();

  var page = await client.Organization.Workspaces.Members.List(
      "wrkspc_01JwQvzr7rXLA5AGx3HKfFUJ",
      new() { Limit = 10 }
  );

  // Automatically fetches more pages as needed, so `limit` sets the page size, not the total.
  await foreach (var member in page.Paginate())
  {
      Console.WriteLine($"{member.UserID}: {member.WorkspaceRole.Raw()}");
  }
  ```

  ```go Go
  client := anthropic.NewClient()

  members := client.Organization.Workspaces.Members.ListAutoPaging(
  	context.Background(),
  	"wrkspc_01JwQvzr7rXLA5AGx3HKfFUJ",
  	anthropic.OrganizationWorkspaceMemberListParams{
  		Limit: anthropic.Int(10),
  	},
  )

  // Automatically fetches more pages as needed, so `limit` sets the page size, not the total.
  for members.Next() {
  	member := members.Current()
  	fmt.Printf("%s: %s\n", member.UserID, member.WorkspaceRole)
  }
  if err := members.Err(); err != nil {
  	log.Fatal(err)
  }
  ```

  ```java Java
  import com.anthropic.models.organization.workspaces.members.MemberListParams;

  void main() {
      AnthropicClient client = AnthropicOkHttpClient.fromEnv();

      var params = MemberListParams.builder()
          .limit(10)
          .build();
      var members = client.organization().workspaces().members()
          .list("wrkspc_01JwQvzr7rXLA5AGx3HKfFUJ", params);

      // Automatically fetches more pages as needed, so `limit` sets the page size, not the total.
      for (var member : members.autoPager()) {
          IO.println(member.userId() + ": " + member.workspaceRole().asString());
      }
  }
  ```

  ```php PHP
  $client = new Client();

  $members = $client->organization->workspaces->members->list(
      workspaceID: 'wrkspc_01JwQvzr7rXLA5AGx3HKfFUJ',
      limit: 10,
  );

  // Reads only the first page.
  foreach ($members->getItems() as $member) {
      echo "{$member->userID}: {$member->workspaceRole}\n";
  }
  ```

  ```ruby Ruby
  client = Anthropic::Client.new

  workspace_id = "wrkspc_01JwQvzr7rXLA5AGx3HKfFUJ"
  members = client.organization.workspaces.members.list(workspace_id, limit: 10)

  # Reads only the first page.
  members.data.each do |member|
    puts "#{member.user_id}: #{member.workspace_role}"
  end
  ```

  ```rust Rust
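  // Assumes `MemberListParams` lives in the same module as `MemberAddParams`.
  use anthropic::{Client, types::organization::workspaces::members::MemberListParams};

  #[tokio::main]
  async fn main() -> anthropic::Result<()> {
      let client = Client::from_env()?;

      let params = MemberListParams::new("wrkspc_01JwQvzr7rXLA5AGx3HKfFUJ").limit(10);
      let mut members = client
          .organization()
          .workspaces()
          .members()
          .list(params)
          .auto_pager();

      // Automatically fetches more pages as needed, so `limit` sets the page size, not the total.
      while let Some(member) = members.try_next().await? {
          println!("{}: {}", member.user_id, member.workspace_role);
      }
      Ok(())
  }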
  ```
</CodeGroup>
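
The cURL, PHP, and Ruby examples read only one page. The following is a minimal sketch of fetching every page over plain HTTP. It assumes cursor pagination with a `data` array, `has_more` and `last_id` response fields, and an `after_id` query parameter; confirm those names in the API reference. Both function names are hypothetical.

```python
import json
import os
import urllib.parse
import urllib.request

BASE_URL = "https://api.anthropic.com/v1/organizations"


def fetch_members_page(workspace_id, params):
    """Hypothetical helper: fetch one page, like the cURL example."""
    query = urllib.parse.urlencode(params)
    request = urllib.request.Request(
        f"{BASE_URL}/workspaces/{workspace_id}/members?{query}",
        headers={
            "x-api-key": os.environ["ANTHROPIC_API_KEY"],
            "anthropic-version": "2026-10-21",
        },
    )
    with urllib.request.urlopen(request) as response:
        return json.load(response)


def list_all_members(workspace_id, limit=10, fetch_page=fetch_members_page):
    """Hypothetical helper: yield members from every page."""
    params = {"limit": limit}
    while True:
        page = fetch_page(workspace_id, params)
        # Assumption: `data`, `has_more`, `last_id`, and `after_id` are the pagination names.
        yield from page["data"]
        if not page["has_more"]:
            return
        # Continue after the last item of the page just read.
        params = {"limit": limit, "after_id": page["last_id"]}
```

As with the auto-paginating SDKs, `limit` sets the page size here, not the total.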

Update a workspace member’s role:

<CodeGroup>
  ```bash cURL
  curl "https://api.anthropic.com/v1/organizations/workspaces/wrkspc_01JwQvzr7rXLA5AGx3HKfFUJ/members/user_01WxYzAbCdEfGhJkMnPqRsTu" \
    -H "authorization: Bearer $ANTHROPIC_AUTH_TOKEN" \
    -H "anthropic-version: 2026-10-21" \
    -H "content-type: application/json" \
    -d '{"workspace_role": "workspace_admin"}'
  ```

  ```bash CLI
  ant organization:workspaces:members update \
    --user-id user_01WxYzAbCdEfGhJkMnPqRsTu \
    --workspace-id wrkspc_01JwQvzr7rXLA5AGx3HKfFUJ \
    --workspace-role workspace_admin
  ```

  ```python Python
  client = anthropic.Anthropic()

  member = client.organization.workspaces.members.update(
      "user_01WxYzAbCdEfGhJkMnPqRsTu",
      workspace_id="wrkspc_01JwQvzr7rXLA5AGx3HKfFUJ",
      workspace_role="workspace_admin",
  )

  print(f"user_id: {member.user_id}")
  print(f"workspace_role: {member.workspace_role}")
  ```

  ```typescript TypeScript
  const client = new Anthropic();

  const member = await client.organization.workspaces.members.update(
    "user_01WxYzAbCdEfGhJkMnPqRsTu",
    {
      workspace_id: "wrkspc_01JwQvzr7rXLA5AGx3HKfFUJ",
      workspace_role: "workspace_admin"
    }
  );

  console.log(`user_id: ${member.user_id}`);
  console.log(`workspace_role: ${member.workspace_role}`);
  ```

  ```csharp C#
  using Anthropic.Models.Organization.Workspaces;

  AnthropicClient client = new();

  var member = await client.Organization.Workspaces.Members.Update(
      "user_01WxYzAbCdEfGhJkMnPqRsTu",
      new()
      {
          WorkspaceID = "wrkspc_01JwQvzr7rXLA5AGx3HKfFUJ",
          WorkspaceRole = WorkspaceRole.WorkspaceAdmin
      }
  );

  Console.WriteLine($"user_id: {member.UserID}");
  Console.WriteLine($"workspace_role: {member.WorkspaceRole.Raw()}");
  ```

  ```go Go
  client := anthropic.NewClient()

  member, err := client.Organization.Workspaces.Members.Update(
  	context.Background(),
  	"user_01WxYzAbCdEfGhJkMnPqRsTu",
  	anthropic.OrganizationWorkspaceMemberUpdateParams{
  		WorkspaceID:   "wrkspc_01JwQvzr7rXLA5AGx3HKfFUJ",
  		WorkspaceRole: anthropic.WorkspaceRoleWorkspaceAdmin,
  	},
  )
  if err != nil {
  	log.Fatal(err)
  }

  fmt.Printf("user_id: %s\n", member.UserID)
  fmt.Printf("workspace_role: %s\n", member.WorkspaceRole)
  ```

  ```java Java
  import com.anthropic.models.organization.workspaces.WorkspaceRole;
  import com.anthropic.models.organization.workspaces.members.MemberUpdateParams;

  void main() {
      AnthropicClient client = AnthropicOkHttpClient.fromEnv();

      var params = MemberUpdateParams.builder()
          .workspaceId("wrkspc_01JwQvzr7rXLA5AGx3HKfFUJ")
          .workspaceRole(WorkspaceRole.WORKSPACE_ADMIN)
          .build();
      var member = client.organization().workspaces().members()
          .update("user_01WxYzAbCdEfGhJkMnPqRsTu", params);

      IO.println("user_id: " + member.userId());
      IO.println("workspace_role: " + member.workspaceRole().asString());
  }
  ```

  ```php PHP
  use Anthropic\Organization\Workspaces\WorkspaceRole;
  // ...

  $client = new Client();

  $member = $client->organization->workspaces->members->update(
      userID: 'user_01WxYzAbCdEfGhJkMnPqRsTu',
      workspaceID: 'wrkspc_01JwQvzr7rXLA5AGx3HKfFUJ',
      workspaceRole: WorkspaceRole::WORKSPACE_ADMIN,
  );

  echo "user_id: {$member->userID}\n";
  echo "workspace_role: {$member->workspaceRole}\n";
  ```

  ```ruby Ruby
  client = Anthropic::Client.new

  user_id = "user_01WxYzAbCdEfGhJkMnPqRsTu"
  member = client.organization.workspaces.members.update(
    user_id,
    workspace_id: "wrkspc_01JwQvzr7rXLA5AGx3HKfFUJ",
    workspace_role: :workspace_admin
  )

  puts "user_id: #{member.user_id}"
  puts "workspace_role: #{member.workspace_role}"
  ```

  ```rust Rust
  use anthropic::{
      Client,
      types::organization::workspaces::{WorkspaceRole, members::MemberUpdateParams},
  };

  #[tokio::main]
  async fn main() -> anthropic::Result<()> {
      let client = Client::from_env()?;

      let params = MemberUpdateParams::builder()
          .workspace_id("wrkspc_01JwQvzr7rXLA5AGx3HKfFUJ")
          .user_id("user_01WxYzAbCdEfGhJkMnPqRsTu")
          .workspace_role(WorkspaceRole::WorkspaceAdmin)
          .build();
      let member = client
          .organization()
          .workspaces()
          .members()
          .update(params)
          .await?;

      println!("user_id: {}", member.user_id);
      println!("workspace_role: {}", member.workspace_role);
      Ok(())
  }
  ```
</CodeGroup>

Remove a member from a workspace:

<CodeGroup>
  ```bash cURL
  curl -X DELETE "https://api.anthropic.com/v1/organizations/workspaces/wrkspc_01JwQvzr7rXLA5AGx3HKfFUJ/members/user_01WxYzAbCdEfGhJkMnPqRsTu" \
    -H "authorization: Bearer $ANTHROPIC_AUTH_TOKEN" \
    -H "anthropic-version: 2026-10-21"
  ```

  ```bash CLI
  ant organization:workspaces:members remove \
    --user-id user_01WxYzAbCdEfGhJkMnPqRsTu \
    --workspace-id wrkspc_01JwQvzr7rXLA5AGx3HKfFUJ
  ```

  ```python Python
  client = anthropic.Anthropic()

  removed_member = client.organization.workspaces.members.remove(
      "user_01WxYzAbCdEfGhJkMnPqRsTu", workspace_id="wrkspc_01JwQvzr7rXLA5AGx3HKfFUJ"
  )

  print(f"user_id: {removed_member.user_id}")
  ```

  ```typescript TypeScript
  const client = new Anthropic();

  const removedMember = await client.organization.workspaces.members.remove(
    "user_01WxYzAbCdEfGhJkMnPqRsTu",
    { workspace_id: "wrkspc_01JwQvzr7rXLA5AGx3HKfFUJ" }
  );

  console.log(`user_id: ${removedMember.user_id}`);
  ```

  ```csharp C#
  AnthropicClient client = new();

  var removedMember = await client.Organization.Workspaces.Members.Remove(
      "user_01WxYzAbCdEfGhJkMnPqRsTu",
      new() { WorkspaceID = "wrkspc_01JwQvzr7rXLA5AGx3HKfFUJ" }
  );

  Console.WriteLine($"user_id: {removedMember.UserID}");
  ```

  ```go Go
  client := anthropic.NewClient()

  removedMember, err := client.Organization.Workspaces.Members.Remove(
  	context.Background(),
  	"user_01WxYzAbCdEfGhJkMnPqRsTu",
  	anthropic.OrganizationWorkspaceMemberRemoveParams{
  		WorkspaceID: "wrkspc_01JwQvzr7rXLA5AGx3HKfFUJ",
  	},
  )
  if err != nil {
  	log.Fatal(err)
  }

  fmt.Printf("user_id: %s\n", removedMember.UserID)
  ```

  ```java Java
  import com.anthropic.models.organization.workspaces.members.MemberRemoveParams;

  void main() {
      AnthropicClient client = AnthropicOkHttpClient.fromEnv();

      var params = MemberRemoveParams.builder()
          .workspaceId("wrkspc_01JwQvzr7rXLA5AGx3HKfFUJ")
          .build();
      var removedMember = client.organization().workspaces().members()
          .remove("user_01WxYzAbCdEfGhJkMnPqRsTu", params);

      IO.println("user_id: " + removedMember.userId());
  }
  ```

  ```php PHP
  $client = new Client();

  $removedMember = $client->organization->workspaces->members->remove(
      userID: 'user_01WxYzAbCdEfGhJkMnPqRsTu',
      workspaceID: 'wrkspc_01JwQvzr7rXLA5AGx3HKfFUJ',
  );

  echo "user_id: {$removedMember->userID}\n";
  ```

  ```ruby Ruby
  client = Anthropic::Client.new

  user_id = "user_01WxYzAbCdEfGhJkMnPqRsTu"
  removed_member = client.organization.workspaces.members.remove(
    user_id,
    workspace_id: "wrkspc_01JwQvzr7rXLA5AGx3HKfFUJ"
  )

  puts "user_id: #{removed_member.user_id}"
  ```

  ```rust Rust
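  // Assumes `MemberRemoveParams` lives in the same module as `MemberAddParams`.
  use anthropic::{Client, types::organization::workspaces::members::MemberRemoveParams};

  #[tokio::main]
  async fn main() -> anthropic::Result<()> {
      let client = Client::from_env()?;

      let params = MemberRemoveParams::builder()
          .workspace_id("wrkspc_01JwQvzr7rXLA5AGx3HKfFUJ")
          .user_id("user_01WxYzAbCdEfGhJkMnPqRsTu")
          .build();
      let removed_member = client
          .organization()
          .workspaces()
          .members()
          .remove(params)
          .await?;

      println!("user_id: {}", removed_member.user_id);
      Ok(())
  }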
  ```
</CodeGroup>
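
The list, add, update, and remove calls can be combined to bring a workspace in line with a desired member list. The following is a minimal sketch, assuming `client` is the Python client from the preceding examples and `desired` maps each user ID to a workspace role. Both function names are hypothetical.

```python
def plan_membership_changes(current, desired):
    """Hypothetical helper: compare two {user_id: workspace_role} dicts."""
    to_add = {user: role for user, role in desired.items() if user not in current}
    to_update = {
        user: role
        for user, role in desired.items()
        if user in current and current[user] != role
    }
    to_remove = sorted(user for user in current if user not in desired)
    return to_add, to_update, to_remove


def sync_workspace_members(client, workspace_id, desired):
    """Hypothetical helper: apply the plan with the calls shown on this page."""
    members = client.organization.workspaces.members
    # Read every page before making changes.
    current = {m.user_id: m.workspace_role for m in members.list(workspace_id)}
    to_add, to_update, to_remove = plan_membership_changes(current, desired)

    for user_id, role in to_add.items():
        members.add(workspace_id, user_id=user_id, workspace_role=role)
    for user_id, role in to_update.items():
        members.update(user_id, workspace_id=workspace_id, workspace_role=role)
    for user_id in to_remove:
        members.remove(user_id, workspace_id=workspace_id)
```

Keeping the plan separate from the API calls lets you review the changes, especially removals, before applying them.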

### API keys

Monitor and manage [API keys](https://platform.claude.com/docs/en/api/organization/api_keys/list). Each key in the response includes these fields:

* `expires_at`: when the key expires. It’s `null` for a key without an expiration (see [Key expiration](https://platform.claude.com/docs/en/manage-claude/api-keys#key-expiration)).
* `principal`: the identity the key acts as (see [Key types](https://platform.claude.com/docs/en/manage-claude/api-keys#key-types)). It’s `{"type": "user_actor", "user_id": "user_..."}` for a personal key, `{"type": "service_account_actor", "service_account_id": "svac_..."}` for a service account key, and `null` for a workspace key.
* `scope`: where the key can work. It’s `{"type": "workspace", "workspace_id": "wrkspc_..."}` for a key scoped to one workspace, and `{"type": "organization"}` for a key scoped to the organization, which can work in several workspaces.
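
Together, these three fields tell you what kind of key you’re looking at. The following is a minimal sketch that summarizes one key from the parsed JSON response. The `describe_api_key` function and the sample key are hypothetical.

```python
def describe_api_key(api_key):
    """Hypothetical helper: summarize a key's type, scope, and expiration."""
    principal = api_key["principal"]
    if principal is None:
        kind = "workspace key"
    elif principal["type"] == "user_actor":
        kind = f"personal key for {principal['user_id']}"
    elif principal["type"] == "service_account_actor":
        kind = f"service account key for {principal['service_account_id']}"
    else:
        # Report principal types this sketch doesn't know instead of guessing.
        kind = f"key with principal type {principal['type']}"

    scope = api_key["scope"]
    target = scope["workspace_id"] if scope["type"] == "workspace" else "the organization"

    expires_at = api_key["expires_at"]
    expiry = "no expiration" if expires_at is None else f"expires {expires_at}"
    return f"{kind}, scoped to {target}, {expiry}"


# Hypothetical sample containing only the three fields used above.
sample_key = {
    "expires_at": None,
    "principal": None,
    "scope": {"type": "workspace", "workspace_id": "wrkspc_01JwQvzr7rXLA5AGx3HKfFUJ"},
}
print(describe_api_key(sample_key))
# workspace key, scoped to wrkspc_01JwQvzr7rXLA5AGx3HKfFUJ, no expiration
```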

A `workspace_id` filter never returns keys scoped to the organization. For example, filtering by the default workspace’s ID returns only keys scoped to the default workspace. To list organization-scoped keys, leave out `workspace_id`. The list then includes every Developer API key that your credential can list (see [Developer API keys](https://platform.claude.com/docs/en/manage-claude/api-keys)).
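
One way to see both kinds of key is to list without the filter and group by `scope` yourself. The following is a minimal sketch, assuming `client` is an `anthropic.Anthropic()` client and that the SDK exposes the `scope` fields as attributes (`scope.type`, `scope.workspace_id`). The function name is hypothetical.

```python
from collections import defaultdict


def group_keys_by_scope(client):
    """Hypothetical helper: map "organization" or a workspace ID to key IDs."""
    groups = defaultdict(list)
    # No `workspace_id` filter, so organization-scoped keys are included.
    for api_key in client.organization.api_keys.list():
        # Assumption: `scope` fields are available as attributes.
        if api_key.scope.type == "workspace":
            groups[api_key.scope.workspace_id].append(api_key.id)
        else:
            groups[api_key.scope.type].append(api_key.id)
    return dict(groups)
```

The organization-scoped keys are then in `group_keys_by_scope(client).get("organization", [])`.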

List the active API keys in a workspace:

<CodeGroup>
  ```bash cURL
  # Returns one page.
  curl "https://api.anthropic.com/v1/organizations/api_keys?limit=10&status=active&workspace_id=wrkspc_01JwQvzr7rXLA5AGx3HKfFUJ" \
    -H "x-api-key: $ANTHROPIC_API_KEY" \
    -H "anthropic-version: 2026-10-21"
  ```

  ```bash CLI
  # At a terminal, the view fetches more pages as you scroll. When piped or with `--format json`, `--limit` caps the results.
  ant organization:api-keys list \
    --limit 10 \
    --status active \
    --workspace-id wrkspc_01JwQvzr7rXLA5AGx3HKfFUJ
  ```

  ```python Python
  client = anthropic.Anthropic()

  api_keys = client.organization.api_keys.list(
      limit=10, status="active", workspace_id="wrkspc_01JwQvzr7rXLA5AGx3HKfFUJ"
  )

  # Automatically fetches more pages as needed, so `limit` sets the page size, not the total.
  for api_key in api_keys:
      print(f"{api_key.id}: {api_key.name} ({api_key.status})")
  ```

  ```typescript TypeScript
  const client = new Anthropic();

  const apiKeys = await client.organization.apiKeys.list({
    limit: 10,
    status: "active",
    workspace_id: "wrkspc_01JwQvzr7rXLA5AGx3HKfFUJ"
  });

  // Automatically fetches more pages as needed, so `limit` sets the page size, not the total.
  for await (const apiKey of apiKeys) {
    console.log(`${apiKey.id}: ${apiKey.name} (${apiKey.status})`);
  }
  ```

  ```csharp C#
  using Anthropic.Models.Organization.ApiKeys;

  AnthropicClient client = new();

  var page = await client.Organization.ApiKeys.List(new()
  {
      Limit = 10,
      Status = ApiKeyListParamsStatus.Active,
      WorkspaceID = "wrkspc_01JwQvzr7rXLA5AGx3HKfFUJ"
  });

  // Automatically fetches more pages as needed, so `limit` sets the page size, not the total.
  await foreach (var apiKey in page.Paginate())
  {
      Console.WriteLine($"{apiKey.ID}: {apiKey.Name} ({apiKey.Status.Raw()})");
  }
  ```

  ```go Go
  client := anthropic.NewClient()

  apiKeys := client.Organization.APIKeys.ListAutoPaging(context.Background(), anthropic.OrganizationAPIKeyListParams{
  	Limit:       anthropic.Int(10),
  	Status:      anthropic.OrganizationAPIKeyListParamsStatusActive,
  	WorkspaceID: anthropic.String("wrkspc_01JwQvzr7rXLA5AGx3HKfFUJ"),
  })

  // Automatically fetches more pages as needed, so `limit` sets the page size, not the total.
  for apiKeys.Next() {
  	apiKey := apiKeys.Current()
  	fmt.Printf("%s: %s (%s)\n", apiKey.ID, apiKey.Name, apiKey.Status)
  }
  if err := apiKeys.Err(); err != nil {
  	log.Fatal(err)
  }
  ```

  ```java Java
  import com.anthropic.models.organization.apikeys.ApiKeyListParams;

  void main() {
      AnthropicClient client = AnthropicOkHttpClient.fromEnv();

      var params = ApiKeyListParams.builder()
          .limit(10)
          .status(ApiKeyListParams.Status.ACTIVE)
          .workspaceId("wrkspc_01JwQvzr7rXLA5AGx3HKfFUJ")
          .build();
      var apiKeys = client.organization().apiKeys().list(params);

      // Automatically fetches more pages as needed, so `limit` sets the page size, not the total.
      for (var apiKey : apiKeys.autoPager()) {
          IO.println(apiKey.id() + ": " + apiKey.name() + " (" + apiKey.status().asString() + ")");
      }
  }
  ```

  ```php PHP
  use Anthropic\Organization\APIKeys\APIKeyListParams\Status;
  // ...

  $client = new Client();

  $apiKeys = $client->organization->apiKeys->list(
      limit: 10,
      status: Status::ACTIVE,
      workspaceID: 'wrkspc_01JwQvzr7rXLA5AGx3HKfFUJ',
  );

  // Reads only the first page.
  foreach ($apiKeys->getItems() as $apiKey) {
      echo "{$apiKey->id}: {$apiKey->name} ({$apiKey->status})\n";
  }
  ```

  ```ruby Ruby
  client = Anthropic::Client.new

  api_keys = client.organization.api_keys.list(
    limit: 10,
    status: :active,
    workspace_id: "wrkspc_01JwQvzr7rXLA5AGx3HKfFUJ"
  )

  # Reads only the first page.
  api_keys.data.each do |api_key|
    puts "#{api_key.id}: #{api_key.name} (#{api_key.status})"
  end
  ```

  ```rust Rust
  use anthropic::{
      Client,
      types::organization::api_keys::{ApiKeyListParams, ApiKeyListStatus},
  };

  #[tokio::main]
  async fn main() -> anthropic::Result<()> {
      let client = Client::from_env()?;

      let params = ApiKeyListParams::new()
          .limit(10)
          .status(ApiKeyListStatus::Active)
          .workspace_id("wrkspc_01JwQvzr7rXLA5AGx3HKfFUJ");
      let mut api_keys = client.organization().api_keys().list(params).auto_pager();

      // Automatically fetches more pages as needed, so `limit` sets the page size, not the total.
      while let Some(api_key) = api_keys.try_next().await? {
          println!("{}: {} ({})", api_key.id, api_key.name, api_key.status);
      }
      Ok(())
  }
  ```
</CodeGroup>
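
The listed keys can be checked against `expires_at` to find keys that need attention. The following is a minimal sketch that works on the parsed JSON keys, assuming `expires_at` is an RFC 3339 timestamp string with a UTC offset. The function name and the 30-day default are hypothetical.

```python
from datetime import datetime, timedelta, timezone


def audit_key_expiration(api_keys, window_days=30, now=None):
    """Hypothetical helper: return (IDs expiring by the cutoff, IDs that never expire)."""
    now = now or datetime.now(timezone.utc)
    cutoff = now + timedelta(days=window_days)
    expiring, never_expire = [], []

    for api_key in api_keys:
        expires_at = api_key["expires_at"]
        if expires_at is None:
            never_expire.append(api_key["id"])
            continue
        # Assumption: RFC 3339 string. Python before 3.11 doesn't parse a trailing "Z".
        expires = datetime.fromisoformat(expires_at.replace("Z", "+00:00"))
        # Keys that have already expired also fall before the cutoff.
        if expires <= cutoff:
            expiring.append(api_key["id"])

    return expiring, never_expire
```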

Rename or deactivate an API key. The following examples do both in one request:

<CodeGroup>
  ```bash cURL
  curl "https://api.anthropic.com/v1/organizations/api_keys/apikey_01Rj2N8SVvo6BePZj99NhmiT" \
    -H "x-api-key: $ANTHROPIC_API_KEY" \
    -H "anthropic-version: 2026-10-21" \
    -H "content-type: application/json" \
    -d '{
      "status": "inactive",
      "name": "New Key Name"
    }'
  ```

  ```bash CLI
  ant organization:api-keys update \
    --api-key-id apikey_01Rj2N8SVvo6BePZj99NhmiT \
    --status inactive \
    --name "New Key Name"
  ```

  ```python Python
  client = anthropic.Anthropic()

  api_key = client.organization.api_keys.update(
      "apikey_01Rj2N8SVvo6BePZj99NhmiT", status="inactive", name="New Key Name"
  )

  print(f"id: {api_key.id}")
  print(f"name: {api_key.name}")
  print(f"status: {api_key.status}")
  ```

  ```typescript TypeScript
  const client = new Anthropic();

  const apiKey = await client.organization.apiKeys.update("apikey_01Rj2N8SVvo6BePZj99NhmiT", {
    status: "inactive",
    name: "New Key Name"
  });

  console.log(`id: ${apiKey.id}`);
  console.log(`name: ${apiKey.name}`);
  console.log(`status: ${apiKey.status}`);
  ```

  ```csharp C#
  using Anthropic.Models.Organization.ApiKeys;

  AnthropicClient client = new();

  var apiKey = await client.Organization.ApiKeys.Update(
      "apikey_01Rj2N8SVvo6BePZj99NhmiT",
      new()
      {
          Status = Status.Inactive,
          Name = "New Key Name"
      }
  );

  Console.WriteLine($"id: {apiKey.ID}");
  Console.WriteLine($"name: {apiKey.Name}");
  Console.WriteLine($"status: {apiKey.Status.Raw()}");
  ```

  ```go Go
  client := anthropic.NewClient()

  apiKey, err := client.Organization.APIKeys.Update(
  	context.Background(),
  	"apikey_01Rj2N8SVvo6BePZj99NhmiT",
  	anthropic.OrganizationAPIKeyUpdateParams{
  		Status: anthropic.OrganizationAPIKeyUpdateParamsStatusInactive,
  		Name:   anthropic.String("New Key Name"),
  	},
  )
  if err != nil {
  	log.Fatal(err)
  }

  fmt.Printf("id: %s\n", apiKey.ID)
  fmt.Printf("name: %s\n", apiKey.Name)
  fmt.Printf("status: %s\n", apiKey.Status)
  ```

  ```java Java
  import com.anthropic.models.organization.apikeys.ApiKeyUpdateParams;

  void main() {
      AnthropicClient client = AnthropicOkHttpClient.fromEnv();

      var params = ApiKeyUpdateParams.builder()
          .status(ApiKeyUpdateParams.Status.INACTIVE)
          .name("New Key Name")
          .build();
      var apiKey = client.organization().apiKeys()
          .update("apikey_01Rj2N8SVvo6BePZj99NhmiT", params);

      IO.println("id: " + apiKey.id());
      IO.println("name: " + apiKey.name());
      IO.println("status: " + apiKey.status().asString());
  }
  ```

  ```php PHP
  use Anthropic\Organization\APIKeys\APIKeyUpdateParams\Status;
  // ...

  $client = new Client();

  $apiKey = $client->organization->apiKeys->update(
      apiKeyID: 'apikey_01Rj2N8SVvo6BePZj99NhmiT',
      status: Status::INACTIVE,
      name: 'New Key Name',
  );

  echo "id: {$apiKey->id}\n";
  echo "name: {$apiKey->name}\n";
  echo "status: {$apiKey->status}\n";
  ```

  ```ruby Ruby
  client = Anthropic::Client.new

  api_key_id = "apikey_01Rj2N8SVvo6BePZj99NhmiT"
  api_key = client.organization.api_keys.update(
    api_key_id,
    status: :inactive,
    name: "New Key Name"
  )

  puts "id: #{api_key.id}"
  puts "name: #{api_key.name}"
  puts "status: #{api_key.status}"
  ```

  ```rust Rust
  use anthropic::{
      Client,
      types::organization::api_keys::{ApiKeyUpdateParams, ApiKeyUpdateStatus},
  };

  #[tokio::main]
  async fn main() -> anthropic::Result<()> {
      let client = Client::from_env()?;

      let params = ApiKeyUpdateParams::new("apikey_01Rj2N8SVvo6BePZj99NhmiT")
          .status(ApiKeyUpdateStatus::Inactive)
          .name("New Key Name");
      let api_key = client.organization().api_keys().update(params).await?;

      println!("id: {}", api_key.id);
      println!("name: {}", api_key.name);
      println!("status: {}", api_key.status);
      Ok(())
  }
  ```
</CodeGroup>
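
For offboarding, the list and update calls can be combined to deactivate one user’s personal keys. The following is a minimal sketch, assuming `client` is the Python client from the preceding examples, the SDK exposes `principal` fields as attributes, and `name` can be left out of an update. The function name is hypothetical.

```python
def deactivate_personal_keys(client, user_id):
    """Hypothetical helper: deactivate a user's active personal keys."""
    api_keys = client.organization.api_keys
    # Read every page first so that status changes can't affect pagination.
    active_keys = list(api_keys.list(status="active"))

    deactivated = []
    for api_key in active_keys:
        # Assumption: `principal` fields are available as attributes.
        principal = api_key.principal
        # Skip workspace keys (no principal) and service account keys.
        if principal is None or principal.type != "user_actor":
            continue
        if principal.user_id == user_id:
            # Assumption: `name` is optional in an update.
            updated = api_keys.update(api_key.id, status="inactive")
            deactivated.append(updated.id)
    return deactivated
```

The list call leaves out `workspace_id` so that keys scoped to the organization are included.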

### Service accounts

Create and manage service accounts (`svac_...`), the non-human identities that [service account keys](https://platform.claude.com/docs/en/manage-claude/api-keys#key-types) and [Workload Identity Federation](https://platform.claude.com/docs/en/manage-claude/workload-identity-federation) tokens act as. These endpoints, like the federation-issuer and federation-rule endpoints, require an `org:admin` access token. See [Service accounts in Manage WIF with the Admin API](https://platform.claude.com/docs/en/manage-claude/wif-admin-api#service-accounts).

### Federation issuers

Register the OIDC identity providers (`fdis_...`) whose tokens are allowed to assert workload identity for your organization. See [Federation issuers in Manage WIF with the Admin API](https://platform.claude.com/docs/en/manage-claude/wif-admin-api#federation-issuers).

### Federation rules

Manage the rules (`fdrl_...`) that map issuer tokens to service accounts and scopes. See [Federation rules in Manage WIF with the Admin API](https://platform.claude.com/docs/en/manage-claude/wif-admin-api#federation-rules).
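
Because the service account, federation issuer, and federation rule endpoints require an `org:admin` access token, a script that calls the API directly can fail early when only an API key is set. The following is a minimal sketch using the headers and environment variables from the cURL examples on this page. It assumes `ANTHROPIC_AUTH_TOKEN` holds an `org:admin` token; the resource labels and the function name are hypothetical, not API paths.

```python
import os

# Hypothetical labels for the resources that require an `org:admin` access token.
TOKEN_ONLY_RESOURCES = {"service_accounts", "federation_issuers", "federation_rules"}


def admin_headers(resource, env=os.environ):
    """Hypothetical helper: build request headers, preferring an access token."""
    headers = {"anthropic-version": "2026-10-21"}
    # Assumption: this variable holds an `org:admin` access token when set.
    token = env.get("ANTHROPIC_AUTH_TOKEN")
    if token:
        headers["authorization"] = f"Bearer {token}"
    elif resource in TOKEN_ONLY_RESOURCES:
        raise ValueError(f"{resource} requires an org:admin access token")
    else:
        headers["x-api-key"] = env["ANTHROPIC_API_KEY"]
    return headers
```

For the credentials that other endpoints accept, see [Admin API authentication](https://platform.claude.com/docs/en/manage-claude/admin-api#authentication).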

## Accessing organization info

The `/v1/organizations/me` endpoint returns the organization that your credential belongs to:

<CodeGroup>
  ```bash cURL
  curl "https://api.anthropic.com/v1/organizations/me" \
    -H "x-api-key: $ANTHROPIC_API_KEY" \
    -H "anthropic-version: 2026-10-21"
  ```

  ```bash CLI
  ant organization retrieve
  ```

  ```python Python
  client = anthropic.Anthropic()

  organization = client.organization.retrieve()

  print(f"id: {organization.id}")
  print(f"name: {organization.name}")
  ```

  ```typescript TypeScript
  const client = new Anthropic();

  const organization = await client.organization.retrieve();

  console.log(`id: ${organization.id}`);
  console.log(`name: ${organization.name}`);
  ```

  ```csharp C#
  AnthropicClient client = new();

  var organization = await client.Organization.Retrieve();

  Console.WriteLine($"id: {organization.ID}");
  Console.WriteLine($"name: {organization.Name}");
  ```

  ```go Go
  client := anthropic.NewClient()

  organization, err := client.Organization.Get(context.Background())
  if err != nil {
  	log.Fatal(err)
  }

  fmt.Printf("id: %s\n", organization.ID)
  fmt.Printf("name: %s\n", organization.Name)
  ```

  ```java Java
  AnthropicClient client = AnthropicOkHttpClient.fromEnv();

  var organization = client.organization().retrieve();

  IO.println("id: " + organization.id());
  IO.println("name: " + organization.name());
  ```

  ```php PHP
  $client = new Client();

  $organization = $client->organization->retrieve();

  echo "id: {$organization->id}\n";
  echo "name: {$organization->name}\n";
  ```

  ```ruby Ruby
  client = Anthropic::Client.new

  organization = client.organization.retrieve

  puts "id: #{organization.id}"
  puts "name: #{organization.name}"
  ```

  ```rust Rust
  let client = Client::from_env()?;

  let params = OrganizationRetrieveParams::new();
  let organization = client.organization().retrieve(params).await?;

  println!("id: {}", organization.id);
  println!("name: {}", organization.name);
  ```
</CodeGroup>

The response contains the organization’s ID, type, and name:

```json
{
  "id": "12345678-1234-5678-1234-567812345678",
  "type": "organization",
  "name": "Organization Name"
}
```

For parameter details and response schemas, see the [Organization Info API reference](https://platform.claude.com/docs/en/api/organization/retrieve).
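
One possible use of this endpoint is to confirm that a script is about to change the intended organization. The following is a minimal sketch, assuming `client` is the Python client from the preceding example. The function name is hypothetical.

```python
def require_organization(client, expected_id):
    """Hypothetical helper: stop if the credential belongs to another organization."""
    organization = client.organization.retrieve()
    # Compare IDs rather than display names.
    if organization.id != expected_id:
        raise RuntimeError(
            f"Credential belongs to {organization.name} ({organization.id}), "
            f"not {expected_id}"
        )
    return organization
```

Call it once at the start of a script, before any request that changes members, workspaces, or keys.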

## Usage and cost reports

Track your organization’s usage and costs with the [Usage and Cost Analytics API](https://platform.claude.com/docs/en/manage-claude/usage-cost-analytics-api). The [Usage and Cost API](https://platform.claude.com/docs/en/manage-claude/usage-cost-api) is the legacy API for this data.

## Claude Code analytics

Monitor developer productivity and Claude Code adoption with the [Claude Code Analytics API](https://platform.claude.com/docs/en/manage-claude/claude-code-analytics-api).

## Rate limits

Use the [Rate Limits API](https://platform.claude.com/docs/en/manage-claude/rate-limits-api) to read the rate limits configured for your organization and its workspaces, and to set workspace rate limits.

## Compliance API

Retrieve audit and activity data for your organization with the [Compliance API](https://platform.claude.com/docs/en/manage-claude/compliance-api). A Console Admin API key reaches only part of that API. To compare the key types, see [Which key do you need?](https://platform.claude.com/docs/en/manage-claude/compliance-api-access#which-key-do-you-need) on the Compliance API setup page.

## Organization webhooks

Use [organization webhooks](https://platform.claude.com/docs/en/manage-claude/organization-webhooks) to register endpoints that receive events about enforcement actions on your organization’s user profiles.

## Best practices

* Use meaningful names and descriptions for workspaces and API keys
* Check that each request that removes access succeeds, because a failed one leaves the access in place
* Regularly audit member roles and permissions
* Archive unused workspaces and delete pending invites you no longer need
* Monitor API key usage, audit each key’s `expires_at` (see [Key expiration](https://platform.claude.com/docs/en/manage-claude/api-keys#key-expiration)), and rotate keys periodically
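
Checking that removals succeed can be sketched as follows, assuming `client` is an `anthropic.Anthropic()` client. The function name is hypothetical.

```python
def remove_from_workspaces(client, user_id, workspace_ids):
    """Hypothetical helper: return {workspace_id: reason} for failed removals."""
    members = client.organization.workspaces.members
    failures = {}
    for workspace_id in workspace_ids:
        try:
            members.remove(user_id, workspace_id=workspace_id)
        except Exception as error:
            # Record the error and continue with the remaining workspaces.
            failures[workspace_id] = str(error)
    return failures
```

A non-empty result means the user may still have access, so retry or alert on those workspaces.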

## Availability

The Admin API is available to Claude Console and Claude Enterprise organizations.

<Tip>
  The Admin API isn’t available to organizations on the claude.ai Team plan, and an individual Claude Console account can’t create an Admin API key.
</Tip>

If your company has a Claude Console organization, you can use the Admin API with that organization; see the [Admin API keys and tokens](https://platform.claude.com/docs/en/manage-claude/admin-api-keys) page. An individual Console account must first set up an organization on the [Organization settings](https://platform.claude.com/settings/organization) page (`platform.claude.com/settings/organization`) in the Claude Console.

Claude Enterprise (claude.ai) organizations call the Admin API with an Enterprise Admin API key created in claude.ai. Of the endpoints on this page, only the members, invites, and [organization info](https://platform.claude.com/docs/en/manage-claude/admin-api#accessing-organization-info) endpoints apply to them. They can also call the following APIs and endpoints, which are documented elsewhere:

* The [Usage and Cost Analytics API](https://platform.claude.com/docs/en/manage-claude/usage-cost-analytics-api), which is in beta and takes a key with the `read:analytics` scope.
* Enterprise-only endpoints: groups, custom-role reads, [Claude Academy enrollments](https://platform.claude.com/docs/en/manage-claude/academy-enrollments), the [Spend Limits API](https://platform.claude.com/docs/en/manage-claude/spend-limits-api), and the [Plugins API](https://platform.claude.com/docs/en/manage-claude/plugins-api).
* The [Claude Tag API](https://platform.claude.com/docs/en/manage-claude/claude-tag-api), the [project tag endpoints](https://platform.claude.com/docs/en/manage-claude/project-tags), and the [Claude Code Managed Settings API](https://platform.claude.com/docs/en/api/beta/organization/claude_code/managed_settings), which are Enterprise-only and in beta.
* The [IP allowlist endpoints](https://platform.claude.com/docs/en/manage-claude/ip-allowlist-api), which are in beta and are also available to Claude Console organizations.

For members, invites, groups, and custom roles, see [User management](https://platform.claude.com/docs/en/manage-claude/user-management).
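
Because the organization info endpoint applies to both organization types, a script can call it first to confirm which organization a key belongs to. This is a minimal sketch: the `https://api.anthropic.com` base URL, the `/v1/organizations/me` path, the `x-api-key` and `anthropic-version` headers, and the version value come from the authentication and organization info sections. The function name and the `ADMIN_API_KEY` environment variable are hypothetical.

```python
import json
import os
import urllib.request


def organization_info_request(api_key, base_url="https://api.anthropic.com"):
    """Hypothetical helper: build (but do not send) the organization info request."""
    return urllib.request.Request(
        # Base URL and path of the organization info endpoint.
        base_url.rstrip("/") + "/v1/organizations/me",
        # Header names and API version value.
        headers={"x-api-key": api_key, "anthropic-version": "2026-10-21"},
        method="GET",
    )


# Hypothetical variable name. The request is sent only when it is set.
api_key = os.environ.get("ADMIN_API_KEY")
if api_key:
    # urlopen raises HTTPError on error responses such as 401 or 403.
    with urllib.request.urlopen(organization_info_request(api_key), timeout=30) as response:
        print(json.dumps(json.load(response), indent=2))
```

Building the request separately from sending it lets you inspect the URL and headers without making a network call.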

For the endpoints you can call on Claude Platform on AWS and Claude Models on Google Cloud (Anthropic managed), see [Cloud platforms](https://platform.claude.com/docs/en/manage-claude/admin-api#cloud-platforms).

## Cloud platforms

On the following cloud platforms, send requests to the platform’s base URL. Use the platform’s credentials instead of the ones under [Admin API authentication](https://platform.claude.com/docs/en/manage-claude/admin-api#authentication).

On [Claude Platform on AWS](https://platform.claude.com/docs/en/build-with-claude/claude-platform-on-aws), only these Admin API endpoints are available:

* The workspace endpoints: create, get, list, update, and archive on `/v1/organizations/workspaces`.
* The external key endpoints, for [customer-managed encryption keys (CMEK)](https://platform.claude.com/docs/en/manage-claude/cmek-claude-platform-on-aws): register, get, list, update, and delete on `/v1/organizations/external_keys`. Attaching a key to a workspace validates it.
* The [telemetry destination endpoints](https://platform.claude.com/docs/en/api/claude-platform-on-aws-iam-actions#telemetry-destinations).
* The compliance settings endpoints, to read and change the [Compliance API](https://platform.claude.com/docs/en/manage-claude/compliance-api) setting: get and update on `/v1/organizations/compliance_settings`.
* The [Usage and Cost Analytics API](https://platform.claude.com/docs/en/manage-claude/usage-cost-analytics-api) endpoints, which are in beta: `/v1/organizations/analytics/usage` and `/v1/organizations/analytics/cost`.

For the base URL and credentials, see [Making requests on Claude Platform on AWS](https://platform.claude.com/docs/en/build-with-claude/claude-platform-on-aws#making-requests).

On [Claude Models on Google Cloud (Anthropic managed)](https://platform.claude.com/docs/en/build-with-claude/claude-models-on-google-cloud/anthropic-managed), use the organization-level base URL described in [Making requests on Claude Models on Google Cloud (Anthropic managed)](https://platform.claude.com/docs/en/build-with-claude/claude-models-on-google-cloud/anthropic-managed#making-requests). You can call these Admin API endpoints:

* The workspace endpoints: create, get, list, update, and archive on `/v1/organizations/workspaces`.
* The [external key endpoints](https://platform.claude.com/docs/en/api/claude-models-on-google-cloud-anthropic-managed-iam-permissions#encryption-keys), for CMEK: create, get, list, update, and delete on `/v1/organizations/external_keys`. To verify and attach a key, follow [Set up CMEK with Google Cloud KMS](https://platform.claude.com/docs/en/manage-claude/cmek-google-cloud-kms#register-the-key-with-anthropic).
* The [Usage and Cost Analytics API](https://platform.claude.com/docs/en/manage-claude/usage-cost-analytics-api) endpoints, which are in beta: `/v1/organizations/analytics/usage` and `/v1/organizations/analytics/cost`.
* The usage endpoint of the legacy [Usage and Cost API](https://platform.claude.com/docs/en/manage-claude/usage-cost-api): `/v1/organizations/usage_report/messages`.
* The [Rate Limits API](https://platform.claude.com/docs/en/manage-claude/rate-limits-api) endpoints that read limits: `GET /v1/organizations/rate_limits` and `GET /v1/organizations/workspaces/{workspace_id}/rate_limits`.
* The endpoints of the [telemetry destinations API](https://platform.claude.com/docs/en/api/beta/organization/telemetry_destinations), to [send OpenTelemetry traces](https://platform.claude.com/docs/en/manage-claude/opentelemetry/api#admin-api-and-cli) to your observability platform.
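
A script that targets both platforms can check a path against these two lists before sending a request. The following is a rough sketch, not an official capability check. The platform labels and `is_listed` are hypothetical, and the per-resource path shapes (`/{id}` and `/{id}/archive`) are assumptions. The telemetry destination endpoints are left out because this page doesn’t give their paths.

```python
import re

ORG = "/v1/organizations"
ID = "[^/]+"  # Matches one path segment, such as a workspace ID.

# Each entry is (required HTTP method, or None for any method; path pattern).
# Assumption: single resources live at /{id}, and archiving at /{id}/archive.
SHARED = [
    (None, f"{ORG}/workspaces(/{ID}(/archive)?)?"),
    (None, f"{ORG}/external_keys(/{ID})?"),
    (None, f"{ORG}/analytics/(usage|cost)"),
]

# Hypothetical platform labels. Telemetry destination paths are omitted.
LISTED = {
    "aws": SHARED + [(None, f"{ORG}/compliance_settings")],
    "google_cloud": SHARED + [
        (None, f"{ORG}/usage_report/messages"),
        ("GET", f"{ORG}/rate_limits"),
        ("GET", f"{ORG}/workspaces/{ID}/rate_limits"),
    ],
}


def is_listed(platform, method, path):
    """Hypothetical helper: True if the request matches a listed endpoint."""
    return any(
        (required is None or required == method.upper())
        and re.fullmatch(pattern, path) is not None
        for required, pattern in LISTED[platform]
    )


# "ws_1" is a placeholder workspace ID.
path = f"{ORG}/workspaces/ws_1/rate_limits"
print(is_listed("aws", "GET", path))           # False
print(is_listed("google_cloud", "GET", path))  # True
```

The sketch matches whole paths rather than prefixes. A prefix check on `/v1/organizations/workspaces` would also accept the workspace rate limits path on AWS, where it isn’t listed.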

## FAQ

<AccordionGroup>
  <Accordion title="What permissions are needed to use the Admin API?">
    In a Claude Console organization, you need the `admin` organization role to create a Console Admin API key or to sign in with the `org:admin` scope. For every credential the Admin API accepts and how roles apply to each one, see the [Admin API authentication](https://platform.claude.com/docs/en/manage-claude/admin-api#authentication) section. A Claude Enterprise organization uses an Enterprise Admin API key instead. See the [Admin API keys and tokens](https://platform.claude.com/docs/en/manage-claude/admin-api-keys) page.
  </Accordion>

  <Accordion title="Can the Admin API create API keys?">
    No. You create API keys in the Claude Console. The Admin API can only read, rename, and change the status of existing keys.
  </Accordion>

  <Accordion title="What happens to API keys when a user is removed?">
    Behavior depends on the [key type](https://platform.claude.com/docs/en/manage-claude/api-keys#key-types).

    * Personal keys stop working when their user is removed from the organization.
    * Service account keys stop working if their service account is archived, but keep working if the user who created them is removed.
    * Workspace API keys keep working.
    * In the [Claude Code workspace](https://platform.claude.com/docs/en/manage-claude/workspaces#claude-code-workspace), each key is bound to the member who created it and stops working when that member is removed.
  </Accordion>

  <Accordion title="Can organization admins be removed through the API?">
    In a Claude Console organization, yes, with the right credential. In a few organizations, the request returns a 400 error regardless of the credential. See [Credentials for managing admins](https://platform.claude.com/docs/en/manage-claude/sensitive-actions#manage-admins). In a Claude Enterprise organization, no. Remove admins in [claude.ai organization settings](https://claude.ai/admin-settings) instead.
  </Accordion>

  <Accordion title="How long do organization invites last?">
    Invites expire after 21 days. The expiration period isn’t configurable.
  </Accordion>
</AccordionGroup>
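
The FAQ answers on key behavior after user removal and on invite lifetime reduce to rules that an offboarding or audit script can apply. This is a minimal sketch of those rules, not the service’s own logic. The `ApiKey` class, its fields, the key type labels, and both functions are hypothetical and don’t mirror the API’s response schema. It also assumes the 21 days count from when the invite is created.

```python
from dataclasses import dataclass
from datetime import datetime, timedelta, timezone

INVITE_LIFETIME = timedelta(days=21)  # Fixed, not configurable.


@dataclass(frozen=True)
class ApiKey:
    """Hypothetical model, not the API's response schema."""

    key_type: str  # Assumed labels: "personal", "service_account", "workspace".
    user_id: str  # The personal key's user, or the member who created the key.
    in_claude_code_workspace: bool = False
    service_account_archived: bool = False


def works_after_removal(key, removed_user_id):
    """Hypothetical helper: True if the key still works once the user is removed."""
    # Personal keys and Claude Code workspace keys are tied to one member.
    if key.key_type == "personal" or key.in_claude_code_workspace:
        return key.user_id != removed_user_id
    # Service account keys depend on the service account, not on their creator.
    if key.key_type == "service_account":
        return not key.service_account_archived
    if key.key_type == "workspace":
        return True
    raise ValueError(f"unknown key type: {key.key_type}")


def invite_expires_at(created_at):
    """Hypothetical helper. Assumption: the period starts at creation time."""
    return created_at + INVITE_LIFETIME


# "user_1" is a placeholder ID.
print(works_after_removal(ApiKey("personal", "user_1"), "user_1"))   # False
print(works_after_removal(ApiKey("workspace", "user_1"), "user_1"))  # True
print(invite_expires_at(datetime(2025, 1, 1, tzinfo=timezone.utc)).date())  # 2025-01-22
```

During offboarding, review the keys that the departing user created and that still work, because removing the user doesn’t disable them.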

For workspace-specific questions, see the [Workspaces FAQ](https://platform.claude.com/docs/en/manage-claude/workspaces#faq).