---
title: Organization webhooks
url: https://platform.claude.com/docs/en/manage-claude/organization-webhooks
description: Register webhook endpoints for events about your organization's user profiles, customer-managed encryption keys, and customer-owned storage, and respond to each event.
featureMetadata:
  status: beta
  betaHeader: webhooks-2026-10-07
  supportedPlatforms:
    Claude API: beta
---

An organization webhook endpoint is a URL where Anthropic sends events about your organization, such as an encryption key that stops working. Use this page to choose the events you need, register an endpoint, respond to each event, and catch up when an event doesn’t arrive. You manage endpoints with the Admin API under `/v1/organizations/webhooks`, or [in the Claude Console](https://platform.claude.com/docs/en/manage-claude/organization-webhooks#manage-endpoints) for some event types.

<Note>
  Delivery of the two [user profile events](https://platform.claude.com/docs/en/manage-claude/organization-webhooks#user-profile-events) isn’t live: Anthropic doesn’t send them. You can register endpoints for them and build your handler from the event format on this page.
</Note>

## Before you start

You need the following:

* An organization on the Claude API that has organization webhooks turned on. Without them, [requests return a `404`](https://platform.claude.com/docs/en/manage-claude/organization-webhooks#errors). To see whether your organization has them, use the first of these cases that fits it:

  * It has [HIPAA readiness](https://platform.claude.com/docs/en/manage-claude/api-and-data-retention#hipaa-readiness) enabled: it can’t use organization webhooks.
  * It can use [customer-managed encryption keys](https://platform.claude.com/docs/en/manage-claude/cmek): it has organization webhooks.
  * Any other organization, including one that has only [customer-owned storage](https://platform.claude.com/docs/en/manage-claude/enterprise-frontier-safeguards/customer-owned-storage): contact your Anthropic account team to request access.

* One of these credentials:

  * An [Admin API key](https://platform.claude.com/docs/en/manage-claude/admin-api-keys).
  * An [access token](https://platform.claude.com/docs/en/manage-claude/admin-api#oauth-bearer-token) with the `org:admin` scope.
  * A [personal or service account key](https://platform.claude.com/docs/en/manage-claude/api-keys#key-types) scoped to the organization.

With an Admin API key, you can make every request in [Manage endpoints](https://platform.claude.com/docs/en/manage-claude/organization-webhooks#manage-endpoints). An `org:admin` token scoped to a workspace other than your organization’s [default workspace](https://platform.claude.com/docs/en/manage-claude/workspaces#how-workspaces-work) can’t make any of them.

With any other `org:admin` token, a personal key, or a service account key, the requests you can make depend on the account’s [organization role](https://platform.claude.com/docs/en/manage-claude/admin-api#organization-roles-and-permissions):

* To list or get webhook endpoints: `developer` or `admin`
* To create, update, or delete webhook endpoints, or to replace a signing secret: `admin`

## Event types

An endpoint receives the event types that you list in its [`enabled_events`](https://platform.claude.com/docs/en/manage-claude/organization-webhooks#endpoint-fields) when you [create or update it](https://platform.claude.com/docs/en/manage-claude/organization-webhooks#manage-endpoints). This page covers these groups of event types:

* [User profile events](https://platform.claude.com/docs/en/manage-claude/organization-webhooks#user-profile-events): Anthropic restricts or bans one of your [user profiles](https://platform.claude.com/docs/en/manage-claude/user-profiles), or the restriction or ban ends.
* [Encryption key events](https://platform.claude.com/docs/en/manage-claude/organization-webhooks#encryption-key-events): your key management service (KMS) keeps refusing one of your customer-managed encryption keys, or the key works again.
* [Customer-owned storage events](https://platform.claude.com/docs/en/manage-claude/organization-webhooks#customer-owned-storage-events): one of your buckets fails Anthropic’s daily check, or passes it again.

For other event types, see `enabled_events` in the [API reference for creating an endpoint](https://platform.claude.com/docs/en/api/beta/organization/webhooks/create).

## User profile events

The following event types are about [enforcement actions](https://platform.claude.com/docs/en/manage-claude/user-profiles#check-whether-anthropic-has-restricted-or-banned-a-profile) on user profiles. Anthropic doesn’t send them.

| Event | Trigger |
| ----- | ----- |
| `user_profile.enforcement_action_opened` | Anthropic opens an enforcement action on a user profile. |
| `user_profile.enforcement_action_resolved` | An enforcement action ends. Anthropic resolves it, or its `expires_at` time passes. |

Deleting a profile ends its open actions without a `user_profile.enforcement_action_resolved` event.

### Before your first event

If a request’s `anthropic-beta` header includes `user-profiles-2026-09-04` or an earlier user profiles beta, the response leaves out the `enforcement_status` and `enforcement_actions` fields, and the `enforcement_status[]` list filter returns a `400`. To get the fields, remove that beta from your requests.

If an enforcement action opened before Anthropic turned on event delivery for your organization, or before you registered your endpoint, you don’t get a `user_profile.enforcement_action_opened` event for it. The action still appears on the profile. To find these actions, [list your profiles](https://platform.claude.com/docs/en/api/user_profiles/list) with `enforcement_status[]=restricted` and `enforcement_status[]=banned`. A response might return fewer profiles than `limit`, or none, before the list ends, so keep requesting pages until `next_page` is `null`.
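
The following sketch shows one way to page through both lists without stopping at a short or empty page. The `get_json` helper is hypothetical. The list path, the `data` field, and the `page` query parameter are assumptions, so check them against the API reference:

```python
from urllib.parse import urlencode


def profiles_with_open_actions(get_json):
    """Yield every restricted or banned profile.

    get_json is a hypothetical helper that sends an authenticated GET request
    for a path and returns the decoded JSON body.
    """
    for status in ("restricted", "banned"):
        cursor = None
        while True:
            params = [("enforcement_status[]", status)]
            if cursor is not None:
                # Assumption: the cursor goes back in a `page` parameter.
                params.append(("page", cursor))
            # Assumption: the list path is /v1/user_profiles.
            body = get_json("/v1/user_profiles?" + urlencode(params))
            # Assumption: the profiles are in `data`. It can be empty mid-list.
            yield from body["data"]
            cursor = body["next_page"]
            if cursor is None:
                break
```

The loop ends only when `next_page` is `null`. The number of profiles on a page doesn’t affect it.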

### What an event contains

User profile events carry IDs, not the action or the profile. `data.id` is the profile’s ID, and `data.enforcement_action_id` is the action’s ID, which starts with `enac_`:

```json
{
  "type": "event",
  "id": "whe_4f2a9c1e7b3d5a8f0e6c2b9d1a7f3e5c",
  "created_at": "2026-10-15T17:02:41Z",
  "data": {
    "type": "user_profile.enforcement_action_opened",
    "id": "uprof_011CZkZCu8hGbp5mYRQgUmz9",
    "enforcement_action_id": "enac_011CZkZEq4TnWb7xLfRgPm2v",
    "organization_id": "org_011CZkZBj9RsYd3wNcHvKq6t"
  }
}
```

To see what changed, [retrieve the profile](https://platform.claude.com/docs/en/api/user_profiles/retrieve) with `GET /v1/user_profiles/{id}`, using `data.id` as the ID (python, ruby: `client.user_profiles.retrieve()`; typescript: `client.userProfiles.retrieve()`; go: `client.UserProfiles.Get()`; java: `client.userProfiles().retrieve()`; csharp: `client.UserProfiles.Retrieve()`; php: `$client->userProfiles->retrieve()`; cli: `ant user-profiles retrieve`; rust: `client.user_profiles().retrieve()`).

The profile’s `enforcement_actions` list shows its open actions. Each action has a `type` (`restriction` or `ban`), an `id`, a `reason`, an `opened_at` time, and an `expires_at` time or `null`. The profile’s `enforcement_status` summarizes them: `banned` while a ban is open, `restricted` while any other action is open, and `unrestricted` when none is. Treat any other value as `restricted`.

Anthropic sends an event only after the profile shows the change, so the profile you retrieve shows that change or a later one. Events might arrive late or out of order, so use the profile’s current state, not the order events arrive in. After `user_profile.enforcement_action_resolved`, the resolved action is no longer in the list. A `404` means the profile was deleted.
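
A minimal sketch of a handler that follows these rules uses the event only to find the profile. The `get_profile` helper and the `deleted` label are hypothetical names, not part of the API:

```python
KNOWN_STATUSES = {"banned", "restricted", "unrestricted"}


def current_status(event, get_profile):
    """Return the status to apply for the profile that an event names.

    get_profile is a hypothetical helper that calls GET /v1/user_profiles/{id}
    and returns the decoded profile, or None when the response is a 404.
    """
    profile = get_profile(event["data"]["id"])
    if profile is None:
        return "deleted"  # Hypothetical label for your own records.
    status = profile["enforcement_status"]
    # Treat any value this code doesn't recognize as restricted.
    return status if status in KNOWN_STATUSES else "restricted"
```

Because the function never reads `data.type`, a late or out-of-order event gives the same result as an event that arrives on time.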

## Encryption key events

These events are about your organization’s [customer-managed encryption keys](https://platform.claude.com/docs/en/manage-claude/cmek) (CMEK). The Admin API calls such a key an external key, so the event types start with `external_key`:

| Event | Trigger |
| ----- | ----- |
| `external_key.failed` | Your KMS keeps refusing Anthropic’s use of a key, for example because someone disabled the key or removed Anthropic’s access to it. |
| `external_key.recovered` | After Anthropic sends `external_key.failed`, the key works again when Anthropic uses it. |

Only a real refusal starts these events. There’s no test event.

When a key fails or recovers, Anthropic usually also emails the members of your organization who can manage encryption keys. The failure email names workspaces that your KMS recently refused, but it might not list all of them.

The event names the key in `data.id`, which starts with `ekey_`:

```json
{
  "type": "event",
  "id": "whe_8c1d5e2a9f4b7036d1e8a5c2f9b40d73",
  "created_at": "2026-11-20T09:14:07.482913Z",
  "data": {
    "type": "external_key.failed",
    "id": "ekey_011CZkZFr7KpXc4nMgSvQh3w",
    "organization_id": "org_011CZkZBj9RsYd3wNcHvKq6t"
  }
}
```

* **Time:** `created_at` is when Anthropic first tried to send the event, not when the key failed or recovered. It can include fractional seconds.
* **Workspaces:** The event doesn’t name a workspace, because several workspaces can use one key.
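
A fixed format string can fail on a `created_at` value that has fractional seconds. This sketch parses both forms shown on this page. The function name is hypothetical, and it assumes the value always ends in `Z`:

```python
from datetime import datetime


def parse_created_at(value):
    """Parse an event's created_at value into a time zone-aware datetime."""
    # Assumption: the value is in UTC and ends in "Z".
    # Python versions before 3.11 don't accept "Z", so use an explicit offset.
    return datetime.fromisoformat(value.replace("Z", "+00:00"))


print(parse_created_at("2026-10-15T17:02:41Z"))
print(parse_created_at("2026-11-20T09:14:07.482913Z"))
```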

### Respond to an encryption key event

After you return `2xx` for either event, [validate the key](https://platform.claude.com/docs/en/api/organization/external_keys/validate) with `POST /v1/organizations/external_keys/{external_key_id}/validate`. Use `data.id` as the ID, and an Admin API key or an `org:admin` token. What you do next depends on the `status` in the response:

* **`failure`, and the `error` message says to try again:** Do what it says, and validate again.
* **`failure`, with any other message:** Find the fix in [Troubleshoot CMEK](https://platform.claude.com/docs/en/manage-claude/cmek-troubleshooting).
* **`success`:** Check each workspace that uses the key, because validation tests at most one workspace. Your KMS might refuse the others, as with an [AWS key policy that lists workspaces](https://platform.claude.com/docs/en/manage-claude/cmek-aws-kms-workspaces).
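
These three cases can be sketched as a small function. It assumes that `error` is a string and that a retryable message contains the words “try again.” The step names it returns are hypothetical:

```python
def next_step(validation):
    """Pick the next step from a decoded validate response."""
    if validation["status"] == "success":
        # Validation tests at most one workspace, so check the rest.
        return "check_workspaces"
    # Assumption: `error` is a string, and a retryable message says "try again".
    message = (validation.get("error") or "").lower()
    if "try again" in message:
        return "follow_message_and_validate_again"
    return "troubleshoot"
```

Matching on message text is fragile, so log the full `error` message for the person who handles the alert.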

To check the workspaces:

1. [List your workspaces](https://platform.claude.com/docs/en/api/organization/workspaces/list) with `include_default=true`.
2. Find those with the key’s ID in `external_key_id`.
3. Send a Messages API request in each one, with an API key that can act in that workspace.

| Result of the request | What it means for the workspace |
| ----- | ----- |
| [`cmek_key_disabled`](https://platform.claude.com/docs/en/manage-claude/cmek-troubleshooting#cmek-key-disabled) or [`cmek_key_network_blocked`](https://platform.claude.com/docs/en/manage-claude/cmek-troubleshooting#cmek-key-network-blocked) error | Your KMS refuses Anthropic. |
| [`cmek_key_unreachable`](https://platform.claude.com/docs/en/manage-claude/cmek-troubleshooting#cmek-key-unreachable) error | Anthropic can’t reach your KMS. |
| Success | The key works, or it stopped working less than an hour ago. |

[Requests can succeed for up to 1 hour](https://platform.claude.com/docs/en/manage-claude/cmek-key-lifecycle#what-each-action-does) after a key stops working, so if a request succeeds, send it again an hour after `external_key.failed`. An error can last a few minutes after a fix.

After a fix, repeat these checks. Don’t wait for `external_key.recovered`, which might not arrive.
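
The workspace checks can be sketched as follows. The `send_test_message` helper and the result labels are hypothetical, and the sketch assumes each listed workspace has an `id` field:

```python
REFUSED = {"cmek_key_disabled", "cmek_key_network_blocked"}


def check_workspaces(key_id, workspaces, send_test_message):
    """Map each workspace that uses the key to the result of a test request.

    send_test_message is a hypothetical helper that sends a Messages API request
    in a workspace and returns the error name, or None on success.
    """
    results = {}
    for workspace in workspaces:
        if workspace.get("external_key_id") != key_id:
            continue  # This workspace uses another key, or none.
        error = send_test_message(workspace["id"])  # Assumption: `id` field.
        if error is None:
            # A success can be misleading for up to 1 hour after a failure.
            results[workspace["id"]] = "check_again_later"
        elif error in REFUSED:
            results[workspace["id"]] = "kms_refuses"
        elif error == "cmek_key_unreachable":
            results[workspace["id"]] = "kms_unreachable"
        else:
            results[workspace["id"]] = "other_error"
    return results
```

Pass in the workspaces from a list request with `include_default=true`, so that the default workspace is checked too.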

### When encryption key events arrive

If each workspace that uses the key gets about one Messages API request a minute, the events usually arrive at these times. With less traffic, they take longer:

* **`external_key.failed`:** Within 30 minutes of someone disabling the key or removing Anthropic’s access to it. Requests might still succeed when it arrives.
* **`external_key.recovered`:** About 30 minutes after the key works again.

### When an encryption key event might not arrive

Don’t make these events your only signal. Also, alert on the three `cmek_key` errors from the Messages API, and [catch up on missed events](https://platform.claude.com/docs/en/manage-claude/organization-webhooks#catch-up-on-missed-events) at a regular interval.

In these cases, you might miss one or both events:

| Case | What you might miss |
| ----- | ----- |
| No request uses the key | `external_key.failed`, because Anthropic sees a refusal only when a request uses the key |
| No request uses the key within about a day of the last refusal | `external_key.recovered`, because Anthropic stops waiting for a success |
| Your KMS has an outage or times out | Both events, because an outage isn’t a refusal |
| Keys at several organizations start to fail at about the same time | Both events and the emails, because the cause might be Anthropic or a cloud provider |
| [Your default workspace’s encryption key](https://platform.claude.com/docs/en/manage-claude/organization-webhooks#if-your-default-workspace-uses-an-encryption-key) fails, and it encrypts your endpoint’s name, description, or signing secret | Every event until the key works again, including its own `external_key.failed` |

Because you can miss either event, you might receive `external_key.failed` twice in a row, or `external_key.recovered` with no `external_key.failed` before it.

## Customer-owned storage events

These events are about the buckets that you use as [customer-owned storage](https://platform.claude.com/docs/en/manage-claude/enterprise-frontier-safeguards/customer-owned-storage). The Admin API calls such a bucket External Storage, so the event types start with `external_storage`:

| Event | Trigger |
| ----- | ----- |
| `external_storage.failed` | A bucket fails [Anthropic’s daily check](https://platform.claude.com/docs/en/manage-claude/enterprise-frontier-safeguards/external-storage-manage#bucket-health). |
| `external_storage.recovered` | After Anthropic sends `external_storage.failed`, the bucket passes a check again. |

The check covers each bucket that a workspace uses for [Sealed Safety Data](https://platform.claude.com/docs/en/manage-claude/enterprise-frontier-safeguards/customer-owned-storage#what-is-stored). It also covers each bucket in the [`draining` status](https://platform.claude.com/docs/en/manage-claude/enterprise-frontier-safeguards/external-storage-manage?method=api#api-check), which is a bucket that workspaces have stopped using. Don’t rely on these events for a bucket that receives only Transcripts and Safety Cases.

Only the daily check starts these events. There’s no test event.

When a bucket fails or recovers, Anthropic usually also emails the members of your organization whose role lets them manage encryption keys, such as `admin`. Your organization doesn’t need an encryption key to get these emails.

To receive the events, your organization needs organization webhooks, as [Before you start](https://platform.claude.com/docs/en/manage-claude/organization-webhooks#before-you-begin) describes.

The event names the bucket in `data.id`, which starts with `estrg_`:

```json
{
  "type": "event",
  "id": "whe_2b7e9d4c1a6f8035e2d9b6c3a0f51e84",
  "created_at": "2026-12-02T06:41:19.305127Z",
  "data": {
    "type": "external_storage.failed",
    "id": "estrg_01SDCCSbTxrXDpWc1phhtcfK",
    "organization_id": "org_011CZkZBj9RsYd3wNcHvKq6t"
  }
}
```

* **Time:** `created_at` is when Anthropic first tried to send the event, not when the check ran. It can include fractional seconds.
* **Cause and workspaces:** The event doesn’t say why the bucket failed or which workspaces use it.

### Respond to a storage event

After you return `2xx` for either event, [get the bucket](https://platform.claude.com/docs/en/manage-claude/enterprise-frontier-safeguards/external-storage-manage?method=api#api-check) with `GET /v1/organizations/external_storage/{external_storage_id}`. Use `data.id` as the ID, and an Admin API key or an `org:admin` token. The requests in this section need the `anthropic-beta: efs-2026-10-01` header. For a Google Cloud Storage bucket, the same request and its statuses are in [Check your bucket’s status](https://platform.claude.com/docs/en/manage-claude/enterprise-frontier-safeguards/external-storage?bucket=gcs&method=api#gcs-api-check).

The response isn’t a live test. `status.healthy` says whether the bucket passed the latest check that reached a result, and `status.last_checked_at` says when that check ran.

If `status.healthy` is `false`:

1. Tell your Anthropic account team right away, once for each failure. Sealed Safety Data that doesn’t reach your bucket might be lost.
2. Follow [If your bucket stops working](https://platform.claude.com/docs/en/manage-claude/enterprise-frontier-safeguards/external-storage-manage#if-your-bucket-stops-working).
3. Get the bucket again about a day after `status.last_checked_at`. If `status.healthy` is still `false`, repeat from step 2.

`status.healthy` usually stays `false` until the next check passes. Don’t wait for `external_storage.recovered`, which might not arrive. If writes still work, look for a changed setting, such as [an added lifecycle rule](https://platform.claude.com/docs/en/manage-claude/enterprise-frontier-safeguards/external-storage-manage#what-removes-data), which also fails the check.

If `status.healthy` is `true` after a failure, tell your Anthropic account team that the bucket works again. They can then confirm whether Anthropic needs to recover data from the time it failed.
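
One way to report each failure only once is to remember which buckets you have already reported. In this sketch, the function, the action names, and the `reported` set are hypothetical. Pass the event’s `data.id` as `bucket_id`. `status.last_checked_at` is an RFC 3339 timestamp:

```python
from datetime import datetime, timedelta


def bucket_actions(bucket_id, bucket, reported):
    """Return the actions to take for a bucket, and update `reported`.

    reported is a hypothetical set of bucket IDs with a failure you've reported.
    In production, keep it in durable storage.
    """
    status = bucket["status"]
    actions = []
    if status["healthy"] is False:
        if bucket_id not in reported:
            reported.add(bucket_id)
            actions.append("report_failure")
        actions.append("follow_repair_steps")
        # The timestamp is in RFC 3339. The replace handles a trailing "Z".
        checked = datetime.fromisoformat(status["last_checked_at"].replace("Z", "+00:00"))
        actions.append(f"get_again_after {(checked + timedelta(days=1)).isoformat()}")
    elif status["healthy"] is True and bucket_id in reported:
        reported.discard(bucket_id)
        actions.append("report_recovery")
    return actions
```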

To see which workspaces a failure affects:

1. [List your workspaces](https://platform.claude.com/docs/en/api/organization/workspaces/list) with `include_default=true`.
2. Look for the bucket’s ID in the `external_storage_id` fields under [`inference_data_privacy`](https://platform.claude.com/docs/en/manage-claude/enterprise-frontier-safeguards/external-storage?method=api#api-attach).
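
This sketch of step 2 searches `inference_data_privacy` at any depth, so it doesn’t depend on how the object is nested. The function names are hypothetical, and it assumes each listed workspace has an `id` field:

```python
def uses_bucket(value, bucket_id):
    """Return True if any nested external_storage_id equals bucket_id."""
    if isinstance(value, dict):
        if value.get("external_storage_id") == bucket_id:
            return True
        return any(uses_bucket(child, bucket_id) for child in value.values())
    if isinstance(value, list):
        return any(uses_bucket(child, bucket_id) for child in value)
    return False


def affected_workspaces(workspaces, bucket_id):
    """Return the IDs of the workspaces that use the bucket."""
    return [
        workspace["id"]  # Assumption: the workspace has an `id` field.
        for workspace in workspaces
        if uses_bucket(workspace.get("inference_data_privacy"), bucket_id)
    ]
```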

### When storage events arrive

The check runs once a day, so an event can arrive a day or more after the change in your bucket:

* **`external_storage.failed`:** Usually about 15 minutes after the check that fails. While the bucket keeps failing, later checks don’t send it again.
* **`external_storage.recovered`:** Usually within minutes of the next daily check that passes.

### When a storage event might not arrive

Don’t make these events your only signal. Also, [watch for objects arriving in your bucket](https://platform.claude.com/docs/en/manage-claude/enterprise-frontier-safeguards/external-storage-manage#if-your-bucket-stops-working) while you send requests, and [catch up on missed events](https://platform.claude.com/docs/en/manage-claude/organization-webhooks#catch-up-on-missed-events) at a regular interval.

In these cases, you might miss one or both events:

| Case | What you might miss | `status.healthy` |
| ----- | ----- | ----- |
| Writes fail and work again between two checks | Both events | Unchanged |
| Only the IAM roles for Transcripts and Safety Cases fail | Both events | Might not change |
| The check reaches no result | Both events, until a check reaches a result | Unchanged |
| The bucket failed before you added these events to an endpoint | `external_storage.failed` | `false` |
| Buckets at several organizations, yours included, start failing on the same day | Both events and the emails | Usually `false` |
| [Your default workspace’s encryption key](https://platform.claude.com/docs/en/manage-claude/organization-webhooks#if-your-default-workspace-uses-an-encryption-key) fails, and it encrypts your endpoint’s name, description, or signing secret | Every event until the key works again | Up to date |

Two of these cases need a check of your own:

* **The IAM roles for Transcripts and Safety Cases:** The daily check can pass while they fail, so watch for those objects in your bucket.
* **A check that reaches no result:** `status.last_checked_at` stops moving. A removed or changed IAM role can cause this, so check the roles that give Anthropic access.

Because you can miss either event, you might receive `external_storage.failed` twice in a row, or `external_storage.recovered` with no `external_storage.failed` before it.

## Endpoint fields

An organization webhook endpoint has these fields:

| Field | Type | Description |
| ----- | ----- | ----- |
| `id` | string | The endpoint’s ID, which starts with `wep_`. Set by Anthropic. |
| `url` | string | Where Anthropic sends events. Must be HTTPS on port 443, with a public domain name, not an IP address. Two enabled organization webhook endpoints in your organization can’t share a URL. |
| `enabled_events` | array of strings | The [event types](https://platform.claude.com/docs/en/manage-claude/organization-webhooks#event-types) this endpoint receives. A create request must list at least one. |
| `name` | string | An optional label for your own use. |
| `description` | string | An optional description for your own use. |
| `state` | string | `enabled` or `disabled`. |
| `disabled_reason` | string | Why Anthropic disabled the endpoint. Empty otherwise. |
| `created_at` | string | When the endpoint was created. Set by Anthropic. |
| `updated_at` | string | When the endpoint last changed. Set by Anthropic. |
| `signing_secret` | string | A `whsec_`-prefixed secret, created with the endpoint. Only the responses that create the endpoint or replace the secret include it, so store it securely. |

```json
{
  "id": "wep_011CZkZDf8HnUq2mTxRbVn4s",
  "url": "https://example.com/anthropic-webhooks",
  "name": "Enforcement actions",
  "description": "",
  "enabled_events": [
    "user_profile.enforcement_action_opened",
    "user_profile.enforcement_action_resolved"
  ],
  "state": "enabled",
  "disabled_reason": "",
  "created_at": "2026-10-20T19:00:00Z",
  "updated_at": "2026-10-20T19:00:00Z"
}
```

An organization can have up to 32 organization webhook endpoints. Disabled webhook endpoints still count toward this total.
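
You can catch some `url` mistakes before you send a request. This sketch checks only the rules that are visible in the string. The function name is hypothetical, and the API might apply more checks:

```python
import ipaddress
from urllib.parse import urlsplit


def url_problems(url):
    """Return the endpoint URL rules that this URL visibly breaks."""
    parts = urlsplit(url)
    problems = []
    if parts.scheme != "https":
        problems.append("not HTTPS")
    # With no explicit port, HTTPS uses 443.
    if parts.port not in (None, 443):
        problems.append("not port 443")
    host = parts.hostname or ""
    try:
        ipaddress.ip_address(host)
        problems.append("IP address")
    except ValueError:
        # Assumption: a name with no dot, such as localhost, isn't public.
        if "." not in host:
            problems.append("not a public domain name")
    return problems
```

An empty result doesn’t prove that the domain resolves to a public address, or that no other enabled endpoint uses the URL.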

## Deliveries

Deliveries follow the [Standard Webhooks](https://www.standardwebhooks.com/) specification. Each one carries the `webhook-id`, `webhook-timestamp`, and `webhook-signature` headers. Before you trust an event, verify its signature with the endpoint’s signing secret, using any Standard Webhooks library.
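
To show roughly what such a library checks, this sketch implements the specification’s symmetric (`v1`) HMAC-SHA256 scheme. The function names are hypothetical, and the 5-minute timestamp tolerance is an assumption. In production, use a library:

```python
import base64
import hashlib
import hmac
import time

TOLERANCE_SECONDS = 5 * 60  # Assumption: reject deliveries more than 5 minutes off.


def expected_signature(secret, msg_id, timestamp, body):
    """Return the base64 HMAC-SHA256 of "id.timestamp.body"."""
    # The part after whsec_ is the base64-encoded key.
    key = base64.b64decode(secret.removeprefix("whsec_"))
    signed = f"{msg_id}.{timestamp}.".encode() + body
    return base64.b64encode(hmac.new(key, signed, hashlib.sha256).digest())


def verify(secret, headers, body, now=None):
    """Return True if the raw body bytes match a signature in the headers."""
    timestamp = headers["webhook-timestamp"]
    now = time.time() if now is None else now
    if abs(now - int(timestamp)) > TOLERANCE_SECONDS:
        return False  # Limits replays of an old delivery.
    expected = expected_signature(secret, headers["webhook-id"], timestamp, body)
    # The header holds one or more space-separated "version,signature" pairs.
    for candidate in headers["webhook-signature"].split():
        version, _, signature = candidate.partition(",")
        if version == "v1" and hmac.compare_digest(signature.encode(), expected):
            return True
    return False
```

Verify the raw request body. If you parse the JSON and serialize it again, the bytes can change and the signature won’t match.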

Return any `2xx` status within 5 seconds, and do slow work afterward. Any other response, or no response, counts as a failed attempt.

* **Duplicates:** An endpoint might receive the same event more than once, with the same event `id` (the same value as the `webhook-id` header). Deduplicate on it.

* **Retries:** If a delivery fails, Anthropic retries it a few times over the next few minutes. If every attempt fails, Anthropic drops the event, so even a short outage of your endpoint can lose events.

* **Automatic disabling:** Anthropic disables an endpoint when:

  * It returns a redirect (`3xx`).
  * Its URL resolves to a non-public IP address.
  * Its deliveries keep failing.

  Anthropic skips events for a disabled endpoint and doesn’t send them later.
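
A minimal sketch of a receiver that follows these rules verifies the delivery, skips duplicates, queues the work, and returns right away. The `Receiver` class and the `verify` callable are hypothetical, and the in-memory set and queue stand in for durable storage:

```python
import json
import queue


class Receiver:
    """Hypothetical core of a webhook handler, independent of any web framework."""

    def __init__(self, verify):
        # verify(headers, body) returns True when the signature is valid.
        self.verify = verify
        self.seen = set()  # Assumption: a durable store in production.
        self.jobs = queue.Queue()  # A separate worker does the slow work.

    def handle(self, headers, body):
        """Return the HTTP status code to send for one delivery."""
        if not self.verify(headers, body):
            return 401
        event_id = headers["webhook-id"]
        if event_id not in self.seen:
            self.jobs.put(json.loads(body))
            # Mark the ID as seen only after the event is queued.
            self.seen.add(event_id)
        # A duplicate also gets a 2xx, so it doesn't count as a failed attempt.
        return 200
```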

### Catch up on missed events

Anthropic doesn’t tell you when it drops an event, disables an endpoint, or skips an event for a disabled endpoint. Catch up at a regular interval, such as once a day, and at these times:

* When you first add event types to an endpoint
* After an outage of your endpoint
* After you turn an endpoint back on

Each time, check that your endpoint’s `state` is `enabled`. Then, check the resources behind each group of events that you use:

* **User profiles:** List your profiles by enforcement status, as in [Before your first event](https://platform.claude.com/docs/en/manage-claude/organization-webhooks#before-your-first-event). A profile that’s missing from those lists has no open action.

* **Encryption keys:** [List your keys](https://platform.claude.com/docs/en/api/organization/external_keys/list), and [validate each one](https://platform.claude.com/docs/en/manage-claude/organization-webhooks#respond-to-an-encryption-key-event). If you received no event for the key, a `success` needs no more checks unless Messages API requests fail.

* **Customer-owned storage:** [List your buckets](https://platform.claude.com/docs/en/manage-claude/enterprise-frontier-safeguards/external-storage-manage?method=api#api-check), and look at each bucket that the daily check covers:

  * If `status.healthy` is `false`, follow [Respond to a storage event](https://platform.claude.com/docs/en/manage-claude/organization-webhooks#respond-to-a-storage-event).
  * If `status.last_checked_at` is more than 2 days old, tell your Anthropic account team.
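
The endpoint and storage parts of a catch-up run can be sketched as follows. The function and the finding labels are hypothetical. The sketch takes the buckets as a mapping from bucket ID to bucket. `status.last_checked_at` is an RFC 3339 timestamp:

```python
from datetime import datetime, timedelta, timezone

STALE_AFTER = timedelta(days=2)


def catch_up_findings(endpoint, buckets, now=None):
    """Return (resource ID, finding) pairs that need a person's attention.

    buckets maps each bucket's ID to the bucket.
    buckets should hold only the buckets that the daily check covers.
    """
    now = now or datetime.now(timezone.utc)
    findings = []
    if endpoint["state"] != "enabled":
        findings.append((endpoint["id"], "endpoint_disabled"))
    for bucket_id, bucket in buckets.items():
        status = bucket["status"]
        if status["healthy"] is False:
            findings.append((bucket_id, "unhealthy"))
        # The timestamp is in RFC 3339. The replace handles a trailing "Z".
        checked = datetime.fromisoformat(status["last_checked_at"].replace("Z", "+00:00"))
        if now - checked > STALE_AFTER:
            findings.append((bucket_id, "check_is_stale"))
    return findings
```

The two bucket tests are independent, because a bucket can look healthy only because its last check with a result is old.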

## Manage endpoints

With the Admin API, you can make these requests:

| Task | Request |
| ----- | ----- |
| List your organization’s endpoints | [`GET /v1/organizations/webhooks`](https://platform.claude.com/docs/en/api/beta/organization/webhooks/list) |
| Create an endpoint | [`POST /v1/organizations/webhooks`](https://platform.claude.com/docs/en/api/beta/organization/webhooks/create) |
| Get one endpoint | [`GET /v1/organizations/webhooks/{webhook_endpoint_id}`](https://platform.claude.com/docs/en/api/beta/organization/webhooks/retrieve) |
| Update an endpoint’s `url`, `name`, `description`, `enabled_events`, or `state` | [`POST /v1/organizations/webhooks/{webhook_endpoint_id}`](https://platform.claude.com/docs/en/api/beta/organization/webhooks/update) |
| Delete an endpoint | [`DELETE /v1/organizations/webhooks/{webhook_endpoint_id}`](https://platform.claude.com/docs/en/api/beta/organization/webhooks/delete) |
| Replace the signing secret | [`POST /v1/organizations/webhooks/{webhook_endpoint_id}/regenerate_signing_secret`](https://platform.claude.com/docs/en/api/beta/organization/webhooks/regenerate_signing_secret) |

In an update, `enabled_events` replaces the endpoint’s whole list of event types. An empty list doesn’t clear the list: the endpoint keeps the event types it had. To stop deliveries, send `"state": "disabled"` or delete the endpoint.

To turn an endpoint back on, including after Anthropic disabled it, send `"state": "enabled"` in an update request.
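
Because an update replaces the whole list, adding an event type means reading the current list first. This sketch shows that pattern and a `state` change. The `api` helper and the function names are hypothetical:

```python
def add_event_types(api, endpoint_id, new_types):
    """Add event types to an endpoint and keep the ones it already has.

    api is a hypothetical helper: api(method, path, body) sends an authenticated
    request with the beta header and returns the decoded JSON response.
    """
    path = f"/v1/organizations/webhooks/{endpoint_id}"
    current = api("GET", path, None)["enabled_events"]
    # dict.fromkeys removes duplicates and keeps the original order.
    merged = list(dict.fromkeys([*current, *new_types]))
    return api("POST", path, {"enabled_events": merged})


def set_enabled(api, endpoint_id, enabled):
    """Turn deliveries to an endpoint on or off."""
    path = f"/v1/organizations/webhooks/{endpoint_id}"
    return api("POST", path, {"state": "enabled" if enabled else "disabled"})
```

If two callers run `add_event_types` at the same time, the later update can overwrite the earlier one.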

When you replace the signing secret, the old secret stops working at once. Deliveries from then on, including retries of earlier events, are signed with the new secret, so update your receiver right away.
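
To keep that gap short, store the new secret in the same step that requests it. In this sketch, `api` and `store_secret` are hypothetical helpers, and it assumes your receiver reads the secret from that store:

```python
def rotate_signing_secret(api, store_secret, endpoint_id):
    """Replace an endpoint's signing secret and store the new one.

    api(method, path) is a hypothetical helper that returns the decoded response.
    store_secret(endpoint_id, secret) is a hypothetical secret store write.
    """
    path = f"/v1/organizations/webhooks/{endpoint_id}/regenerate_signing_secret"
    response = api("POST", path)
    # Later get and list responses don't include the secret, so store it now.
    store_secret(endpoint_id, response["signing_secret"])
```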

Send the `anthropic-beta: webhooks-2026-10-07` header with every request. The SDKs and the CLI send it for you. This example lists your organization’s endpoints, using an Admin API key from `ANTHROPIC_API_KEY`:

<CodeGroup>
  ```bash cURL
  curl "https://api.anthropic.com/v1/organizations/webhooks" \
    -H "x-api-key: $ANTHROPIC_API_KEY" \
    -H "anthropic-version: 2026-10-21" \
    -H "anthropic-beta: webhooks-2026-10-07"
  ```

  ```bash CLI
  ant beta:organization:webhooks list
  ```

  ```python Python
  import anthropic

  client = anthropic.Anthropic()

  endpoints = client.beta.organization.webhooks.list()

  for endpoint in endpoints:
      print(f"{endpoint.id}: {endpoint.url} ({endpoint.state})")
  ```

  ```typescript TypeScript
  import Anthropic from "@anthropic-ai/sdk";

  const client = new Anthropic();

  const endpoints = await client.beta.organization.webhooks.list();

  for await (const endpoint of endpoints) {
    console.log(`${endpoint.id}: ${endpoint.url} (${endpoint.state})`);
  }
  ```

  ```csharp C#
  using Anthropic;

  AnthropicClient client = new();

  var page = await client.Beta.Organization.Webhooks.List();

  await foreach (var endpoint in page.Paginate())
  {
      Console.WriteLine($"{endpoint.ID}: {endpoint.Url} ({endpoint.State.Raw()})");
  }
  ```

  ```go Go
  package main

  import (
  	"context"
  	"fmt"
  	"log"

  	"github.com/anthropics/anthropic-sdk-go/v2"
  )

  func main() {
  	client := anthropic.NewClient()
  	endpoints := client.Beta.Organization.Webhooks.ListAutoPaging(context.Background(), anthropic.BetaOrganizationWebhookListParams{})

  	for endpoints.Next() {
  		endpoint := endpoints.Current()
  		fmt.Printf("%s: %s (%s)\n", endpoint.ID, endpoint.URL, endpoint.State)
  	}
  	if err := endpoints.Err(); err != nil {
  		log.Fatal(err)
  	}
  }
  ```

  ```java Java
  import com.anthropic.client.AnthropicClient;
  import com.anthropic.client.okhttp.AnthropicOkHttpClient;

  void main() {
      AnthropicClient client = AnthropicOkHttpClient.fromEnv();

      var endpoints = client.beta().organization().webhooks().list();

      for (var endpoint : endpoints.autoPager()) {
          IO.println(endpoint.id() + ": " + endpoint.url() + " (" + endpoint.state().asString() + ")");
      }
  }
  ```

  ```php PHP
  use Anthropic\Client;

  $client = new Client();

  $endpoints = $client->beta->organization->webhooks->list();

  foreach ($endpoints->pagingEachItem() as $endpoint) {
      echo "{$endpoint->id}: {$endpoint->url} ({$endpoint->state})\n";
  }
  ```

  ```ruby Ruby
  require "anthropic"

  client = Anthropic::Client.new

  endpoints = client.beta.organization.webhooks.list

  endpoints.auto_paging_each do |endpoint|
    puts "#{endpoint.id}: #{endpoint.url} (#{endpoint.state})"
  end
  ```

  ```rust Rust
  // cargo add anthropic --features admin
  let client = Client::from_env()?;

  let webhooks = client.beta().organization().webhooks();
  let params = WebhookListParams::new();
  let mut endpoints = webhooks.list(params).auto_pager();

  while let Some(endpoint) = endpoints.try_next().await? {
      println!("{}: {} ({})", endpoint.id, endpoint.url, endpoint.state);
  }
  ```
</CodeGroup>

With no endpoints, the API returns an empty list:

```json
{
  "data": [],
  "has_more": false
}
```

A list returns up to 20 endpoints by default. Set `limit` to get up to 100. If `has_more` is `true`, pass the response’s `last_id` as `after_id` to get the next page.
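
If you call the API without an SDK, you can page through the list yourself. This sketch reuses the headers from the cURL request that lists endpoints. The function names are hypothetical:

```python
import json
import os
from urllib.parse import urlencode
from urllib.request import Request, urlopen


def get_json(path):
    """Send an authenticated GET request and return the decoded JSON body."""
    request = Request(
        "https://api.anthropic.com" + path,
        headers={
            "x-api-key": os.environ["ANTHROPIC_API_KEY"],
            "anthropic-version": "2026-10-21",
            "anthropic-beta": "webhooks-2026-10-07",
        },
    )
    with urlopen(request) as response:
        return json.load(response)


def list_endpoints(fetch=get_json, limit=20):
    """Yield every endpoint, one page at a time."""
    params = {"limit": limit}
    while True:
        body = fetch("/v1/organizations/webhooks?" + urlencode(params))
        yield from body["data"]
        if not body["has_more"]:
            return
        # Continue after the last endpoint on this page.
        params["after_id"] = body["last_id"]
```

An organization has at most 32 endpoints, so `limit=100` should return them all in one request.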

This example creates an endpoint for the two user profile events, which Anthropic doesn’t send. The response includes the endpoint’s `signing_secret`, so store it before you discard the response. To receive other events, such as `external_key.failed` and `external_key.recovered`, list their types in `enabled_events` instead:

<CodeGroup>
  ```bash cURL
  curl "https://api.anthropic.com/v1/organizations/webhooks" \
    -H "x-api-key: $ANTHROPIC_API_KEY" \
    -H "anthropic-version: 2026-10-21" \
    -H "anthropic-beta: webhooks-2026-10-07" \
    -H "content-type: application/json" \
    -d '{
      "url": "https://example.com/anthropic-webhooks",
      "name": "Enforcement actions",
      "enabled_events": [
        "user_profile.enforcement_action_opened",
        "user_profile.enforcement_action_resolved"
      ]
    }'
  ```

  ```bash CLI
  ant beta:organization:webhooks create \
    --url https://example.com/anthropic-webhooks \
    --name "Enforcement actions" \
    --enabled-event user_profile.enforcement_action_opened \
    --enabled-event user_profile.enforcement_action_resolved
  ```

  ```python Python
  import anthropic

  client = anthropic.Anthropic()

  endpoint = client.beta.organization.webhooks.create(
      url="https://example.com/anthropic-webhooks",
      name="Enforcement actions",
      enabled_events=[
          "user_profile.enforcement_action_opened",
          "user_profile.enforcement_action_resolved",
      ],
  )

  print(endpoint.id)
  ```

  ```typescript TypeScript
  import Anthropic from "@anthropic-ai/sdk";

  const client = new Anthropic();

  const endpoint = await client.beta.organization.webhooks.create({
    url: "https://example.com/anthropic-webhooks",
    name: "Enforcement actions",
    enabled_events: [
      "user_profile.enforcement_action_opened",
      "user_profile.enforcement_action_resolved"
    ]
  });

  console.log(endpoint.id);
  ```

  ```csharp C#
  using Anthropic;
  using Anthropic.Models.Beta.Organization.Webhooks;

  AnthropicClient client = new();

  var endpoint = await client.Beta.Organization.Webhooks.Create(new WebhookCreateParams
  {
      UrlValue = "https://example.com/anthropic-webhooks",
      Name = "Enforcement actions",
      EnabledEvents =
      [
          EnabledEvent.UserProfileEnforcementActionOpened,
          EnabledEvent.UserProfileEnforcementActionResolved,
      ],
  });

  Console.WriteLine(endpoint.ID);
  ```

  ```go Go
  package main

  import (
  	"context"
  	"fmt"
  	"log"

  	"github.com/anthropics/anthropic-sdk-go/v2"
  )

  func main() {
  	client := anthropic.NewClient()

  	endpoint, err := client.Beta.Organization.Webhooks.New(context.Background(), anthropic.BetaOrganizationWebhookNewParams{
  		URL:  "https://example.com/anthropic-webhooks",
  		Name: anthropic.String("Enforcement actions"),
  		EnabledEvents: []string{
  			"user_profile.enforcement_action_opened",
  			"user_profile.enforcement_action_resolved",
  		},
  	})
  	if err != nil {
  		log.Fatal(err)
  	}

  	fmt.Println(endpoint.ID)
  }
  ```

  ```java Java
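  import com.anthropic.client.AnthropicClient;
  import com.anthropic.client.okhttp.AnthropicOkHttpClient;
  import com.anthropic.models.beta.organization.webhooks.WebhookCreateParams;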

  void main() {
      AnthropicClient client = AnthropicOkHttpClient.fromEnv();

      var params = WebhookCreateParams.builder()
          .url("https://example.com/anthropic-webhooks")
          .name("Enforcement actions")
          .addEnabledEvent(WebhookCreateParams.EnabledEvent.USER_PROFILE_ENFORCEMENT_ACTION_OPENED)
          .addEnabledEvent(WebhookCreateParams.EnabledEvent.USER_PROFILE_ENFORCEMENT_ACTION_RESOLVED)
          .build();

      var endpoint = client.beta().organization().webhooks().create(params);

      IO.println(endpoint.id());
  }
  ```

  ```php PHP
  <?php

  require __DIR__ . '/vendor/autoload.php';

  use Anthropic\Client;

  $client = new Client();

  $endpoint = $client->beta->organization->webhooks->create(
      url: 'https://example.com/anthropic-webhooks',
      name: 'Enforcement actions',
      enabledEvents: [
          'user_profile.enforcement_action_opened',
          'user_profile.enforcement_action_resolved',
      ],
  );

  echo $endpoint->id, "\n";
  ```

  ```ruby Ruby
  require "anthropic"

  client = Anthropic::Client.new

  endpoint = client.beta.organization.webhooks.create(
    url: "https://example.com/anthropic-webhooks",
    name: "Enforcement actions",
    enabled_events: [
      "user_profile.enforcement_action_opened",
      "user_profile.enforcement_action_resolved"
    ]
  )

  puts endpoint.id
  ```

  ```rust Rust
  use anthropic::{
      Client,
      types::beta::organization::webhooks::{WebhookCreateEnabledEvent, WebhookCreateParams},
  };

  #[tokio::main]
  async fn main() -> anthropic::Result<()> {
      let client = Client::from_env()?;

      let params = WebhookCreateParams::builder()
          .url("https://example.com/anthropic-webhooks")
          .name("Enforcement actions")
          .enabled_events([
              WebhookCreateEnabledEvent::UserProfileEnforcementActionOpened,
              WebhookCreateEnabledEvent::UserProfileEnforcementActionResolved,
          ])
          .build();
      let webhooks = client.beta().organization().webhooks();
      let endpoint = webhooks.create(params).await?;

      println!("{}", endpoint.id);
      Ok(())
  }
  ```
</CodeGroup>

The response is the new endpoint, as shown in [Endpoint fields](https://platform.claude.com/docs/en/manage-claude/organization-webhooks#endpoint-fields), plus its `signing_secret`.
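
Because the secret arrives alongside the other fields, logging the whole response would expose it. The following is a minimal sketch that separates the two, assuming the response body is already parsed into a dictionary. The `save_signing_secret` helper, the file-based storage, and the sample values are hypothetical.

```python
import json
import os
import tempfile


def save_signing_secret(response: dict, path: str) -> dict:
    """Hypothetical helper: store the secret and return the remaining fields."""
    fields = dict(response)  # Copy, so the caller's dictionary is unchanged.
    secret = fields.pop("signing_secret")
    # O_EXCL refuses to overwrite an existing file; 0o600 limits access to the owner.
    fd = os.open(path, os.O_WRONLY | os.O_CREAT | os.O_EXCL, 0o600)
    with os.fdopen(fd, "w") as file:
        file.write(secret)
    return fields


# Hypothetical, abbreviated create response.
response = {
    "id": "example-endpoint-id",
    "url": "https://example.com/anthropic-webhooks",
    "signing_secret": "example-secret",
}

with tempfile.TemporaryDirectory() as directory:
    loggable = save_signing_secret(response, os.path.join(directory, "webhook-secret"))
    print(json.dumps(loggable))  # Contains id and url, but not the secret.
```

A local file keeps the example self-contained. In production, a secrets manager is usually a better place for the value.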

If you have the `admin` organization role, you can instead manage endpoints for encryption key events and customer-owned storage events in the Claude Console. Use the **Organization** tab of the [Webhooks](https://platform.claude.com/settings/webhooks) page. The page shows the signing secret only once, when you create an endpoint or replace its secret.

## If your default workspace uses an encryption key

Anthropic stores your organization’s endpoints in your [default workspace](https://platform.claude.com/docs/en/manage-claude/workspaces#how-workspaces-work). If that workspace uses a [customer-managed encryption key](https://platform.claude.com/docs/en/manage-claude/cmek), Anthropic encrypts these values with the key:

| Value | Requests that encrypt it |
| ----- | ----- |
| `name` and `description` | Create the endpoint, or send any update to it |
| Signing secret | Create the endpoint, or replace the secret |

Anthropic doesn’t encrypt other fields, such as `url`, with your key.

On an endpoint created before [your key takes effect](https://platform.claude.com/docs/en/manage-claude/cmek-how-it-works#when-your-key-takes-effect), each value stays under Anthropic’s key until one of those requests encrypts it. No field shows which key protects a value. To move an endpoint’s values under your key, update the endpoint and replace its secret.
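
Since no field reports the key, one option is to work it out from your own record of requests. This minimal sketch applies the rules above to such a record. The request labels, the function name, and the dates are hypothetical.

```python
from datetime import date

# Hypothetical request labels, mapped to the values each request encrypts.
ENCRYPTS = {
    "create": {"name", "description", "signing_secret"},
    "update": {"name", "description"},
    "replace_secret": {"signing_secret"},
}


def values_under_your_key(requests: list[tuple[date, str]], key_effective: date) -> set[str]:
    """Return the values encrypted by a request sent after the key took effect."""
    protected: set[str] = set()
    for sent, kind in requests:
        if sent > key_effective:
            protected |= ENCRYPTS.get(kind, set())
    return protected


# Hypothetical history: created before the key took effect, updated after.
history = [(date(2026, 1, 10), "create"), (date(2026, 4, 2), "update")]
protected = values_under_your_key(history, key_effective=date(2026, 3, 1))

# Values that are still under Anthropic's key.
print(sorted(ENCRYPTS["create"] - protected))  # ['signing_secret']
```

In this history, the update moved `name` and `description`, but the signing secret stays under Anthropic’s key until you replace it.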

Once your key encrypts any value of an endpoint, the endpoint depends on the key. While Anthropic can’t use the key, deliveries and requests that need it fail, and failed requests usually return a `500` error. The failures affect these endpoints:

| What fails | For which endpoints |
| ----- | ----- |
| Deliveries of every event type | Those that depend on the key |
| Get and delete requests | Those that depend on the key |
| List requests | All, if any endpoint depends on the key |
| Create, update, and replace-secret requests | Usually all |

Anthropic drops the events that it can’t deliver and doesn’t send them later. The endpoints stay enabled, and deliveries resume once Anthropic can use the key again. When they do, [catch up on missed events](https://platform.claude.com/docs/en/manage-claude/organization-webhooks#catch-up-on-missed-events).
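
To catch up, it helps to know roughly when deliveries stopped. One possible approach is to send a list request on a schedule and record its status, because list requests fail whenever any endpoint depends on an unusable key. This minimal sketch turns that record into time windows. The function name and times are hypothetical, and it assumes that `200` means success. Other problems can also fail a request, so a window suggests an outage but doesn’t prove one.

```python
from datetime import datetime


def outage_windows(probes: list[tuple[datetime, int]]) -> list[tuple[datetime, datetime]]:
    """Hypothetical helper: probes are (time, status) pairs in time order."""
    windows = []
    last_ok = None  # Time of the most recent successful probe.
    start = None  # Start of the current window, if one is open.
    for checked_at, status in probes:
        if status != 200:  # Assumption: any other status counts as a failure.
            if start is None:
                # The outage could have begun right after the last success.
                start = last_ok if last_ok is not None else checked_at
        else:
            if start is not None:
                windows.append((start, checked_at))
                start = None
            last_ok = checked_at
    return windows  # An outage still in progress isn't included yet.


# Hypothetical probes, five minutes apart.
probes = [
    (datetime(2026, 11, 1, 9, 0), 200),
    (datetime(2026, 11, 1, 9, 5), 500),
    (datetime(2026, 11, 1, 9, 10), 500),
    (datetime(2026, 11, 1, 9, 15), 200),
]
for begin, end in outage_windows(probes):
    print(f"{begin:%H:%M} to {end:%H:%M}")  # 09:00 to 09:15
```

Each window runs from the last success to the next success, so it errs on the side of covering too much time.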

If you delete the key in your KMS, all of these failures are permanent, and you can’t create another endpoint. For what else stops Anthropic from using a key, see [What happens when you rotate, disable, or delete your encryption key](https://platform.claude.com/docs/en/manage-claude/cmek-key-lifecycle).

## Errors

A request returns a `400` if:

* Its `url` doesn’t meet the rules in [Endpoint fields](https://platform.claude.com/docs/en/manage-claude/organization-webhooks#endpoint-fields), or it’s a create request that lists no event types. The error message says what’s wrong.
* Your organization has no default workspace.
* It would give your organization more than 32 organization webhook endpoints.
* Its `enabled_events` includes an event type that organization webhook endpoints don’t accept. The error message lists the accepted types.
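
You can catch some of these cases before you send a create request. This minimal sketch checks the event types and the 32-endpoint limit, and leaves the `url` rules and the default workspace to the API. The `check_create` function is hypothetical, and it assumes that you supply the current endpoint count and the set of accepted event types.

```python
MAX_ENDPOINTS = 32  # Limit on organization webhook endpoints.


def check_create(enabled_events: list[str], existing_count: int, accepted: set[str]) -> list[str]:
    """Hypothetical helper: return the problems that would likely cause a 400."""
    problems = []
    if not enabled_events:
        problems.append("no event types listed")
    if existing_count + 1 > MAX_ENDPOINTS:
        problems.append(f"would exceed {MAX_ENDPOINTS} endpoints")
    for event_type in sorted(set(enabled_events) - accepted):
        problems.append(f"event type not accepted: {event_type}")
    return problems


# Assumption: a partial set, covering only the event types this caller uses.
accepted = {
    "user_profile.enforcement_action_opened",
    "user_profile.enforcement_action_resolved",
}
print(check_create(["user_profile.enforcement_action_opened"], 31, accepted))  # []
print(check_create([], 32, accepted))
```

An empty result doesn’t guarantee success, so still handle a `400` from the API.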

A request returns a `403` if your account’s role doesn’t include the permission the request needs. The error names that permission.

A request returns a `404` if:

* It doesn’t send the `anthropic-beta: webhooks-2026-10-07` header.
* Anthropic hasn’t turned on organization webhooks for your organization.
* Your organization has HIPAA readiness enabled.
* It uses a type of credential that these requests don’t accept.
* Its `webhook_endpoint_id` doesn’t match an endpoint in your organization.
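
Only the last cause involves an endpoint ID, so a list request can help narrow down a `404` from a request for one endpoint. In this minimal sketch, the function names are hypothetical. It sends a `GET` to `/v1/organizations/webhooks`, which lists endpoints, with `anthropic-version: 2026-10-21`, and you pass the headers for your credential as `auth_headers`.

```python
import urllib.error
import urllib.request
from collections.abc import Callable

BASE_URL = "https://api.anthropic.com"
LIST_PATH = "/v1/organizations/webhooks"  # GET lists endpoints.


def http_status(path: str, auth_headers: dict[str, str]) -> int:
    """Hypothetical helper: send a GET with the beta header and return its status."""
    headers = {
        **auth_headers,
        "anthropic-version": "2026-10-21",  # API version header.
        "anthropic-beta": "webhooks-2026-10-07",
    }
    request = urllib.request.Request(BASE_URL + path, headers=headers)
    try:
        with urllib.request.urlopen(request) as response:
            return response.status
    except urllib.error.HTTPError as error:
        return error.code


def explain_404(status_of: Callable[[str], int]) -> str:
    """Hypothetical helper: call after a request for one endpoint returns a 404."""
    status = status_of(LIST_PATH)
    if status == 200:
        # The list request has no ID, so the ID or the original headers differ.
        return "check webhook_endpoint_id and the original request's headers"
    if status == 404:
        return "check organization access, HIPAA readiness, and credential type"
    return f"inconclusive: list request returned {status}"


# Offline example with a stubbed status instead of a network call.
print(explain_404(lambda path: 404))
```

To run it against the API, pass `lambda path: http_status(path, auth_headers)`.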

A request returns a `409` if:

* It would make two enabled organization webhook endpoints share a URL.
* Another request changed your organization’s endpoints at the same time. Retry the request.
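
Both cases return the same status, but a retry fixes only the second. This minimal sketch retries a limited number of times with exponential backoff and random jitter. The `send_with_retry` function, the attempt count, and the delay are hypothetical, and it assumes that `send` makes the request and returns its HTTP status.

```python
import random
import time
from collections.abc import Callable


def send_with_retry(send: Callable[[], int], attempts: int = 4, base_delay: float = 0.5) -> int:
    """Hypothetical helper: retry on 409 and return the final status."""
    status = send()
    for retry in range(attempts - 1):
        if status != 409:
            break
        # Wait a random time up to a limit that doubles with each retry.
        time.sleep(random.uniform(0, base_delay * 2**retry))
        status = send()
    return status


# Offline example: two concurrent-change conflicts, then success.
statuses = iter([409, 409, 200])
print(send_with_retry(lambda: next(statuses), base_delay=0.01))  # 200
```

If the final status is still `409`, check whether another enabled endpoint already uses the same URL.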