---
title: User management
url: https://platform.claude.com/docs/en/manage-claude/user-management
description: "Manage the people in your Claude Enterprise organization with the Admin API: list members and change roles, send and withdraw invites, manage groups, and read custom roles."
---

This page covers managing the people in your **Claude Enterprise** (claude.ai) organization programmatically, using the [Admin API endpoints](https://platform.claude.com/docs/en/api/beta/organization):

* List members and look them up by email address
* Change a member’s role
* Remove members or sign them out everywhere without removing them (in beta)
* Send and withdraw invites
* Manage your enterprise’s groups and their membership
* Read your organization’s custom roles

For Claude Console (Claude Platform) organizations, see the [Admin API](https://platform.claude.com/docs/en/manage-claude/admin-api) page.

## Which endpoints can your organization use?

The Admin API is a single set of endpoints under `https://api.anthropic.com/v1/organizations/`. Claude Console and Claude Enterprise organizations authenticate with different [Admin API keys](https://platform.claude.com/docs/en/manage-claude/admin-api-keys), and each organization type has access to a different subset of the endpoints:

| Endpoints | Claude Console (Claude Platform) | Claude Enterprise (claude.ai) |
| ----- | ----- | ----- |
| [Members](https://platform.claude.com/docs/en/manage-claude/user-management#members) and [invites](https://platform.claude.com/docs/en/manage-claude/user-management#invites) | Available (see the [Admin API](https://platform.claude.com/docs/en/manage-claude/admin-api) page) | Available (this page) |
| [Groups](https://platform.claude.com/docs/en/manage-claude/user-management#groups) | Not available | Available (this page) |
| [Custom roles](https://platform.claude.com/docs/en/manage-claude/user-management#custom-roles) | Not available | Available, read-only (this page) |
| [Plugins](https://platform.claude.com/docs/en/manage-claude/plugins-api), [project tags](https://platform.claude.com/docs/en/manage-claude/project-tags), and [Claude Tag](https://platform.claude.com/docs/en/manage-claude/claude-tag-api) | Not available | Available. Project tags and Claude Tag are in beta. |
| [Claude Academy enrollments](https://platform.claude.com/docs/en/manage-claude/academy-enrollments) | Not available | Available, except to organizations with HIPAA readiness enabled |
| [IP allowlist](https://platform.claude.com/docs/en/manage-claude/ip-allowlist-api) | Available in beta | Available in beta |
| [Spend limits](https://platform.claude.com/docs/en/manage-claude/spend-limits-api) | Not available | Available |
| Usage and cost reports | Available through the [Usage and Cost Analytics API](https://platform.claude.com/docs/en/manage-claude/usage-cost-analytics-api) | Available through the [Usage and Cost Analytics API](https://platform.claude.com/docs/en/manage-claude/usage-cost-analytics-api) and the [Claude Enterprise Analytics API](https://platform.claude.com/docs/en/manage-claude/analytics-api#get-access-to-the-claude-enterprise-analytics-api) |
| [Workspaces](https://platform.claude.com/docs/en/manage-claude/workspaces), [API keys](https://platform.claude.com/docs/en/manage-claude/admin-api#api-keys), [rate limits](https://platform.claude.com/docs/en/manage-claude/rate-limits-api), and the other endpoints on the [Admin API](https://platform.claude.com/docs/en/manage-claude/admin-api) page | Available | Not available |

Members and invites are the same endpoints for both organization types; this page documents their Claude Enterprise behavior, including the Claude Enterprise [organization roles](https://platform.claude.com/docs/en/manage-claude/user-management#organization-roles). The group and custom-role endpoints exist only for Claude Enterprise.

<Check>
  **Enterprise Admin API key required**

  For a Claude Enterprise organization, these endpoints require an Enterprise Admin API key with the scope that matches the request.
</Check>

The scope depends on the endpoint:

* Member and invite `GET` endpoints need `read:members`. Custom-role endpoints also accept this scope.
* Member and invite `POST` and `DELETE` endpoints need `write:members`. Assigning the `managed` role also needs `write:rbac_groups`.
* Group `GET` endpoints need `read:rbac_groups`.
* Group `POST` and `DELETE` endpoints need `write:rbac_groups`.

A key with the read-only `read:org_audit` scope can also call every `GET` endpoint on this page. See [Across several APIs](https://platform.claude.com/docs/en/manage-claude/enterprise-admin-api-key-scopes#across-several-apis) on the Enterprise Admin API key scopes page.
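
A script can check a key’s scopes against these rules before it sends a request. The following is a minimal sketch: `accepted_scopes` and `can_call` are hypothetical helpers (not SDK functions), and it assumes that group-member paths follow the group rules. It ignores the extra scope that assigning the `managed` role requires, because that depends on the request body.

```python
# Hypothetical helpers, not part of the SDK.
PREFIX = "/v1/organizations/"


def accepted_scopes(method: str, path: str) -> set[str]:
    """Return the scopes of which any one is enough for this request."""
    # The first path segment after the prefix names the resource.
    resource = path.removeprefix(PREFIX).split("/")[0]
    is_read = method == "GET"

    if resource in ("users", "invites"):
        scopes = {"read:members" if is_read else "write:members"}
    elif resource == "rbac_groups":
        # Assumption: /rbac_groups/{id}/members follows the group rules.
        scopes = {"read:rbac_groups" if is_read else "write:rbac_groups"}
    elif resource == "rbac_roles" and is_read:
        scopes = {"read:members"}
    else:
        raise ValueError(f"not covered on this page: {method} {path}")

    if is_read:
        # The audit scope can call every GET endpoint on this page.
        scopes.add("read:org_audit")
    return scopes


def can_call(key_scopes: set[str], method: str, path: str) -> bool:
    """Return True if the key holds at least one accepted scope."""
    return bool(key_scopes & accepted_scopes(method, path))
```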

For where to create the key, see [Create a key for a Claude Enterprise organization](https://platform.claude.com/docs/en/manage-claude/admin-api-keys#create-a-key-for-a-claude-enterprise-organization) on the Admin API keys and tokens page. For what each scope allows, see [Enterprise Admin API key scopes](https://platform.claude.com/docs/en/manage-claude/enterprise-admin-api-key-scopes#admin-api-user-management). In a cURL request, pass the key in the `x-api-key` header, together with the `anthropic-version` header ([API versions](https://platform.claude.com/docs/en/api/versioning)).
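
If you call the API over plain HTTP from code, you set the same two headers yourself. This is a minimal sketch using only the Python standard library; `build_request` is a hypothetical helper, and the version value is the one used in the cURL examples on this page.

```python
import json
import urllib.request
from typing import Optional

BASE_URL = "https://api.anthropic.com/v1/organizations"


def build_request(
    method: str, path: str, api_key: str, body: Optional[dict] = None
) -> urllib.request.Request:
    """Hypothetical helper: build (but don't send) an Admin API request."""
    headers = {
        "x-api-key": api_key,
        "anthropic-version": "2026-10-21",  # value from this page's cURL examples
    }
    data = None
    if body is not None:
        # Only requests with a JSON body need a content type.
        headers["content-type"] = "application/json"
        data = json.dumps(body).encode("utf-8")
    return urllib.request.Request(
        BASE_URL + path, data=data, headers=headers, method=method
    )
```

Pass the result to `urllib.request.urlopen` to send it.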

## Overview

This page covers five resources:

| Resource | Endpoints | Use for |
| ----- | ----- | ----- |
| **Members** | `GET /v1/organizations/users`<br />`GET /v1/organizations/users/{user_id}`<br />`POST /v1/organizations/users/{user_id}`<br />`DELETE /v1/organizations/users/{user_id}`<br />`POST /v1/organizations/users/{user_id}/sign_out` (beta) | List the organization’s members or look one up by email; change a member’s role; remove a member; sign a member out everywhere. |
| **Invites** | `POST /v1/organizations/invites`<br />`GET /v1/organizations/invites`<br />`GET /v1/organizations/invites/{invite_id}`<br />`DELETE /v1/organizations/invites/{invite_id}` | Invite a person to the organization, track the invitation’s status, and withdraw it before it is accepted. |
| **Groups** | `GET /v1/organizations/rbac_groups`<br />`GET /v1/organizations/rbac_groups/{rbac_group_id}`<br />`POST /v1/organizations/rbac_groups`<br />`POST /v1/organizations/rbac_groups/{rbac_group_id}`<br />`DELETE /v1/organizations/rbac_groups/{rbac_group_id}` | Read your enterprise’s groups and the custom roles attached to each; create, rename, and delete groups. |
| **Group members** | `GET /v1/organizations/rbac_groups/{rbac_group_id}/members`<br />`POST /v1/organizations/rbac_groups/{rbac_group_id}/members`<br />`DELETE /v1/organizations/rbac_groups/{rbac_group_id}/members/{user_id}` | Read a group’s members; add and remove members. |
| **Custom roles** | `GET /v1/organizations/rbac_roles`<br />`GET /v1/organizations/rbac_roles/{rbac_role_id}`<br />`GET /v1/organizations/rbac_roles/{rbac_role_id}/permissions` | Read your organization’s custom roles and the permissions each role grants. |

Custom roles and their group attachments are managed in [claude.ai organization settings](https://claude.ai/admin-settings); the API reads them but cannot change them.

## Quick start

Set the `ANTHROPIC_API_KEY` environment variable to your Admin API key. The examples on this page read the key from it. The SDK and the [`ant` CLI](https://platform.claude.com/docs/en/cli-sdks-libraries/cli/quickstart) send the key and the `anthropic-version` header for you.

List the organization’s members, newest first:

<CodeGroup>
  ```bash cURL
  curl "https://api.anthropic.com/v1/organizations/users?limit=20" \
    -H "x-api-key: $ANTHROPIC_API_KEY" \
    -H "anthropic-version: 2026-10-21"
  ```

  ```bash CLI
  ant organization:users list --limit 20
  ```

  ```python Python
  import anthropic

  client = anthropic.Anthropic()

  users = client.organization.users.list(limit=20)

  for user in users:
      print(f"{user.id}: {user.email} ({user.role})")
  ```

  ```typescript TypeScript
  import Anthropic from "@anthropic-ai/sdk";

  const client = new Anthropic();

  const users = await client.organization.users.list({ limit: 20 });

  for await (const user of users) {
    console.log(`${user.id}: ${user.email} (${user.role})`);
  }
  ```

  ```csharp C#
  using Anthropic;

  AnthropicClient client = new();

  var page = await client.Organization.Users.List(new() { Limit = 20 });

  await foreach (var user in page.Paginate())
  {
      Console.WriteLine($"{user.ID}: {user.Email} ({user.Role.Raw()})");
  }
  ```

  ```go Go
  client := anthropic.NewClient()

  users := client.Organization.Users.ListAutoPaging(context.Background(), anthropic.OrganizationUserListParams{
  	Limit: anthropic.Int(20),
  })

  for users.Next() {
  	user := users.Current()
  	fmt.Printf("%s: %s (%s)\n", user.ID, user.Email, user.Role)
  }
  if err := users.Err(); err != nil {
  	log.Fatal(err)
  }
  ```

  ```java Java
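  import com.anthropic.client.AnthropicClient;
  import com.anthropic.client.okhttp.AnthropicOkHttpClient;
  import com.anthropic.models.organization.users.UserListParams;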

  void main() {
      AnthropicClient client = AnthropicOkHttpClient.fromEnv();

      var params = UserListParams.builder()
          .limit(20)
          .build();
      var users = client.organization().users().list(params);

      for (var user : users.autoPager()) {
          IO.println(user.id() + ": " + user.email() + " (" + user.role().asString() + ")");
      }
  }
  ```

  ```php PHP
  use Anthropic\Client;

  $client = new Client();

  $users = $client->organization->users->list(limit: 20);

  foreach ($users->pagingEachItem() as $user) {
      echo "{$user->id}: {$user->email} ({$user->role})\n";
  }
  ```

  ```ruby Ruby
  require "anthropic"

  client = Anthropic::Client.new

  users = client.organization.users.list(limit: 20)

  users.auto_paging_each do |user|
    puts "#{user.id}: #{user.email} (#{user.role})"
  end
  ```

  ```rust Rust
  // cargo add anthropic --features admin
  let client = Client::from_env()?;

  let params = UserListParams::new().limit(20);
  let mut users = client.organization().users().list(params).auto_pager();

  while let Some(user) = users.try_next().await? {
      println!("{}: {} ({})", user.id, user.email, user.role);
  }
  ```
</CodeGroup>

The response contains one page of members and the fields for paging through the rest:

```json
{
  "data": [
    {
      "type": "user",
      "id": "user_01AbCdEfGhIjKlMnOpQrSt",
      "email": "jane@example.com",
      "name": "Jane Smith",
      "role": "user",
      "added_at": "2026-06-12T09:14:03Z"
    }
  ],
  "has_more": false,
  "first_id": "user_01AbCdEfGhIjKlMnOpQrSt",
  "last_id": "user_01AbCdEfGhIjKlMnOpQrSt"
}
```

## Key concepts

### Organization roles

Every member has exactly one organization role. Reads return the member’s role as one of five values:

| Role | Meaning |
| ----- | ----- |
| `user` | A standard member. |
| `managed` | A member whose permissions are granted through the custom roles attached to their groups. |
| `owner` | An organization owner. |
| `membership_admin` | A member who can manage the organization’s members. |
| `primary_owner` | The organization’s primary owner. There is exactly one. |

The API can assign only the `user` and `managed` roles, on invite creation and on role updates. Assigning `managed` requires the `write:rbac_groups` scope in addition to `write:members`, because a managed member’s permissions come from the custom roles attached to their groups. The administrative roles (`owner`, `membership_admin`, and `primary_owner`) are assigned in claude.ai organization settings, and members holding them cannot be modified or removed through this API.
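
These rules can be checked locally before a role update. The following is a minimal sketch; `role_change_problem` is a hypothetical helper, and it covers only the role and scope rules above, not restrictions that come from your identity provider.

```python
from typing import Optional

# Roles the API can assign, with the scopes each assignment needs.
ASSIGNABLE_ROLES = {
    "user": {"write:members"},
    "managed": {"write:members", "write:rbac_groups"},
}
ADMIN_ROLES = {"owner", "membership_admin", "primary_owner"}


def role_change_problem(
    current_role: str, new_role: str, key_scopes: set[str]
) -> Optional[str]:
    """Hypothetical check: explain why a role change would fail, or return None."""
    if current_role in ADMIN_ROLES:
        return f"members with the {current_role} role can't be modified through the API"
    if new_role not in ASSIGNABLE_ROLES:
        return f"the API can't assign the {new_role} role"
    # Set difference leaves the required scopes that the key lacks.
    missing = ASSIGNABLE_ROLES[new_role] - key_scopes
    if missing:
        return "key is missing scopes: " + ", ".join(sorted(missing))
    return None
```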

### Members and invites

A person becomes a member by accepting an invite (or through your organization’s single sign-on, where configured). Creating an invite sends an invitation email; the invite then reads as `pending` until the recipient accepts (`accepted`) or its server-assigned `expires_at` passes (`expired`). Only a `pending` invite can be withdrawn. To change a pending invitation’s email address or role, withdraw it and create a new one.
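
The withdraw-and-recreate sequence might look like this minimal sketch. `call` is a hypothetical function that sends one request and returns the parsed JSON, and the field names `status`, `email`, and `role` are assumptions; confirm them in the API reference.

```python
INVITES = "/v1/organizations/invites"


def replace_invite(call, invite_id: str, email: str, role: str) -> dict:
    """Withdraw a pending invite and create a new one.

    `call(method, path, body=None)` is a hypothetical HTTP helper.
    """
    invite = call("GET", f"{INVITES}/{invite_id}")
    # Assumption: the invite's state is in a field named "status".
    if invite["status"] != "pending":
        raise ValueError(f"only pending invites can be withdrawn, got {invite['status']}")

    call("DELETE", f"{INVITES}/{invite_id}")
    # Assumption: the create body uses the fields "email" and "role".
    return call("POST", INVITES, {"email": email, "role": role})
```

The two writes are separate requests. If the second one fails, the person is left with no invite, so be ready to retry the create step.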

If your organization’s plan draws members from a finite pool of purchased seats, a pending invite consumes a seat. The create-invite endpoint does not take a seat or tier parameter: the seat is assigned automatically from the lowest tier that has availability. Creating an invite when no seat is free fails with a 400 error rather than purchasing a seat. Withdrawing the invite, letting it expire, or removing the member later returns the seat to the pool.
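
A small model can help predict how a batch of invites draws down the pool. This is a sketch of the behavior described above, not the server’s implementation; `SeatPool` and the tier names are hypothetical.

```python
class SeatPool:
    """Hypothetical model of a finite pool of purchased seats."""

    def __init__(self, free_by_tier: dict[str, int]):
        # Assumption: tiers are listed from lowest to highest.
        # Dicts keep insertion order, so iteration follows that ranking.
        self.free = dict(free_by_tier)

    def take(self) -> str:
        """Model invite creation: use the lowest tier with a free seat."""
        for tier, count in self.free.items():
            if count > 0:
                self.free[tier] = count - 1
                return tier
        # The API returns a 400 error here rather than purchasing a seat.
        raise RuntimeError("no free seat")

    def release(self, tier: str) -> None:
        """Model a withdrawal, an expiry, or a member removal."""
        self.free[tier] += 1


pool = SeatPool({"tier_low": 1, "tier_high": 1})  # hypothetical tier names
assigned = [pool.take(), pool.take()]
print(assigned)  # ['tier_low', 'tier_high']
```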

### Groups and roles

Groups connect members to custom roles (role-based access control, the `rbac` in the endpoint paths and scope names). Groups belong to your parent organization and every organization under it, not to a single organization. A key for one organization can hold the group scopes (`read:rbac_groups` and `write:rbac_groups`) and reaches the groups available to that organization. A key that works across all organizations reaches every group.

Each group carries a `source_type`: `direct` for groups created in claude.ai, `scim` for groups provisioned by your identity provider.

A group’s `role_ids` field lists the IDs of the custom roles attached to it. Resolve them to names and permissions with the [custom role endpoints](https://platform.claude.com/docs/en/manage-claude/user-management#custom-roles). Because each organization has its own role catalog while groups are shared across your parent organization, a group can list a role that belongs to a different organization, and fetching that role with your key returns 404. The `role_ids` field is `null` (rather than `[]`) when role data is temporarily unavailable, so retry to distinguish a degraded read from a group with no roles.
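
Resolving a group’s roles therefore has two cases to handle: a `null` value in `role_ids` and a 404 for a role in another organization. The following is a minimal sketch; `get` (sends a `GET` request and returns parsed JSON), `NotFound`, and the retry settings are hypothetical.

```python
import time


class NotFound(Exception):
    """Hypothetical exception that `get` raises on a 404 response."""


def resolve_group_roles(get, group_id: str, attempts: int = 3, delay: float = 1.0) -> dict:
    """Map each attached role ID to its role, or to None if the key can't read it."""
    for attempt in range(attempts):
        role_ids = get(f"/v1/organizations/rbac_groups/{group_id}")["role_ids"]
        # JSON null parses to None (degraded read); [] means no roles.
        if role_ids is not None:
            break
        time.sleep(delay * 2**attempt)  # assumed exponential backoff
    else:
        raise RuntimeError(f"role data unavailable for group {group_id}")

    roles = {}
    for role_id in role_ids:
        try:
            roles[role_id] = get(f"/v1/organizations/rbac_roles/{role_id}")
        except NotFound:
            # Likely a role from another organization's catalog.
            roles[role_id] = None
    return roles
```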

## Versioning

Send the `anthropic-version` header on every request; see [API versions](https://platform.claude.com/docs/en/api/versioning) for the available versions.

## Rate limits

Admin API endpoints share one limit of **100 requests per minute** for each organization. Invite creation is the exception: it has its own limit of **1,200 requests per hour**. Requests over a limit return **429 Too Many Requests**.
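
Spread evenly, these limits work out to one request every 0.6 seconds (60 / 100) and one invite every 3 seconds (3,600 / 1,200). The following minimal sketch uses that interval as the starting delay when it retries a 429. `send` is a hypothetical function that returns a status code and body, and exponential backoff is an assumed strategy, not one the API prescribes.

```python
import time

SHARED_INTERVAL = 60 / 100  # seconds per request at 100 requests per minute
INVITE_INTERVAL = 3600 / 1200  # seconds per invite at 1,200 requests per hour


def send_with_retry(send, interval: float, max_attempts: int = 5, sleep=time.sleep):
    """Call the hypothetical `send()` and retry while it returns 429."""
    for attempt in range(max_attempts):
        status, body = send()
        if status != 429:
            return status, body
        if attempt < max_attempts - 1:
            # Assumed strategy: double the wait after each 429.
            sleep(interval * 2**attempt)
    raise RuntimeError(f"still rate limited after {max_attempts} attempts")
```

Because the shared limit applies to the whole organization, other scripts draw from it too, so pacing one script doesn’t rule out a 429.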

## Pagination

Member and invite lists use **ID-based pagination**: pass `limit` (default 20, maximum 1,000) plus at most one of `before_id` or `after_id`, and page using the `first_id` and `last_id` fields of each response until `has_more` is `false`.

Group and custom-role lists use an **opaque cursor** instead: pass the response’s `next_page` value unchanged as the `page` parameter on the next request, until `next_page` is `null`.
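
Without an SDK, you write these two loops yourself. The following is a minimal sketch: `fetch` is a hypothetical function that sends the list request with the given query parameters and returns parsed JSON. It assumes that passing `last_id` as `after_id` moves to the next page, and that cursor-based responses also hold their items in `data`.

```python
def iter_by_id(fetch, limit: int = 1000):
    """Yield every item from a member or invite list."""
    params = {"limit": limit}
    while True:
        page = fetch(params)  # hypothetical HTTP helper
        yield from page["data"]
        if not page["has_more"]:
            return
        # Assumption: last_id as after_id requests the following page.
        params = {"limit": limit, "after_id": page["last_id"]}


def iter_by_cursor(fetch):
    """Yield every item from a group or custom-role list."""
    params = {}
    while True:
        page = fetch(params)
        yield from page["data"]  # assumption: items are in "data"
        if page["next_page"] is None:
            return
        # Pass the cursor back unchanged; don't parse or build it.
        params = {"page": page["next_page"]}
```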

When you iterate over the results, the SDK fetches more pages for you, so `limit` sets the page size, not the total. In the CLI, `--limit` sets the total number of results for member and invite lists, and the page size for group and custom-role lists.
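
To cap the total when you iterate with an SDK, stop the iteration yourself. A minimal sketch, assuming that the list result fetches each page only when iteration reaches it; `first_n` is a hypothetical helper.

```python
from itertools import islice


def first_n(results, n: int) -> list:
    """Hypothetical helper: take at most n items, then stop iterating."""
    # islice stops pulling items at n, so a lazy pager requests no further pages.
    return list(islice(results, n))
```

For example, `first_n(client.organization.users.list(limit=20), 50)` returns at most 50 members, read in pages of 20.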

## Error responses

Error responses follow the standard shape documented in [Claude API errors](https://platform.claude.com/docs/en/api/errors).

## Members

### List members

`GET /v1/organizations/users` returns the organization’s members, most recently added first. Filter by `email` to look up a specific member; the match is case-insensitive and tolerates common variants of the same address (for example, `jane+hiring@example.com` matches `jane@example.com`). Requires the `read:members` scope.

For complete parameter details and response schemas, see [List users](https://platform.claude.com/docs/en/api/organization/users/list) in the API reference.

<CodeGroup>
  ```bash cURL
  curl "https://api.anthropic.com/v1/organizations/users?email=jane@example.com" \
    -H "x-api-key: $ANTHROPIC_API_KEY" \
    -H "anthropic-version: 2026-10-21"
  ```

  ```bash CLI
  ant organization:users list --email jane@example.com
  ```

  ```python Python
  import anthropic

  client = anthropic.Anthropic()

  users = client.organization.users.list(email="jane@example.com")

  for user in users:
      print(f"{user.id}: {user.email} ({user.role})")
  ```

  ```typescript TypeScript
  import Anthropic from "@anthropic-ai/sdk";

  const client = new Anthropic();

  const users = await client.organization.users.list({ email: "jane@example.com" });

  for await (const user of users) {
    console.log(`${user.id}: ${user.email} (${user.role})`);
  }
  ```

  ```csharp C#
  using Anthropic;

  AnthropicClient client = new();

  var page = await client.Organization.Users.List(new() { Email = "jane@example.com" });

  await foreach (var user in page.Paginate())
  {
      Console.WriteLine($"{user.ID}: {user.Email} ({user.Role.Raw()})");
  }
  ```

  ```go Go
  client := anthropic.NewClient()

  users := client.Organization.Users.ListAutoPaging(context.Background(), anthropic.OrganizationUserListParams{
  	Email: anthropic.String("jane@example.com"),
  })

  for users.Next() {
  	user := users.Current()
  	fmt.Printf("%s: %s (%s)\n", user.ID, user.Email, user.Role)
  }
  if err := users.Err(); err != nil {
  	log.Fatal(err)
  }
  ```

  ```java Java
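  import com.anthropic.client.AnthropicClient;
  import com.anthropic.client.okhttp.AnthropicOkHttpClient;
  import com.anthropic.models.organization.users.UserListParams;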

  void main() {
      AnthropicClient client = AnthropicOkHttpClient.fromEnv();

      var params = UserListParams.builder()
          .email("jane@example.com")
          .build();
      var users = client.organization().users().list(params);

      for (var user : users.autoPager()) {
          IO.println(user.id() + ": " + user.email() + " (" + user.role().asString() + ")");
      }
  }
  ```

  ```php PHP
  use Anthropic\Client;

  $client = new Client();

  $users = $client->organization->users->list(email: 'jane@example.com');

  foreach ($users->pagingEachItem() as $user) {
      echo "{$user->id}: {$user->email} ({$user->role})\n";
  }
  ```

  ```ruby Ruby
  require "anthropic"

  client = Anthropic::Client.new

  users = client.organization.users.list(email: "jane@example.com")

  users.auto_paging_each do |user|
    puts "#{user.id}: #{user.email} (#{user.role})"
  end
  ```

  ```rust Rust
  let client = Client::from_env()?;

  let params = UserListParams::new().email("jane@example.com");
  let mut users = client.organization().users().list(params).auto_pager();

  while let Some(user) = users.try_next().await? {
      println!("{}: {} ({})", user.id, user.email, user.role);
  }
  ```
</CodeGroup>
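
If you build the URL yourself, encode the address first. An unencoded `+` in a query string is commonly decoded as a space, which would change an address such as `jane+hiring@example.com`. A minimal sketch, where `member_lookup_url` is a hypothetical helper:

```python
from urllib.parse import urlencode

USERS_URL = "https://api.anthropic.com/v1/organizations/users"


def member_lookup_url(email: str) -> str:
    """Hypothetical helper: build a List members URL filtered by email."""
    # urlencode percent-encodes "+" as %2B and "@" as %40.
    return f"{USERS_URL}?{urlencode({'email': email})}"


print(member_lookup_url("jane+hiring@example.com"))
# https://api.anthropic.com/v1/organizations/users?email=jane%2Bhiring%40example.com
```

In cURL, `-G` with `--data-urlencode "email=jane+hiring@example.com"` encodes the value for you.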

### Get a member

`GET /v1/organizations/users/{user_id}` returns one member by ID. Requires the `read:members` scope.

For complete parameter details and response schemas, see [Get user](https://platform.claude.com/docs/en/api/organization/users/retrieve) in the API reference.

<CodeGroup>
  ```bash cURL
  curl "https://api.anthropic.com/v1/organizations/users/user_01AbCdEfGhIjKlMnOpQrSt" \
    -H "x-api-key: $ANTHROPIC_API_KEY" \
    -H "anthropic-version: 2026-10-21"
  ```

  ```bash CLI
  ant organization:users retrieve --user-id user_01AbCdEfGhIjKlMnOpQrSt
  ```

  ```python Python
  import anthropic

  client = anthropic.Anthropic()

  user = client.organization.users.retrieve("user_01AbCdEfGhIjKlMnOpQrSt")

  print(f"id: {user.id}")
  print(f"email: {user.email}")
  print(f"role: {user.role}")
  ```

  ```typescript TypeScript
  import Anthropic from "@anthropic-ai/sdk";

  const client = new Anthropic();

  const user = await client.organization.users.retrieve("user_01AbCdEfGhIjKlMnOpQrSt");

  console.log(`id: ${user.id}`);
  console.log(`email: ${user.email}`);
  console.log(`role: ${user.role}`);
  ```

  ```csharp C#
  using Anthropic;

  AnthropicClient client = new();

  var user = await client.Organization.Users.Retrieve("user_01AbCdEfGhIjKlMnOpQrSt");

  Console.WriteLine($"id: {user.ID}");
  Console.WriteLine($"email: {user.Email}");
  Console.WriteLine($"role: {user.Role.Raw()}");
  ```

  ```go Go
  client := anthropic.NewClient()

  user, err := client.Organization.Users.Get(context.Background(), "user_01AbCdEfGhIjKlMnOpQrSt")
  if err != nil {
  	log.Fatal(err)
  }

  fmt.Printf("id: %s\n", user.ID)
  fmt.Printf("email: %s\n", user.Email)
  fmt.Printf("role: %s\n", user.Role)
  ```

  ```java Java
  AnthropicClient client = AnthropicOkHttpClient.fromEnv();

  var user = client.organization().users()
      .retrieve("user_01AbCdEfGhIjKlMnOpQrSt");

  IO.println("id: " + user.id());
  IO.println("email: " + user.email());
  IO.println("role: " + user.role().asString());
  ```

  ```php PHP
  use Anthropic\Client;

  $client = new Client();

  $user = $client->organization->users->retrieve(
      userID: 'user_01AbCdEfGhIjKlMnOpQrSt',
  );

  echo "id: {$user->id}\n";
  echo "email: {$user->email}\n";
  echo "role: {$user->role}\n";
  ```

  ```ruby Ruby
  require "anthropic"

  client = Anthropic::Client.new

  user = client.organization.users.retrieve("user_01AbCdEfGhIjKlMnOpQrSt")

  puts "id: #{user.id}"
  puts "email: #{user.email}"
  puts "role: #{user.role}"
  ```

  ```rust Rust
  let client = Client::from_env()?;

  let user = client
      .organization()
      .users()
      .retrieve("user_01AbCdEfGhIjKlMnOpQrSt")
      .await?;

  println!("id: {}", user.id);
  println!("email: {}", user.email);
  println!("role: {}", user.role);
  ```
</CodeGroup>

### Change a member’s role

`POST /v1/organizations/users/{user_id}` sets the member’s role to `user` or `managed`. This endpoint cannot change a member who holds an administrative role (`owner`, `membership_admin`, or `primary_owner`), and it cannot assign one. Both requests return 400; manage administrative roles in claude.ai organization settings instead. If your organization’s identity provider manages roles (advanced SSO or advanced SCIM provisioning), role updates also return 400. Requires the `write:members` scope, plus `write:rbac_groups` when changing the role to `managed`.

For complete parameter details and response schemas, see [Update user](https://platform.claude.com/docs/en/api/organization/users/update) in the API reference.

<CodeGroup>
  ```bash cURL
  curl -X POST "https://api.anthropic.com/v1/organizations/users/user_01AbCdEfGhIjKlMnOpQrSt" \
    -H "content-type: application/json" \
    -H "x-api-key: $ANTHROPIC_API_KEY" \
    -H "anthropic-version: 2026-10-21" \
    -d '{"role": "managed"}'
  ```

  ```bash CLI
  ant organization:users update \
    --user-id user_01AbCdEfGhIjKlMnOpQrSt \
    --role managed
  ```

  ```python Python
  import anthropic

  client = anthropic.Anthropic()

  user = client.organization.users.update("user_01AbCdEfGhIjKlMnOpQrSt", role="managed")

  print(f"id: {user.id}")
  print(f"role: {user.role}")
  ```

  ```typescript TypeScript
  import Anthropic from "@anthropic-ai/sdk";

  const client = new Anthropic();

  const user = await client.organization.users.update("user_01AbCdEfGhIjKlMnOpQrSt", {
    role: "managed"
  });

  console.log(`id: ${user.id}`);
  console.log(`role: ${user.role}`);
  ```

  ```csharp C#
  using Anthropic.Models.Organization.Users;
  // ...

  AnthropicClient client = new();

  var user = await client.Organization.Users.Update(
      "user_01AbCdEfGhIjKlMnOpQrSt",
      new() { Role = Role.Managed }
  );

  Console.WriteLine($"id: {user.ID}");
  Console.WriteLine($"role: {user.Role.Raw()}");
  ```

  ```go Go
  client := anthropic.NewClient()

  user, err := client.Organization.Users.Update(
  	context.Background(),
  	"user_01AbCdEfGhIjKlMnOpQrSt",
  	anthropic.OrganizationUserUpdateParams{
  		Role: anthropic.OrganizationUserUpdateParamsRoleManaged,
  	},
  )
  if err != nil {
  	log.Fatal(err)
  }

  fmt.Printf("id: %s\n", user.ID)
  fmt.Printf("role: %s\n", user.Role)
  ```

  ```java Java
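  import com.anthropic.client.AnthropicClient;
  import com.anthropic.client.okhttp.AnthropicOkHttpClient;
  import com.anthropic.models.organization.users.UserUpdateParams;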

  void main() {
      AnthropicClient client = AnthropicOkHttpClient.fromEnv();

      var params = UserUpdateParams.builder()
          .role(UserUpdateParams.Role.MANAGED)
          .build();
      var user = client.organization().users()
          .update("user_01AbCdEfGhIjKlMnOpQrSt", params);

      IO.println("id: " + user.id());
      IO.println("role: " + user.role().asString());
  }
  ```

  ```php PHP
  use Anthropic\Organization\Users\UserUpdateParams\Role;
  // ...

  $client = new Client();

  $user = $client->organization->users->update(
      userID: 'user_01AbCdEfGhIjKlMnOpQrSt',
      role: Role::MANAGED,
  );

  echo "id: {$user->id}\n";
  echo "role: {$user->role}\n";
  ```

  ```ruby Ruby
  require "anthropic"

  client = Anthropic::Client.new

  user_id = "user_01AbCdEfGhIjKlMnOpQrSt"
  user = client.organization.users.update(user_id, role: :managed)

  puts "id: #{user.id}"
  puts "role: #{user.role}"
  ```

  ```rust Rust
  use anthropic::{
      Client,
      types::organization::users::{UserUpdateParams, UserUpdateRole},
  };

  #[tokio::main]
  async fn main() -> anthropic::Result<()> {
      let client = Client::from_env()?;

      let params = UserUpdateParams::builder()
          .user_id("user_01AbCdEfGhIjKlMnOpQrSt")
          .role(UserUpdateRole::Managed)
          .build();
      let user = client.organization().users().update(params).await?;

      println!("id: {}", user.id);
      println!("role: {}", user.role);
      Ok(())
  }
  ```
</CodeGroup>

### Remove a member

`DELETE /v1/organizations/users/{user_id}` removes the member from the organization, returning any purchased seat they occupied to the organization’s pool. Members holding an administrative role cannot be removed through this endpoint, and if your identity provider manages membership (SCIM), removals return 400. Requires the `write:members` scope.

For complete parameter details and response schemas, see [Remove user](https://platform.claude.com/docs/en/api/organization/users/remove) in the API reference.

<CodeGroup>
  ```bash cURL
  curl -X DELETE "https://api.anthropic.com/v1/organizations/users/user_01AbCdEfGhIjKlMnOpQrSt" \
    -H "x-api-key: $ANTHROPIC_API_KEY" \
    -H "anthropic-version: 2026-10-21"
  ```

  ```bash CLI
  ant organization:users remove --user-id user_01AbCdEfGhIjKlMnOpQrSt
  ```

  ```python Python
  import anthropic

  client = anthropic.Anthropic()

  removed_user = client.organization.users.remove("user_01AbCdEfGhIjKlMnOpQrSt")

  print(f"id: {removed_user.id}")
  ```

  ```typescript TypeScript
  import Anthropic from "@anthropic-ai/sdk";

  const client = new Anthropic();

  const removedUser = await client.organization.users.remove("user_01AbCdEfGhIjKlMnOpQrSt");

  console.log(`id: ${removedUser.id}`);
  ```

  ```csharp C#
  using Anthropic;

  AnthropicClient client = new();

  var removedUser = await client.Organization.Users.Remove("user_01AbCdEfGhIjKlMnOpQrSt");

  Console.WriteLine($"id: {removedUser.ID}");
  ```

  ```go Go
  client := anthropic.NewClient()

  removedUser, err := client.Organization.Users.Remove(context.Background(), "user_01AbCdEfGhIjKlMnOpQrSt")
  if err != nil {
  	log.Fatal(err)
  }

  fmt.Printf("id: %s\n", removedUser.ID)
  ```

  ```java Java
  AnthropicClient client = AnthropicOkHttpClient.fromEnv();

  var removedUser = client.organization().users()
      .remove("user_01AbCdEfGhIjKlMnOpQrSt");

  IO.println("id: " + removedUser.id());
  ```

  ```php PHP
  use Anthropic\Client;

  $client = new Client();

  $removedUser = $client->organization->users->remove(
      userID: 'user_01AbCdEfGhIjKlMnOpQrSt',
  );

  echo "id: {$removedUser->id}\n";
  ```

  ```ruby Ruby
  require "anthropic"

  client = Anthropic::Client.new

  user_id = "user_01AbCdEfGhIjKlMnOpQrSt"
  removed_user = client.organization.users.remove(user_id)

  puts "id: #{removed_user.id}"
  ```

  ```rust Rust
  let client = Client::from_env()?;

  let removed_user = client
      .organization()
      .users()
      .remove("user_01AbCdEfGhIjKlMnOpQrSt")
      .await?;

  println!("id: {}", removed_user.user_id);
  ```
</CodeGroup>

The response returns the ID of the removed member:

```json
{
  "type": "user_deleted",
  "id": "user_01AbCdEfGhIjKlMnOpQrSt"
}
```

### Sign a member out everywhere

`POST /v1/organizations/users/{user_id}/sign_out` signs a member out of Claude on every browser and device, without removing them from the organization. Use it when a member’s device is lost or stolen, during a security incident, or while you investigate an account before you decide whether to remove the member. Requires the `write:members` scope.

<Note>
  This endpoint is in **beta** for Claude Enterprise organizations.

  Every request must include the [beta header](https://platform.claude.com/docs/en/api/beta-headers) `anthropic-beta: admin-user-sign-out-2026-10-08`. A request without it returns 400, with a message that names the value. The SDK and the CLI send it for you.

  If your version of the SDK or the `ant` CLI doesn’t have this endpoint, send the request over HTTP with this header.
</Note>

The sign-out reaches the person’s whole Claude account, including their sessions in other organizations and on an individual plan. The member keeps their seat and role and can sign in again right away. To keep someone out, [remove them](https://platform.claude.com/docs/en/manage-claude/user-management#remove-a-member) or, if your organization requires single sign-on, disable their account in your identity provider. Disabling stops new sign-ins but leaves them in your member list. If you remove someone and leave their identity provider account active, automatic provisioning can add them back at their next sign-in. If your identity provider manages membership, you can remove the member only there.

Create the key ahead of time, so that it’s ready when an incident starts. See [Create a key for a Claude Enterprise organization](https://platform.claude.com/docs/en/manage-claude/admin-api-keys#create-a-key-for-a-claude-enterprise-organization). A `write:members` key works only in the organization it was created in, so each linked organization needs its own key, created by that organization’s primary owner. To look members up by email address with the same key, also select the `read:members` scope.

The request has no body. Pass the member’s `id`, which [List members](https://platform.claude.com/docs/en/manage-claude/user-management#list-members) returns:

<CodeGroup>
  ```bash cURL
  curl -X POST "https://api.anthropic.com/v1/organizations/users/user_01AbCdEfGhIjKlMnOpQrSt/sign_out" \
    -H "x-api-key: $ANTHROPIC_API_KEY" \
    -H "anthropic-version: 2026-10-21" \
    -H "anthropic-beta: admin-user-sign-out-2026-10-08"
  ```

  ```bash CLI
  ant beta:organization:users sign-out --user-id user_01AbCdEfGhIjKlMnOpQrSt
  ```

  ```python Python
  import anthropic

  client = anthropic.Anthropic()

  user = client.beta.organization.users.sign_out("user_01AbCdEfGhIjKlMnOpQrSt")

  print(f"id: {user.id}")
  ```

  ```typescript TypeScript
  import Anthropic from "@anthropic-ai/sdk";

  const client = new Anthropic();

  const user = await client.beta.organization.users.signOut("user_01AbCdEfGhIjKlMnOpQrSt");

  console.log(`id: ${user.id}`);
  ```

  ```csharp C#
  using Anthropic;

  AnthropicClient client = new();

  var user = await client.Beta.Organization.Users.SignOut("user_01AbCdEfGhIjKlMnOpQrSt");

  Console.WriteLine($"id: {user.ID}");
  ```

  ```go Go
  client := anthropic.NewClient()

  user, err := client.Beta.Organization.Users.SignOut(context.Background(), "user_01AbCdEfGhIjKlMnOpQrSt", anthropic.BetaOrganizationUserSignOutParams{})
  if err != nil {
  	log.Fatal(err)
  }

  fmt.Printf("id: %s\n", user.ID)
  ```

  ```java Java
  AnthropicClient client = AnthropicOkHttpClient.fromEnv();

  var user = client.beta().organization().users()
      .signOut("user_01AbCdEfGhIjKlMnOpQrSt");

  IO.println("id: " + user.id());
  ```

  ```php PHP
  use Anthropic\Client;

  $client = new Client();

  $user = $client->beta->organization->users->signOut(
      userID: 'user_01AbCdEfGhIjKlMnOpQrSt',
  );

  echo "id: {$user->id}\n";
  ```

  ```ruby Ruby
  require "anthropic"

  client = Anthropic::Client.new

  user = client.beta.organization.users.sign_out("user_01AbCdEfGhIjKlMnOpQrSt")

  puts "id: #{user.id}"
  ```

  ```rust Rust
  let client = Client::from_env()?;

  let user = client
      .beta()
      .organization()
      .users()
      .sign_out("user_01AbCdEfGhIjKlMnOpQrSt")
      .await?;

  println!("id: {}", user.id);
  ```
</CodeGroup>

A successful request returns 200 with the member, whose role and other fields are unchanged:

```json
{
  "type": "user",
  "id": "user_01AbCdEfGhIjKlMnOpQrSt",
  "email": "jane@example.com",
  "name": "Jane Smith",
  "role": "user",
  "added_at": "2026-06-12T09:14:03Z"
}
```
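
During an incident you might have only the person’s email address. The following minimal sketch looks the member up and then signs them out, with a key that holds both `read:members` and `write:members`. `call` is a hypothetical function that sends one request (adding the key and version headers) and returns parsed JSON.

```python
from urllib.parse import urlencode

USERS = "/v1/organizations/users"
BETA_HEADERS = {"anthropic-beta": "admin-user-sign-out-2026-10-08"}


def sign_out_by_email(call, email: str) -> dict:
    """Find one member by email address and sign them out everywhere.

    `call(method, path, headers=None)` is a hypothetical HTTP helper.
    """
    matches = call("GET", f"{USERS}?{urlencode({'email': email})}")["data"]
    # Stop unless the lookup identifies exactly one member.
    if len(matches) != 1:
        raise LookupError(f"expected 1 member for {email}, found {len(matches)}")

    user_id = matches[0]["id"]
    # The sign-out request has no body and needs the beta header.
    return call("POST", f"{USERS}/{user_id}/sign_out", headers=BETA_HEADERS)
```

The single-match check is a precaution: the email filter tolerates variants of an address, and the sign-out reaches the person’s whole account.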

If you have no key yet, an owner can use the **Sign out everywhere** action on the Members page of [claude.ai organization settings](https://claude.ai/admin-settings) instead. It ends the same sessions, trusted devices, and OAuth tokens, and removes the same push-notification registrations. An owner can’t use it on their own account: they sign out their own sessions from their account settings in claude.ai.

#### What the request ends

The request ends all of the following for the member:

* **Sign-in sessions:** All of them for the person’s account, on every browser and device.
* **Trusted devices:** Every browser, computer, or phone that the person registered as trusted for sensitive actions. The person must register each device again.
* **OAuth tokens issued for this organization:** Every such token, whichever app holds it, such as Claude Code or a third-party app. Those apps must sign in again. A token almost always stops working immediately, and it always stops within an hour.

The request also clears the record of browsers on which the person chose to skip Claude’s two-step verification, so the next sign-in on those browsers asks for the second step again. In addition, it removes the push-notification registrations that Claude holds for the person’s phones, desktop apps, and browsers, so Claude stops sending notifications to them. This removal runs asynchronously: it usually completes within a minute but can take longer in rare cases. A 200 response doesn’t confirm that either of these two steps has completed.

Only the OAuth tokens are limited to this organization. Sessions, trusted devices, and push-notification registrations belong to the person’s account, so the sign-out also reaches their other organizations and any individual plan.

The request doesn’t delete anything that is already stored on a device.

#### What the request doesn’t end

The request doesn’t end any of the following:

* **API keys:** They keep working, including Admin API keys that the person created. To stop an Enterprise Admin API key, delete it in the **Keys** section of the [API settings](https://claude.ai/admin-settings/api-access) page in claude.ai (**API** under **Organization settings**). If the key isn’t listed there, delete it on the [API keys page of admin.claude.com](https://admin.claude.com/api-keys).
* **OAuth tokens for other organizations:** To end them, send the request in each organization with that organization’s key. The person has the same `id` in every organization. OAuth tokens issued to the person’s account rather than to an organization also keep working, and this request can’t end them.
* **Claude Code cloud sessions and routines:** Sessions that run on Anthropic’s infrastructure or in one of your [self-hosted environments](https://code.claude.com/docs/en/self-hosted-environments) keep running. Work that’s in progress when you send the request, or that starts soon after, can fail, but the session continues. The person’s [routines](https://code.claude.com/docs/en/routines) that run on a schedule or on GitHub events keep starting new sessions. The **Sign out everywhere** action leaves these running too.
* **Computers linked to Cowork:** They stay linked.
* **A sign-in that is in progress:** It can finish during the request or up to 5 minutes after it. If the [audit log export](https://platform.claude.com/docs/en/manage-claude/compliance-api#export-audit-logs) or [Activity Feed](https://platform.claude.com/docs/en/manage-claude/compliance-activity-feed) shows the person signing in after the request, send the request again. Sign-ins to apps such as Claude Code aren’t recorded there, so if the person was signing in to one, send the request again after 5 minutes.
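
You can address two of these cases by sending more requests: OAuth tokens for other organizations need one request per organization, and a sign-in in progress needs another request after 5 minutes. The following is a minimal sketch of that sequence. The `sign_out_across_orgs` function and its parameters are hypothetical, and `sign_out` stands in for whichever sign-out call you use.

```python
import time
from collections.abc import Callable, Iterable

# A sign-in that is in progress can finish up to 5 minutes after the request.
SIGN_IN_WINDOW_SECONDS = 5 * 60


def sign_out_across_orgs(
    user_id: str,
    org_keys: Iterable[str],
    sign_out: Callable[[str, str], object],
    sleep: Callable[[float], object] = time.sleep,
) -> None:
    """Hypothetical helper: sign one person out of several organizations, twice.

    Assumption: sign_out(key, user_id) sends one sign-out request with that key.
    """
    keys = list(org_keys)  # Materialize once so both passes see every key.

    # First pass: the person has the same ID in every organization.
    for key in keys:
        sign_out(key, user_id)

    # Wait out the sign-in window, then end anything gained in the meantime.
    sleep(SIGN_IN_WINDOW_SECONDS)
    for key in keys:
        sign_out(key, user_id)
```

The second pass is safe because a request that finds nothing left to end also returns 200.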

#### Who you can’t sign out

The request can’t sign out the organization’s primary owner: it returns 400 with the error code `cannot_sign_out_primary_owner`. No one in your organization can sign out the primary owner, whether through the API or on the Members page. The primary owner signs out their own sessions from their account settings in claude.ai.

A key with the `write:members` scope can sign out everyone else. That includes owners, members whose custom roles include the permission to manage owners, and members with the `membership_admin` role. Owners and the primary owner can do the same with the **Sign out everywhere** action on the Members page. Only the member’s role in this organization counts, so you can sign out someone who is the primary owner of a different organization.

The key keeps working after the person who created it changes roles or leaves the organization. See [What happens to an Admin API key when the person who created it leaves?](https://platform.claude.com/docs/en/manage-claude/user-management#what-happens-to-an-admin-api-key-when-the-person-who-created-it-leaves)

#### Responses

| Status | Meaning |
| ----- | ----- |
| 200 | The sign-out completed. It’s safe to retry: a request that finds nothing left to end also returns 200, and a second request ends any session, trusted device, or OAuth token that the person has gained since the first. |
| 400 `cannot_sign_out_primary_owner` | The member is the primary owner, who can’t be signed out. See [Who you can’t sign out](https://platform.claude.com/docs/en/manage-claude/user-management#who-you-cant-sign-out). |
| 400 `organization_not_enrolled_in_beta` | The endpoint isn’t available to your organization. |
| 400 | The request omits the required `anthropic-beta` value (the error message names it), or the `id` in the path doesn’t start with `user_`. |
| 401 | The key is missing, invalid, or deleted, or it was created for a parent organization and isn’t bound to one organization. |
| 403 | The key lacks the `write:members` scope. |
| 404 | No member with that ID is in your organization. |
| 429 | The organization is over the [rate limit](https://platform.claude.com/docs/en/manage-claude/user-management#rate-limits) that Admin API endpoints share. The `retry-after` header says when to retry. Sign-out has no separate limit. |
| 503 | A service that the request needs is temporarily unavailable. What the request already ended stays ended. Send the request again to end the rest. |
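
Because the request is safe to repeat, a client can retry on 429 and 503 and treat every other status as final. The following is a minimal sketch of that policy. The `send_with_retry` function, the `send` callable, the attempt limit, and the exponential backoff are hypothetical choices. The sketch also assumes that `retry-after` holds a number of seconds and that header names are lowercase.

```python
import time
from collections.abc import Callable, Mapping

RETRYABLE_STATUSES = {429, 503}


def send_with_retry(
    send: Callable[[], tuple[int, Mapping[str, str]]],
    max_attempts: int = 5,  # Hypothetical limit; tune it for your workload.
    sleep: Callable[[float], object] = time.sleep,
) -> int:
    """Hypothetical helper: send() returns (status, headers) for one request."""
    attempt = 1
    while True:
        status, headers = send()
        if status not in RETRYABLE_STATUSES or attempt >= max_attempts:
            return status

        retry_after = headers.get("retry-after")
        if status == 429 and retry_after is not None:
            delay = float(retry_after)  # Assumption: the value is in seconds.
        else:
            delay = 2.0 ** (attempt - 1)  # Back off 1, 2, 4, ... seconds.
        sleep(delay)
        attempt += 1
```

If you call the endpoint through an SDK, check its retry settings before adding a loop like this one, so that you don’t retry twice.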

Error responses follow the standard shape documented in [Claude API errors](https://platform.claude.com/docs/en/api/errors), with the error code in `error.details.error_code`:

```json
{
  "type": "error",
  "error": {
    "type": "invalid_request_error",
    "message": "...",
    "details": {
      "error_code": "cannot_sign_out_primary_owner"
    }
  },
  "request_id": "req_018EeWyXxfu5pfWkrYcMdjWG"
}
```
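
Several different failures return 400, so the status alone doesn’t identify the cause. The following is a minimal sketch of reading the code from a response body. The `error_code` function is hypothetical, and it assumes that errors without a specific code may omit `details`.

```python
import json
from typing import Optional


def error_code(body: str) -> Optional[str]:
    """Hypothetical helper: return error.details.error_code, or None if absent."""
    error = json.loads(body).get("error") or {}
    details = error.get("details") or {}  # Assumption: details can be missing.
    return details.get("error_code")


body = '{"error": {"details": {"error_code": "cannot_sign_out_primary_owner"}}}'
print(error_code(body))  # cannot_sign_out_primary_owner
```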

#### Where the sign-out is recorded

Each completed sign-out is recorded as `org_user_trusted_devices_revoked`, the same event that the **Sign out everywhere** action records. It appears in the [audit log export](https://platform.claude.com/docs/en/manage-claude/compliance-api#export-audit-logs) that owners download in claude.ai. If your organization has the Compliance API, it also appears in the [Activity Feed](https://platform.claude.com/docs/en/manage-claude/compliance-activity-feed), with counts of the trusted devices and sessions that the request ended. A request that stops partway appears in the Activity Feed with `completed` set to `false`, but not in the audit log.
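
One use of the `completed` field is finding sign-outs that need to be sent again. The following is a minimal sketch that filters events you have already fetched from the Activity Feed. The `incomplete_sign_outs` function is hypothetical, and it assumes that each event carries its name in a top-level `type` field and `completed` at the top level. Check the Activity Feed schema for the actual layout.

```python
from collections.abc import Iterable

SIGN_OUT_EVENT = "org_user_trusted_devices_revoked"


def incomplete_sign_outs(events: Iterable[dict]) -> list[dict]:
    """Hypothetical helper: keep sign-out events that stopped partway."""
    return [
        event
        for event in events
        # Assumption: "type" and "completed" are top-level fields.
        if event.get("type") == SIGN_OUT_EVENT and event.get("completed") is False
    ]
```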

## Invites

### Create an invite

`POST /v1/organizations/invites` sends an invitation email and returns the invite with a server-assigned `expires_at`. `role` must be `user` or `managed`. If a pending invite already exists for the email address, or the address already belongs to a member, the request returns a 400 error that names the existing resource. Organizations whose identity provider provisions users automatically (JIT or SCIM) can’t create invites through the API. Requires the `write:members` scope, plus `write:rbac_groups` when `role` is `managed`.

On plans that draw members from a finite seat pool, the invite automatically takes a seat from the lowest tier that has one available. The API doesn’t take a tier parameter. If no seat is free, the request returns 400 instead of purchasing a seat. Add seats through the organization’s plan management and retry.

The optional `rbac_group_ids` field lists the groups (by `rbac_group_`-prefixed ID) to assign to the member when they accept. Passing a non-empty `rbac_group_ids` also requires the `write:rbac_groups` scope, because group assignment can grant the permissions attached to the group’s roles.
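
The scopes that an invite needs depend on both `role` and `rbac_group_ids`. The following minimal sketch combines the two rules so that you can check a key before you send the request. The `required_invite_scopes` function is hypothetical and isn’t part of any SDK.

```python
from collections.abc import Sequence


def required_invite_scopes(role: str, rbac_group_ids: Sequence[str] = ()) -> set[str]:
    """Hypothetical helper: return the scopes a key needs to create this invite."""
    if role not in ("user", "managed"):
        raise ValueError("role must be 'user' or 'managed'")

    scopes = {"write:members"}  # Every invite needs this scope.
    # A managed role or any group assignment also needs write:rbac_groups.
    if role == "managed" or rbac_group_ids:
        scopes.add("write:rbac_groups")
    return scopes


print(sorted(required_invite_scopes("user")))  # ['write:members']
print(sorted(required_invite_scopes("managed")))  # ['write:members', 'write:rbac_groups']
```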

For complete parameter details and response schemas, see [Create invite](https://platform.claude.com/docs/en/api/organization/invites/create) in the API reference.

<CodeGroup>
  ```bash cURL
  curl -X POST "https://api.anthropic.com/v1/organizations/invites" \
    -H "content-type: application/json" \
    -H "x-api-key: $ANTHROPIC_API_KEY" \
    -H "anthropic-version: 2026-10-21" \
    -d '{
      "email": "newhire@example.com",
      "role": "managed",
      "rbac_group_ids": ["rbac_group_01UvWxYzAbCdEfGhIjKlMn"]
    }'
  ```

  ```bash CLI
  ant organization:invites create \
    --email newhire@example.com \
    --role managed \
    --rbac-group-id rbac_group_01UvWxYzAbCdEfGhIjKlMn
  ```

  ```python Python
  client = anthropic.Anthropic()

  invite = client.organization.invites.create(
      email="newhire@example.com",
      role="managed",
      rbac_group_ids=["rbac_group_01UvWxYzAbCdEfGhIjKlMn"],
  )

  print(f"id: {invite.id}")
  print(f"email: {invite.email}")
  print(f"status: {invite.status}")
  print(f"expires_at: {invite.expires_at}")
  ```

  ```typescript TypeScript
  const client = new Anthropic();

  const invite = await client.organization.invites.create({
    email: "newhire@example.com",
    role: "managed",
    rbac_group_ids: ["rbac_group_01UvWxYzAbCdEfGhIjKlMn"]
  });

  console.log(`id: ${invite.id}`);
  console.log(`email: ${invite.email}`);
  console.log(`status: ${invite.status}`);
  console.log(`expires_at: ${invite.expires_at}`);
  ```

  ```csharp C#
  using Anthropic.Models.Organization.Invites;
  // ...

  AnthropicClient client = new();

  var invite = await client.Organization.Invites.Create(new()
  {
      Email = "newhire@example.com",
      Role = Role.Managed,
      RbacGroupIds = ["rbac_group_01UvWxYzAbCdEfGhIjKlMn"]
  });

  Console.WriteLine($"id: {invite.ID}");
  Console.WriteLine($"email: {invite.Email}");
  Console.WriteLine($"status: {invite.Status.Raw()}");
  Console.WriteLine($"expires_at: {invite.ExpiresAt:O}");
  ```

  ```go Go
  client := anthropic.NewClient()

  invite, err := client.Organization.Invites.New(context.Background(), anthropic.OrganizationInviteNewParams{
  	Email:        "newhire@example.com",
  	Role:         anthropic.OrganizationInviteNewParamsRoleManaged,
  	RBACGroupIDs: []string{"rbac_group_01UvWxYzAbCdEfGhIjKlMn"},
  })
  if err != nil {
  	log.Fatal(err)
  }

  fmt.Printf("id: %s\n", invite.ID)
  fmt.Printf("email: %s\n", invite.Email)
  fmt.Printf("status: %s\n", invite.Status)
  fmt.Printf("expires_at: %s\n", invite.ExpiresAt.Format(time.RFC3339))
  ```

  ```java Java
  import com.anthropic.models.organization.invites.InviteCreateParams;

  void main() {
      AnthropicClient client = AnthropicOkHttpClient.fromEnv();

      var params = InviteCreateParams.builder()
          .email("newhire@example.com")
          .role(InviteCreateParams.Role.MANAGED)
          .addRbacGroupId("rbac_group_01UvWxYzAbCdEfGhIjKlMn")
          .build();
      var invite = client.organization().invites().create(params);

      IO.println("id: " + invite.id());
      IO.println("email: " + invite.email());
      IO.println("status: " + invite.status().asString());
      IO.println("expires_at: " + invite.expiresAt());
  }
  ```

  ```php PHP
  use Anthropic\Organization\Invites\InviteCreateParams\Role;
  // ...

  $client = new Client();

  $invite = $client->organization->invites->create(
      email: 'newhire@example.com',
      role: Role::MANAGED,
      rbacGroupIDs: ['rbac_group_01UvWxYzAbCdEfGhIjKlMn'],
  );

  echo "id: {$invite->id}\n";
  echo "email: {$invite->email}\n";
  echo "status: {$invite->status}\n";
  echo "expires_at: {$invite->expiresAt->format(DATE_ATOM)}\n";
  ```

  ```ruby Ruby
  client = Anthropic::Client.new

  invite = client.organization.invites.create(
    email: "newhire@example.com",
    role: :managed,
    rbac_group_ids: ["rbac_group_01UvWxYzAbCdEfGhIjKlMn"]
  )

  puts "id: #{invite.id}"
  puts "email: #{invite.email}"
  puts "status: #{invite.status}"
  puts "expires_at: #{invite.expires_at.iso8601}"
  ```

  ```rust Rust
  use anthropic::{
      Client,
      types::organization::invites::{InviteCreateParams, InviteCreateRole},
  };

  #[tokio::main]
  async fn main() -> anthropic::Result<()> {
      let client = Client::from_env()?;

      let params = InviteCreateParams::builder()
          .email("newhire@example.com")
          .role(InviteCreateRole::Managed)
          .rbac_group_ids(["rbac_group_01UvWxYzAbCdEfGhIjKlMn"])
          .build();
      let invite = client.organization().invites().create(params).await?;

      println!("id: {}", invite.id);
      println!("email: {}", invite.email);
      println!("status: {}", invite.status);
      println!("expires_at: {}", invite.expires_at);
      Ok(())
  }
  ```
</CodeGroup>

A successful request returns the new invite:

```json
{
  "type": "invite",
  "id": "invite_01QrStUvWxYzAbCdEfGhIj",
  "email": "newhire@example.com",
  "role": "managed",
  "invited_at": "2026-07-06T16:20:11Z",
  "expires_at": "2026-07-27T16:20:11Z",
  "accepted_at": null,
  "status": "pending",
  "rbac_group_ids": ["rbac_group_01UvWxYzAbCdEfGhIjKlMn"]
}
```

### List invites

`GET /v1/organizations/invites` returns the organization’s invites, most recent first, across the `pending`, `accepted`, and `expired` states. To list only invites in certain states, pass `statuses[]` once for each state, for example `statuses[]=pending`. Requires the `read:members` scope.
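
If you build the request URL yourself, the repeated `statuses[]` parameter can be encoded as in this minimal sketch. The `invites_url` function is hypothetical, and the sketch assumes that the server accepts the brackets in percent-encoded form (`%5B%5D`).

```python
from collections.abc import Iterable
from urllib.parse import urlencode

INVITES_URL = "https://api.anthropic.com/v1/organizations/invites"


def invites_url(statuses: Iterable[str] = (), limit: int = 20) -> str:
    """Hypothetical helper: build a list URL with one statuses[] pair per state."""
    params = [("limit", str(limit))]
    params += [("statuses[]", status) for status in statuses]
    # Assumption: the server decodes %5B%5D back to [].
    return f"{INVITES_URL}?{urlencode(params)}"


print(invites_url(["pending", "expired"]))
```

A list of pairs is used instead of a dictionary because a dictionary can’t hold the same key twice.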

For complete parameter details and response schemas, see [List invites](https://platform.claude.com/docs/en/api/organization/invites/list) in the API reference.

<CodeGroup>
  ```bash cURL
  curl "https://api.anthropic.com/v1/organizations/invites?limit=20" \
    -H "x-api-key: $ANTHROPIC_API_KEY" \
    -H "anthropic-version: 2026-10-21"
  ```

  ```bash CLI
  ant organization:invites list --limit 20
  ```

  ```python Python
  client = anthropic.Anthropic()

  invites = client.organization.invites.list(limit=20)

  for invite in invites:
      print(f"{invite.id}: {invite.email} ({invite.status})")
  ```

  ```typescript TypeScript
  const client = new Anthropic();

  const invites = await client.organization.invites.list({ limit: 20 });

  for await (const invite of invites) {
    console.log(`${invite.id}: ${invite.email} (${invite.status})`);
  }
  ```

  ```csharp C#
  AnthropicClient client = new();

  var page = await client.Organization.Invites.List(new() { Limit = 20 });

  await foreach (var invite in page.Paginate())
  {
      Console.WriteLine($"{invite.ID}: {invite.Email} ({invite.Status.Raw()})");
  }
  ```

  ```go Go
  client := anthropic.NewClient()

  invites := client.Organization.Invites.ListAutoPaging(context.Background(), anthropic.OrganizationInviteListParams{
  	Limit: anthropic.Int(20),
  })

  for invites.Next() {
  	invite := invites.Current()
  	fmt.Printf("%s: %s (%s)\n", invite.ID, invite.Email, invite.Status)
  }
  if err := invites.Err(); err != nil {
  	log.Fatal(err)
  }
  ```

  ```java Java
  import com.anthropic.models.organization.invites.InviteListParams;

  void main() {
      AnthropicClient client = AnthropicOkHttpClient.fromEnv();

      var params = InviteListParams.builder()
          .limit(20)
          .build();
      var invites = client.organization().invites().list(params);

      for (var invite : invites.autoPager()) {
          IO.println(invite.id() + ": " + invite.email() + " (" + invite.status().asString() + ")");
      }
  }
  ```

  ```php PHP
  $client = new Client();

  $invites = $client->organization->invites->list(limit: 20);

  foreach ($invites->pagingEachItem() as $invite) {
      echo "{$invite->id}: {$invite->email} ({$invite->status})\n";
  }
  ```

  ```ruby Ruby
  client = Anthropic::Client.new

  invites = client.organization.invites.list(limit: 20)

  invites.auto_paging_each do |invite|
    puts "#{invite.id}: #{invite.email} (#{invite.status})"
  end
  ```

  ```rust Rust
  let client = Client::from_env()?;

  let params = InviteListParams::new().limit(20);
  let mut invites = client.organization().invites().list(params).auto_pager();

  while let Some(invite) = invites.try_next().await? {
      println!("{}: {} ({})", invite.id, invite.email, invite.status);
  }
  ```
</CodeGroup>

### Get an invite

`GET /v1/organizations/invites/{invite_id}` returns one invite by ID. Requires the `read:members` scope.

For complete parameter details and response schemas, see [Get invite](https://platform.claude.com/docs/en/api/organization/invites/retrieve) in the API reference.

<CodeGroup>
  ```bash cURL
  curl "https://api.anthropic.com/v1/organizations/invites/invite_01QrStUvWxYzAbCdEfGhIj" \
    -H "x-api-key: $ANTHROPIC_API_KEY" \
    -H "anthropic-version: 2026-10-21"
  ```

  ```bash CLI
  ant organization:invites retrieve --invite-id invite_01QrStUvWxYzAbCdEfGhIj
  ```

  ```python Python
  client = anthropic.Anthropic()

  invite = client.organization.invites.retrieve("invite_01QrStUvWxYzAbCdEfGhIj")

  print(f"id: {invite.id}")
  print(f"email: {invite.email}")
  print(f"status: {invite.status}")
  ```

  ```typescript TypeScript
  const client = new Anthropic();

  const invite = await client.organization.invites.retrieve("invite_01QrStUvWxYzAbCdEfGhIj");

  console.log(`id: ${invite.id}`);
  console.log(`email: ${invite.email}`);
  console.log(`status: ${invite.status}`);
  ```

  ```csharp C#
  AnthropicClient client = new();

  var invite = await client.Organization.Invites.Retrieve("invite_01QrStUvWxYzAbCdEfGhIj");

  Console.WriteLine($"id: {invite.ID}");
  Console.WriteLine($"email: {invite.Email}");
  Console.WriteLine($"status: {invite.Status.Raw()}");
  ```

  ```go Go
  client := anthropic.NewClient()

  invite, err := client.Organization.Invites.Get(context.Background(), "invite_01QrStUvWxYzAbCdEfGhIj")
  if err != nil {
  	log.Fatal(err)
  }

  fmt.Printf("id: %s\n", invite.ID)
  fmt.Printf("email: %s\n", invite.Email)
  fmt.Printf("status: %s\n", invite.Status)
  ```

  ```java Java
  AnthropicClient client = AnthropicOkHttpClient.fromEnv();

  var invite = client.organization().invites()
      .retrieve("invite_01QrStUvWxYzAbCdEfGhIj");

  IO.println("id: " + invite.id());
  IO.println("email: " + invite.email());
  IO.println("status: " + invite.status().asString());
  ```

  ```php PHP
  $client = new Client();

  $invite = $client->organization->invites->retrieve(
      inviteID: 'invite_01QrStUvWxYzAbCdEfGhIj',
  );

  echo "id: {$invite->id}\n";
  echo "email: {$invite->email}\n";
  echo "status: {$invite->status}\n";
  ```

  ```ruby Ruby
  client = Anthropic::Client.new

  invite = client.organization.invites.retrieve("invite_01QrStUvWxYzAbCdEfGhIj")

  puts "id: #{invite.id}"
  puts "email: #{invite.email}"
  puts "status: #{invite.status}"
  ```

  ```rust Rust
  let client = Client::from_env()?;

  let invite = client
      .organization()
      .invites()
      .retrieve("invite_01QrStUvWxYzAbCdEfGhIj")
      .await?;

  println!("id: {}", invite.id);
  println!("email: {}", invite.email);
  println!("status: {}", invite.status);
  ```
</CodeGroup>

### Withdraw an invite

`DELETE /v1/organizations/invites/{invite_id}` withdraws a `pending` invite and deactivates the link in the invitation email. Withdrawing an `accepted` or `expired` invite returns 400. For an `accepted` invite, remove the member instead. Requires the `write:members` scope.
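
Checking `status` first avoids the 400 responses. The following is a minimal sketch of that check. The `revoke_action` function and the action names it returns are hypothetical, and it assumes that an `expired` invite needs no further action.

```python
def revoke_action(invite: dict) -> str:
    """Hypothetical helper: choose how to revoke the access an invite offers."""
    actions = {
        "pending": "withdraw_invite",  # Only pending invites can be withdrawn.
        "accepted": "remove_member",  # The person is already a member.
        "expired": "none",  # Assumption: nothing is left to revoke.
    }
    status = invite["status"]
    if status not in actions:
        raise ValueError(f"unexpected invite status: {status}")
    return actions[status]


print(revoke_action({"status": "pending"}))  # withdraw_invite
```

The status can change between the check and the request, for example if the person accepts the invite, so you still need to handle a 400.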

For complete parameter details and response schemas, see [Delete invite](https://platform.claude.com/docs/en/api/organization/invites/delete) in the API reference.

<CodeGroup>
  ```bash cURL
  curl -X DELETE "https://api.anthropic.com/v1/organizations/invites/invite_01QrStUvWxYzAbCdEfGhIj" \
    -H "x-api-key: $ANTHROPIC_API_KEY" \
    -H "anthropic-version: 2026-10-21"
  ```

  ```bash CLI
  ant organization:invites delete --invite-id invite_01QrStUvWxYzAbCdEfGhIj
  ```

  ```python Python
  client = anthropic.Anthropic()

  deleted_invite = client.organization.invites.delete("invite_01QrStUvWxYzAbCdEfGhIj")

  print(f"id: {deleted_invite.id}")
  ```

  ```typescript TypeScript
  const client = new Anthropic();

  const deletedInvite = await client.organization.invites.delete(
    "invite_01QrStUvWxYzAbCdEfGhIj"
  );

  console.log(`id: ${deletedInvite.id}`);
  ```

  ```csharp C#
  AnthropicClient client = new();

  var deletedInvite = await client.Organization.Invites.Delete("invite_01QrStUvWxYzAbCdEfGhIj");

  Console.WriteLine($"id: {deletedInvite.ID}");
  ```

  ```go Go
  client := anthropic.NewClient()

  deletedInvite, err := client.Organization.Invites.Delete(context.Background(), "invite_01QrStUvWxYzAbCdEfGhIj")
  if err != nil {
  	log.Fatal(err)
  }

  fmt.Printf("id: %s\n", deletedInvite.ID)
  ```

  ```java Java
  AnthropicClient client = AnthropicOkHttpClient.fromEnv();

  var deletedInvite = client.organization().invites()
      .delete("invite_01QrStUvWxYzAbCdEfGhIj");

  IO.println("id: " + deletedInvite.id());
  ```

  ```php PHP
  $client = new Client();

  $deletedInvite = $client->organization->invites->delete(
      inviteID: 'invite_01QrStUvWxYzAbCdEfGhIj',
  );

  echo "id: {$deletedInvite->id}\n";
  ```

  ```ruby Ruby
  client = Anthropic::Client.new

  invite_id = "invite_01QrStUvWxYzAbCdEfGhIj"
  deleted_invite = client.organization.invites.delete(invite_id)

  puts "id: #{deleted_invite.id}"
  ```

  ```rust Rust
  let client = Client::from_env()?;

  let deleted_invite = client
      .organization()
      .invites()
      .delete("invite_01QrStUvWxYzAbCdEfGhIj")
      .await?;

  println!("id: {}", deleted_invite.invite_id);
  ```
</CodeGroup>

## Groups

Groups that your enterprise creates directly (`source_type: "direct"`), either in [claude.ai organization settings](https://claude.ai/admin-settings) or through this API, support every endpoint in this section. Groups provisioned by your identity provider (`source_type: "scim"`) can be read but not modified: renaming or deleting a SCIM group, or changing its membership, returns 400 because your identity provider owns the group.
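
A script that changes groups in bulk can use `source_type` to skip the ones it can’t modify. The following is a minimal sketch. The `editable_groups` function and the sample groups are hypothetical.

```python
from collections.abc import Iterable


def editable_groups(groups: Iterable[dict]) -> list[dict]:
    """Hypothetical helper: keep only groups that accept write requests."""
    # Match "direct" explicitly so that any other source type is skipped.
    return [group for group in groups if group["source_type"] == "direct"]


# Hypothetical sample data with only the fields this check needs.
groups = [
    {"name": "Engineering", "source_type": "direct"},
    {"name": "All staff", "source_type": "scim"},
]
print([group["name"] for group in editable_groups(groups)])  # ['Engineering']
```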

### List groups

`GET /v1/organizations/rbac_groups` returns your enterprise’s groups, including identity-provider-managed (`scim`) groups. Requires the `read:rbac_groups` scope.

For complete parameter details and response schemas, see [List groups](https://platform.claude.com/docs/en/api/beta/organization/rbac_groups/list) in the API reference.

<CodeGroup>
  ```bash cURL
  curl "https://api.anthropic.com/v1/organizations/rbac_groups?limit=20" \
    -H "x-api-key: $ANTHROPIC_API_KEY" \
    -H "anthropic-version: 2026-10-21"
  ```

  ```bash CLI
  ant beta:organization:rbac-groups list --limit 20
  ```

  ```python Python
  client = anthropic.Anthropic()

  groups = client.beta.organization.rbac_groups.list(limit=20)

  for group in groups:
      print(f"{group.id}: {group.name} ({group.source_type})")
  ```

  ```typescript TypeScript
  const client = new Anthropic();

  const groups = await client.beta.organization.rbacGroups.list({ limit: 20 });

  for await (const group of groups) {
    console.log(`${group.id}: ${group.name} (${group.source_type})`);
  }
  ```

  ```csharp C#
  AnthropicClient client = new();

  var page = await client.Beta.Organization.RbacGroups.List(new() { Limit = 20 });

  await foreach (var group in page.Paginate())
  {
      Console.WriteLine($"{group.ID}: {group.Name} ({group.SourceType.Raw()})");
  }
  ```

  ```go Go
  client := anthropic.NewClient()

  groups := client.Beta.Organization.RBACGroups.ListAutoPaging(context.Background(), anthropic.BetaOrganizationRBACGroupListParams{
  	Limit: anthropic.Int(20),
  })

  for groups.Next() {
  	group := groups.Current()
  	fmt.Printf("%s: %s (%s)\n", group.ID, group.Name, group.SourceType)
  }
  if err := groups.Err(); err != nil {
  	log.Fatal(err)
  }
  ```

  ```java Java
  import com.anthropic.models.beta.organization.rbacgroups.RbacGroupListParams;

  void main() {
      AnthropicClient client = AnthropicOkHttpClient.fromEnv();

      var params = RbacGroupListParams.builder()
          .limit(20)
          .build();
      var groups = client.beta().organization().rbacGroups().list(params);

      for (var group : groups.autoPager()) {
          IO.println(group.id() + ": " + group.name() + " (" + group.sourceType().asString() + ")");
      }
  }
  ```

  ```php PHP
  $client = new Client();

  $groups = $client->beta->organization->rbacGroups->list(limit: 20);

  foreach ($groups->pagingEachItem() as $group) {
      echo "{$group->id}: {$group->name} ({$group->sourceType})\n";
  }
  ```

  ```ruby Ruby
  client = Anthropic::Client.new

  groups = client.beta.organization.rbac_groups.list(limit: 20)

  groups.auto_paging_each do |group|
    puts "#{group.id}: #{group.name} (#{group.source_type})"
  end
  ```

  ```rust Rust
  let client = Client::from_env()?;

  let params = RbacGroupListParams::new().limit(20);
  let mut groups = client
      .beta()
      .organization()
      .rbac_groups()
      .list(params)
      .auto_pager();

  while let Some(group) = groups.try_next().await? {
      println!("{}: {} ({})", group.id, group.name, group.source_type);
  }
  ```
</CodeGroup>

A successful request returns a page of groups:

```json
{
  "data": [
    {
      "type": "rbac_group",
      "id": "rbac_group_01UvWxYzAbCdEfGhIjKlMn",
      "name": "Engineering",
      "source_type": "direct",
      "role_ids": ["rbac_role_01CdEfGhIjKlMnOpQrStUv"],
      "created_at": "2026-03-18T10:01:42Z",
      "updated_at": "2026-05-02T08:55:09Z"
    }
  ],
  "has_more": false,
  "next_page": null
}
```
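
If you call the endpoint directly over HTTP, you follow `has_more` and `next_page` yourself. The following is a minimal sketch of that loop. The `iter_groups` function and the `fetch_page` callable are hypothetical, and the sketch assumes that `next_page` is a cursor you pass back on the next request. See the API reference for the query parameter that carries it.

```python
from collections.abc import Callable, Iterator
from typing import Optional


def iter_groups(fetch_page: Callable[[Optional[str]], dict]) -> Iterator[dict]:
    """Hypothetical helper: yield every group across all pages.

    Assumption: fetch_page(cursor) returns one parsed response body, and
    cursor is None for the first page.
    """
    cursor = None
    while True:
        page = fetch_page(cursor)
        yield from page["data"]
        if not page["has_more"]:
            return  # Last page reached.
        cursor = page["next_page"]
```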

### Get a group

`GET /v1/organizations/rbac_groups/{rbac_group_id}` returns one group by ID. Requires the `read:rbac_groups` scope.

For complete parameter details and response schemas, see [Get group](https://platform.claude.com/docs/en/api/beta/organization/rbac_groups/retrieve) in the API reference.

<CodeGroup>
  ```bash cURL
  curl "https://api.anthropic.com/v1/organizations/rbac_groups/rbac_group_01UvWxYzAbCdEfGhIjKlMn" \
    -H "x-api-key: $ANTHROPIC_API_KEY" \
    -H "anthropic-version: 2026-10-21"
  ```

  ```bash CLI
  ant beta:organization:rbac-groups retrieve \
    --rbac-group-id rbac_group_01UvWxYzAbCdEfGhIjKlMn
  ```

  ```python Python
  client = anthropic.Anthropic()

  group = client.beta.organization.rbac_groups.retrieve(
      "rbac_group_01UvWxYzAbCdEfGhIjKlMn"
  )

  print(f"id: {group.id}")
  print(f"name: {group.name}")
  print(f"source_type: {group.source_type}")
  ```

  ```typescript TypeScript
  const client = new Anthropic();

  const group = await client.beta.organization.rbacGroups.retrieve(
    "rbac_group_01UvWxYzAbCdEfGhIjKlMn"
  );

  console.log(`id: ${group.id}`);
  console.log(`name: ${group.name}`);
  console.log(`source_type: ${group.source_type}`);
  ```

  ```csharp C#
  AnthropicClient client = new();

  var group = await client.Beta.Organization.RbacGroups.Retrieve("rbac_group_01UvWxYzAbCdEfGhIjKlMn");

  Console.WriteLine($"id: {group.ID}");
  Console.WriteLine($"name: {group.Name}");
  Console.WriteLine($"source_type: {group.SourceType.Raw()}");
  ```

  ```go Go
  client := anthropic.NewClient()

  group, err := client.Beta.Organization.RBACGroups.Get(context.Background(), "rbac_group_01UvWxYzAbCdEfGhIjKlMn")
  if err != nil {
  	log.Fatal(err)
  }

  fmt.Printf("id: %s\n", group.ID)
  fmt.Printf("name: %s\n", group.Name)
  fmt.Printf("source_type: %s\n", group.SourceType)
  ```

  ```java Java
  AnthropicClient client = AnthropicOkHttpClient.fromEnv();

  var group = client.beta().organization().rbacGroups()
      .retrieve("rbac_group_01UvWxYzAbCdEfGhIjKlMn");

  IO.println("id: " + group.id());
  IO.println("name: " + group.name());
  IO.println("source_type: " + group.sourceType().asString());
  ```

  ```php PHP
  $client = new Client();

  $group = $client->beta->organization->rbacGroups->retrieve(
      rbacGroupID: 'rbac_group_01UvWxYzAbCdEfGhIjKlMn',
  );

  echo "id: {$group->id}\n";
  echo "name: {$group->name}\n";
  echo "source_type: {$group->sourceType}\n";
  ```

  ```ruby Ruby
  client = Anthropic::Client.new

  rbac_group_id = "rbac_group_01UvWxYzAbCdEfGhIjKlMn"
  group = client.beta.organization.rbac_groups.retrieve(rbac_group_id)

  puts "id: #{group.id}"
  puts "name: #{group.name}"
  puts "source_type: #{group.source_type}"
  ```

  ```rust Rust
  let client = Client::from_env()?;

  let group = client
      .beta()
      .organization()
      .rbac_groups()
      .retrieve("rbac_group_01UvWxYzAbCdEfGhIjKlMn")
      .await?;

  println!("id: {}", group.id);
  println!("name: {}", group.name);
  println!("source_type: {}", group.source_type);
  ```
</CodeGroup>

### Create a group

`POST /v1/organizations/rbac_groups` creates a group with the given `name` (1–255 characters) and no roles or members. Requires the `write:rbac_groups` scope.
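
You can check the length limit before you send the request. The following minimal sketch builds the request body. The `create_group_body` function is hypothetical.

```python
import json


def create_group_body(name: str) -> str:
    """Hypothetical helper: validate the name and return the JSON request body."""
    if not 1 <= len(name) <= 255:
        raise ValueError("name must be 1 to 255 characters")
    return json.dumps({"name": name})


print(create_group_body("Engineering"))  # {"name": "Engineering"}
```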

For complete parameter details and response schemas, see [Create group](https://platform.claude.com/docs/en/api/beta/organization/rbac_groups/create) in the API reference.

<CodeGroup>
  ```bash cURL
  curl -X POST "https://api.anthropic.com/v1/organizations/rbac_groups" \
    -H "content-type: application/json" \
    -H "x-api-key: $ANTHROPIC_API_KEY" \
    -H "anthropic-version: 2026-10-21" \
    -d '{"name": "Engineering"}'
  ```

  ```bash CLI
  ant beta:organization:rbac-groups create --name Engineering
  ```

  ```python Python
  client = anthropic.Anthropic()

  group = client.beta.organization.rbac_groups.create(name="Engineering")

  print(f"id: {group.id}")
  print(f"name: {group.name}")
  ```

  ```typescript TypeScript
  const client = new Anthropic();

  const group = await client.beta.organization.rbacGroups.create({ name: "Engineering" });

  console.log(`id: ${group.id}`);
  console.log(`name: ${group.name}`);
  ```

  ```csharp C#
  AnthropicClient client = new();

  var group = await client.Beta.Organization.RbacGroups.Create(new()
  {
      Name = "Engineering"
  });

  Console.WriteLine($"id: {group.ID}");
  Console.WriteLine($"name: {group.Name}");
  ```

  ```go Go
  client := anthropic.NewClient()

  group, err := client.Beta.Organization.RBACGroups.New(context.Background(), anthropic.BetaOrganizationRBACGroupNewParams{
  	Name: "Engineering",
  })
  if err != nil {
  	log.Fatal(err)
  }

  fmt.Printf("id: %s\n", group.ID)
  fmt.Printf("name: %s\n", group.Name)
  ```

  ```java Java
  import com.anthropic.models.beta.organization.rbacgroups.RbacGroupCreateParams;

  void main() {
      AnthropicClient client = AnthropicOkHttpClient.fromEnv();

      var params = RbacGroupCreateParams.builder()
          .name("Engineering")
          .build();
      var group = client.beta().organization().rbacGroups().create(params);

      IO.println("id: " + group.id());
      IO.println("name: " + group.name());
  }
  ```

  ```php PHP
  $client = new Client();

  $group = $client->beta->organization->rbacGroups->create(
      name: 'Engineering',
  );

  echo "id: {$group->id}\n";
  echo "name: {$group->name}\n";
  ```

  ```ruby Ruby
  client = Anthropic::Client.new

  group = client.beta.organization.rbac_groups.create(name: "Engineering")

  puts "id: #{group.id}"
  puts "name: #{group.name}"
  ```

  ```rust Rust
  let client = Client::from_env()?;

  let params = RbacGroupCreateParams::new("Engineering");
  let group = client
      .beta()
      .organization()
      .rbac_groups()
      .create(params)
      .await?;

  println!("id: {}", group.id);
  println!("name: {}", group.name);
  ```
</CodeGroup>

A successful request returns the new group:

```json
{
  "type": "rbac_group",
  "id": "rbac_group_01UvWxYzAbCdEfGhIjKlMn",
  "name": "Engineering",
  "source_type": "direct",
  "role_ids": [],
  "created_at": "2026-07-09T18:00:00Z",
  "updated_at": "2026-07-09T18:00:00Z"
}
```

### Rename a group

`POST /v1/organizations/rbac_groups/{rbac_group_id}` updates the group. `name` is the only field this endpoint can change. Requires the `write:rbac_groups` scope.

For complete parameter details and response schemas, see [Update group](https://platform.claude.com/docs/en/api/beta/organization/rbac_groups/update) in the API reference.

<CodeGroup>
  ```bash cURL
  curl -X POST "https://api.anthropic.com/v1/organizations/rbac_groups/rbac_group_01UvWxYzAbCdEfGhIjKlMn" \
    -H "content-type: application/json" \
    -H "x-api-key: $ANTHROPIC_API_KEY" \
    -H "anthropic-version: 2026-10-21" \
    -d '{"name": "Platform Engineering"}'
  ```

  ```bash CLI
  ant beta:organization:rbac-groups update \
    --rbac-group-id rbac_group_01UvWxYzAbCdEfGhIjKlMn \
    --name "Platform Engineering"
  ```

  ```python Python
  client = anthropic.Anthropic()

  group = client.beta.organization.rbac_groups.update(
      "rbac_group_01UvWxYzAbCdEfGhIjKlMn", name="Platform Engineering"
  )

  print(f"id: {group.id}")
  print(f"name: {group.name}")
  ```

  ```typescript TypeScript
  const client = new Anthropic();

  const group = await client.beta.organization.rbacGroups.update(
    "rbac_group_01UvWxYzAbCdEfGhIjKlMn",
    { name: "Platform Engineering" }
  );

  console.log(`id: ${group.id}`);
  console.log(`name: ${group.name}`);
  ```

  ```csharp C#
  AnthropicClient client = new();

  var group = await client.Beta.Organization.RbacGroups.Update(
      "rbac_group_01UvWxYzAbCdEfGhIjKlMn",
      new() { Name = "Platform Engineering" }
  );

  Console.WriteLine($"id: {group.ID}");
  Console.WriteLine($"name: {group.Name}");
  ```

  ```go Go
  client := anthropic.NewClient()

  group, err := client.Beta.Organization.RBACGroups.Update(
  	context.Background(),
  	"rbac_group_01UvWxYzAbCdEfGhIjKlMn",
  	anthropic.BetaOrganizationRBACGroupUpdateParams{
  		Name: anthropic.String("Platform Engineering"),
  	},
  )
  if err != nil {
  	log.Fatal(err)
  }

  fmt.Printf("id: %s\n", group.ID)
  fmt.Printf("name: %s\n", group.Name)
  ```

  ```java Java
  import com.anthropic.models.beta.organization.rbacgroups.RbacGroupUpdateParams;

  void main() {
      AnthropicClient client = AnthropicOkHttpClient.fromEnv();

      var params = RbacGroupUpdateParams.builder()
          .name("Platform Engineering")
          .build();
      var group = client.beta().organization().rbacGroups()
          .update("rbac_group_01UvWxYzAbCdEfGhIjKlMn", params);

      IO.println("id: " + group.id());
      IO.println("name: " + group.name());
  }
  ```

  ```php PHP
  $client = new Client();

  $group = $client->beta->organization->rbacGroups->update(
      rbacGroupID: 'rbac_group_01UvWxYzAbCdEfGhIjKlMn',
      name: 'Platform Engineering',
  );

  echo "id: {$group->id}\n";
  echo "name: {$group->name}\n";
  ```

  ```ruby Ruby
  client = Anthropic::Client.new

  rbac_group_id = "rbac_group_01UvWxYzAbCdEfGhIjKlMn"
  group = client.beta.organization.rbac_groups.update(rbac_group_id, name: "Platform Engineering")

  puts "id: #{group.id}"
  puts "name: #{group.name}"
  ```

  ```rust Rust
  let client = Client::from_env()?;

  let params = RbacGroupUpdateParams::new("rbac_group_01UvWxYzAbCdEfGhIjKlMn")
      .name("Platform Engineering");
  let group = client
      .beta()
      .organization()
      .rbac_groups()
      .update(params)
      .await?;

  println!("id: {}", group.id);
  println!("name: {}", group.name);
  ```
</CodeGroup>

### Delete a group

`DELETE /v1/organizations/rbac_groups/{rbac_group_id}` deletes the group. Its members stay in their organizations, but they lose the permissions granted by the group’s attached roles. If the group had a [spend limit](https://platform.claude.com/docs/en/manage-claude/spend-limits-api), that limit stops applying to them. Requires the `write:rbac_groups` scope.

For complete parameter details and response schemas, see [Delete group](https://platform.claude.com/docs/en/api/beta/organization/rbac_groups/delete) in the API reference.

<CodeGroup>
  ```bash cURL
  curl -X DELETE "https://api.anthropic.com/v1/organizations/rbac_groups/rbac_group_01UvWxYzAbCdEfGhIjKlMn" \
    -H "x-api-key: $ANTHROPIC_API_KEY" \
    -H "anthropic-version: 2026-10-21"
  ```

  ```bash CLI
  ant beta:organization:rbac-groups delete \
    --rbac-group-id rbac_group_01UvWxYzAbCdEfGhIjKlMn
  ```

  ```python Python
  client = anthropic.Anthropic()

  deleted_group = client.beta.organization.rbac_groups.delete(
      "rbac_group_01UvWxYzAbCdEfGhIjKlMn"
  )

  print(f"id: {deleted_group.id}")
  ```

  ```typescript TypeScript
  const client = new Anthropic();

  const deletedGroup = await client.beta.organization.rbacGroups.delete(
    "rbac_group_01UvWxYzAbCdEfGhIjKlMn"
  );

  console.log(`id: ${deletedGroup.id}`);
  ```

  ```csharp C#
  AnthropicClient client = new();

  var deletedGroup = await client.Beta.Organization.RbacGroups.Delete(
      "rbac_group_01UvWxYzAbCdEfGhIjKlMn"
  );

  Console.WriteLine($"id: {deletedGroup.ID}");
  ```

  ```go Go
  client := anthropic.NewClient()

  deletedGroup, err := client.Beta.Organization.RBACGroups.Delete(context.Background(), "rbac_group_01UvWxYzAbCdEfGhIjKlMn")
  if err != nil {
  	log.Fatal(err)
  }

  fmt.Printf("id: %s\n", deletedGroup.ID)
  ```

  ```java Java
  AnthropicClient client = AnthropicOkHttpClient.fromEnv();

  var deletedGroup = client.beta().organization().rbacGroups()
      .delete("rbac_group_01UvWxYzAbCdEfGhIjKlMn");

  IO.println("id: " + deletedGroup.id());
  ```

  ```php PHP
  $client = new Client();

  $deletedGroup = $client->beta->organization->rbacGroups->delete(
      rbacGroupID: 'rbac_group_01UvWxYzAbCdEfGhIjKlMn',
  );

  echo "id: {$deletedGroup->id}\n";
  ```

  ```ruby Ruby
  client = Anthropic::Client.new

  rbac_group_id = "rbac_group_01UvWxYzAbCdEfGhIjKlMn"
  deleted_group = client.beta.organization.rbac_groups.delete(rbac_group_id)

  puts "id: #{deleted_group.id}"
  ```

  ```rust Rust
  let client = Client::from_env()?;

  let deleted_group = client
      .beta()
      .organization()
      .rbac_groups()
      .delete("rbac_group_01UvWxYzAbCdEfGhIjKlMn")
      .await?;

  println!("id: {}", deleted_group.rbac_group_id);
  ```
</CodeGroup>

```json
{
  "id": "rbac_group_01UvWxYzAbCdEfGhIjKlMn",
  "type": "rbac_group_deleted"
}
```
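
Because deleting a group removes the permissions of its attached roles, it can help to preview who is affected first. The following is a minimal sketch. It assumes you have already collected each group’s `role_ids` and member `user_id` values, that a member keeps a role they also receive through another group, and that only group-derived roles matter. The function name and all IDs are hypothetical.

```python
def roles_lost_on_delete(
    target_id: str,
    roles_by_group: dict[str, list[str]],
    members_by_group: dict[str, set[str]],
) -> dict[str, list[str]]:
    """Map each member of the target group to the role IDs they would lose (hypothetical helper)."""
    target_roles = set(roles_by_group[target_id])
    lost = {}
    for user_id in sorted(members_by_group[target_id]):
        # Assumption: a role received through another group survives the deletion.
        kept = set()
        for group_id, role_ids in roles_by_group.items():
            if group_id != target_id and user_id in members_by_group.get(group_id, set()):
                kept.update(role_ids)
        lost[user_id] = sorted(target_roles - kept)
    return lost


# Hypothetical data: user_a also gets the base role from a second group.
roles_by_group = {
    "rbac_group_eng": ["rbac_role_base", "rbac_role_tools"],
    "rbac_group_all": ["rbac_role_base"],
}
members_by_group = {
    "rbac_group_eng": {"user_a", "user_b"},
    "rbac_group_all": {"user_a"},
}

preview = roles_lost_on_delete("rbac_group_eng", roles_by_group, members_by_group)
print(preview)
# {'user_a': ['rbac_role_tools'], 'user_b': ['rbac_role_base', 'rbac_role_tools']}
```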

### List a group’s members

`GET /v1/organizations/rbac_groups/{rbac_group_id}/members` returns the group’s members, oldest first. Each entry includes the member’s `user_id` and `email`. Only current members of your enterprise’s organizations are returned, so a page might contain fewer than `limit` entries while `has_more` is `true`. Requires the `read:rbac_groups` scope.

For complete parameter details and response schemas, see [List group members](https://platform.claude.com/docs/en/api/beta/organization/rbac_groups/members/list) in the API reference.

<CodeGroup>
  ```bash cURL
  curl "https://api.anthropic.com/v1/organizations/rbac_groups/rbac_group_01UvWxYzAbCdEfGhIjKlMn/members?limit=100" \
    -H "x-api-key: $ANTHROPIC_API_KEY" \
    -H "anthropic-version: 2026-10-21"
  ```

  ```bash CLI
  ant beta:organization:rbac-groups:members list \
    --rbac-group-id rbac_group_01UvWxYzAbCdEfGhIjKlMn \
    --limit 100
  ```

  ```python Python
  client = anthropic.Anthropic()

  members = client.beta.organization.rbac_groups.members.list(
      "rbac_group_01UvWxYzAbCdEfGhIjKlMn", limit=100
  )

  for member in members:
      print(f"{member.user_id}: {member.email}")
  ```

  ```typescript TypeScript
  const client = new Anthropic();

  const members = await client.beta.organization.rbacGroups.members.list(
    "rbac_group_01UvWxYzAbCdEfGhIjKlMn",
    { limit: 100 }
  );

  for await (const member of members) {
    console.log(`${member.user_id}: ${member.email}`);
  }
  ```

  ```csharp C#
  AnthropicClient client = new();

  var page = await client.Beta.Organization.RbacGroups.Members.List(
      "rbac_group_01UvWxYzAbCdEfGhIjKlMn",
      new() { Limit = 100 }
  );

  await foreach (var member in page.Paginate())
  {
      Console.WriteLine($"{member.UserID}: {member.Email}");
  }
  ```

  ```go Go
  client := anthropic.NewClient()

  members := client.Beta.Organization.RBACGroups.Members.ListAutoPaging(
  	context.Background(),
  	"rbac_group_01UvWxYzAbCdEfGhIjKlMn",
  	anthropic.BetaOrganizationRBACGroupMemberListParams{
  		Limit: anthropic.Int(100),
  	},
  )

  for members.Next() {
  	member := members.Current()
  	fmt.Printf("%s: %s\n", member.UserID, member.Email)
  }
  if err := members.Err(); err != nil {
  	log.Fatal(err)
  }
  ```

  ```java Java
  import com.anthropic.models.beta.organization.rbacgroups.members.MemberListParams;

  void main() {
      AnthropicClient client = AnthropicOkHttpClient.fromEnv();

      var params = MemberListParams.builder()
          .limit(100)
          .build();
      var members = client.beta().organization().rbacGroups().members()
          .list("rbac_group_01UvWxYzAbCdEfGhIjKlMn", params);

      for (var member : members.autoPager()) {
          IO.println(member.userId() + ": " + member.email());
      }
  }
  ```

  ```php PHP
  $client = new Client();

  $members = $client->beta->organization->rbacGroups->members->list(
      rbacGroupID: 'rbac_group_01UvWxYzAbCdEfGhIjKlMn',
      limit: 100,
  );

  foreach ($members->pagingEachItem() as $member) {
      echo "{$member->userID}: {$member->email}\n";
  }
  ```

  ```ruby Ruby
  client = Anthropic::Client.new

  rbac_group_id = "rbac_group_01UvWxYzAbCdEfGhIjKlMn"
  members = client.beta.organization.rbac_groups.members.list(rbac_group_id, limit: 100)

  members.auto_paging_each do |member|
    puts "#{member.user_id}: #{member.email}"
  end
  ```

  ```rust Rust
  let client = Client::from_env()?;

  let params = MemberListParams::new("rbac_group_01UvWxYzAbCdEfGhIjKlMn").limit(100);
  let mut members = client
      .beta()
      .organization()
      .rbac_groups()
      .members()
      .list(params)
      .auto_pager();

  while let Some(member) = members.try_next().await? {
      println!("{}: {}", member.user_id, member.email);
  }
  ```
</CodeGroup>

```json
{
  "data": [
    {
      "type": "rbac_group_member",
      "rbac_group_id": "rbac_group_01UvWxYzAbCdEfGhIjKlMn",
      "user_id": "user_01AbCdEfGhIjKlMnOpQrSt",
      "email": "jane@example.com",
      "created_at": "2026-04-07T12:30:00Z"
    }
  ],
  "has_more": false,
  "next_page": null
}
```
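
If you page through results yourself instead of using an SDK’s auto-pagination, a short page does not mean you reached the end. The following minimal sketch stops on `has_more` rather than on page size. It assumes a hypothetical `fetch_page` callable that takes the previous response’s `next_page` value (or `None` for the first page) and returns the parsed JSON body; check the API reference for how to send that value in the request.

```python
from collections.abc import Callable, Iterator
from typing import Optional


def iter_members(fetch_page: Callable[[Optional[str]], dict]) -> Iterator[dict]:
    """Yield every member across all pages. `fetch_page` is a hypothetical callable."""
    cursor = None
    while True:
        page = fetch_page(cursor)
        yield from page["data"]
        # Stop on has_more, not on len(data) < limit: pages can come back short.
        if not page["has_more"]:
            return
        cursor = page["next_page"]


# Hypothetical stub responses keyed by cursor; the middle page is empty.
pages = {
    None: {"data": [{"user_id": "user_a"}], "has_more": True, "next_page": "p2"},
    "p2": {"data": [], "has_more": True, "next_page": "p3"},
    "p3": {"data": [{"user_id": "user_b"}], "has_more": False, "next_page": None},
}

user_ids = [member["user_id"] for member in iter_members(lambda cursor: pages[cursor])]
print(user_ids)  # ['user_a', 'user_b']
```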

### Add a member to a group

`POST /v1/organizations/rbac_groups/{rbac_group_id}/members` adds an organization member to the group by `user_id`. The request returns 404 if the user is not a member of one of your enterprise’s organizations. It returns 400 if the user is already in the group, or if the group is a `scim` group, whose membership is managed in your identity provider. To assign groups to a person who has not joined yet, use `rbac_group_ids` on [invite creation](https://platform.claude.com/docs/en/manage-claude/user-management#create-an-invite) instead. Requires the `write:rbac_groups` scope.

For complete parameter details and response schemas, see [Add group member](https://platform.claude.com/docs/en/api/beta/organization/rbac_groups/members/add) in the API reference.

<CodeGroup>
  ```bash cURL
  curl -X POST "https://api.anthropic.com/v1/organizations/rbac_groups/rbac_group_01UvWxYzAbCdEfGhIjKlMn/members" \
    -H "content-type: application/json" \
    -H "x-api-key: $ANTHROPIC_API_KEY" \
    -H "anthropic-version: 2026-10-21" \
    -d '{"user_id": "user_01AbCdEfGhIjKlMnOpQrSt"}'
  ```

  ```bash CLI
  ant beta:organization:rbac-groups:members add \
    --rbac-group-id rbac_group_01UvWxYzAbCdEfGhIjKlMn \
    --user-id user_01AbCdEfGhIjKlMnOpQrSt
  ```

  ```python Python
  client = anthropic.Anthropic()

  member = client.beta.organization.rbac_groups.members.add(
      "rbac_group_01UvWxYzAbCdEfGhIjKlMn", user_id="user_01AbCdEfGhIjKlMnOpQrSt"
  )

  print(f"user_id: {member.user_id}")
  print(f"email: {member.email}")
  ```

  ```typescript TypeScript
  const client = new Anthropic();

  const member = await client.beta.organization.rbacGroups.members.add(
    "rbac_group_01UvWxYzAbCdEfGhIjKlMn",
    { user_id: "user_01AbCdEfGhIjKlMnOpQrSt" }
  );

  console.log(`user_id: ${member.user_id}`);
  console.log(`email: ${member.email}`);
  ```

  ```csharp C#
  AnthropicClient client = new();

  var member = await client.Beta.Organization.RbacGroups.Members.Add(
      "rbac_group_01UvWxYzAbCdEfGhIjKlMn",
      new() { UserID = "user_01AbCdEfGhIjKlMnOpQrSt" }
  );

  Console.WriteLine($"user_id: {member.UserID}");
  Console.WriteLine($"email: {member.Email}");
  ```

  ```go Go
  client := anthropic.NewClient()

  member, err := client.Beta.Organization.RBACGroups.Members.Add(
  	context.Background(),
  	"rbac_group_01UvWxYzAbCdEfGhIjKlMn",
  	anthropic.BetaOrganizationRBACGroupMemberAddParams{
  		UserID: "user_01AbCdEfGhIjKlMnOpQrSt",
  	},
  )
  if err != nil {
  	log.Fatal(err)
  }

  fmt.Printf("user_id: %s\n", member.UserID)
  fmt.Printf("email: %s\n", member.Email)
  ```

  ```java Java
  import com.anthropic.models.beta.organization.rbacgroups.members.MemberAddParams;

  void main() {
      AnthropicClient client = AnthropicOkHttpClient.fromEnv();

      var params = MemberAddParams.builder()
          .userId("user_01AbCdEfGhIjKlMnOpQrSt")
          .build();
      var member = client.beta().organization().rbacGroups().members()
          .add("rbac_group_01UvWxYzAbCdEfGhIjKlMn", params);

      IO.println("user_id: " + member.userId());
      IO.println("email: " + member.email());
  }
  ```

  ```php PHP
  $client = new Client();

  $member = $client->beta->organization->rbacGroups->members->add(
      rbacGroupID: 'rbac_group_01UvWxYzAbCdEfGhIjKlMn',
      userID: 'user_01AbCdEfGhIjKlMnOpQrSt',
  );

  echo "user_id: {$member->userID}\n";
  echo "email: {$member->email}\n";
  ```

  ```ruby Ruby
  client = Anthropic::Client.new

  rbac_group_id = "rbac_group_01UvWxYzAbCdEfGhIjKlMn"
  member = client.beta.organization.rbac_groups.members.add(
    rbac_group_id,
    user_id: "user_01AbCdEfGhIjKlMnOpQrSt"
  )

  puts "user_id: #{member.user_id}"
  puts "email: #{member.email}"
  ```

  ```rust Rust
  let client = Client::from_env()?;

  let params = MemberAddParams::builder()
      .rbac_group_id("rbac_group_01UvWxYzAbCdEfGhIjKlMn")
      .user_id("user_01AbCdEfGhIjKlMnOpQrSt")
      .build();
  let member = client
      .beta()
      .organization()
      .rbac_groups()
      .members()
      .add(params)
      .await?;

  println!("user_id: {}", member.user_id);
  println!("email: {}", member.email);
  ```
</CodeGroup>

```json
{
  "type": "rbac_group_member",
  "rbac_group_id": "rbac_group_01UvWxYzAbCdEfGhIjKlMn",
  "user_id": "user_01AbCdEfGhIjKlMnOpQrSt",
  "email": "jane@example.com",
  "created_at": "2026-07-09T18:00:00Z"
}
```
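
A 400 from this endpoint can mean either that the user is already in the group or that the group is a `scim` group, so treating every 400 as success could hide the second case. One way to keep the two apart is to check both conditions before adding. This is a minimal sketch: `ensure_group_member` is a hypothetical helper, `client` is assumed to be an `anthropic.Anthropic()` instance whose key has both the `read:rbac_groups` and `write:rbac_groups` scopes, and a `scim` group is assumed to report `source_type` as `"scim"`.

```python
from typing import Any


def ensure_group_member(client: Any, group: Any, user_id: str) -> bool:
    """Add the user if needed and return True if a request was sent (hypothetical helper)."""
    # Assumption: identity-provider-managed groups report source_type == "scim".
    if group.source_type == "scim":
        raise ValueError(f"{group.id} is managed in your identity provider")

    members = client.beta.organization.rbac_groups.members

    # Iterating the list result walks every page; any() stops at the first match.
    if any(member.user_id == user_id for member in members.list(group.id, limit=100)):
        return False

    members.add(group.id, user_id=user_id)
    return True
```

The check and the add are separate requests, so another admin could add the same user in between, and the add would then still return 400.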

### Remove a member from a group

`DELETE /v1/organizations/rbac_groups/{rbac_group_id}/members/{user_id}` removes the member from the group; they remain a member of their organization. The request returns 404 if the user is not a member of the group, and 400 for `scim` groups, whose membership is managed in your identity provider. Requires the `write:rbac_groups` scope.

For complete parameter details and response schemas, see [Remove group member](https://platform.claude.com/docs/en/api/beta/organization/rbac_groups/members/remove) in the API reference.

<CodeGroup>
  ```bash cURL
  curl -X DELETE "https://api.anthropic.com/v1/organizations/rbac_groups/rbac_group_01UvWxYzAbCdEfGhIjKlMn/members/user_01AbCdEfGhIjKlMnOpQrSt" \
    -H "x-api-key: $ANTHROPIC_API_KEY" \
    -H "anthropic-version: 2026-10-21"
  ```

  ```bash CLI
  ant beta:organization:rbac-groups:members remove \
    --rbac-group-id rbac_group_01UvWxYzAbCdEfGhIjKlMn \
    --user-id user_01AbCdEfGhIjKlMnOpQrSt
  ```

  ```python Python
  client = anthropic.Anthropic()

  removed_member = client.beta.organization.rbac_groups.members.remove(
      "user_01AbCdEfGhIjKlMnOpQrSt", rbac_group_id="rbac_group_01UvWxYzAbCdEfGhIjKlMn"
  )

  print(f"user_id: {removed_member.user_id}")
  ```

  ```typescript TypeScript
  const client = new Anthropic();

  const removedMember = await client.beta.organization.rbacGroups.members.remove(
    "user_01AbCdEfGhIjKlMnOpQrSt",
    { rbac_group_id: "rbac_group_01UvWxYzAbCdEfGhIjKlMn" }
  );

  console.log(`user_id: ${removedMember.user_id}`);
  ```

  ```csharp C#
  AnthropicClient client = new();

  var removedMember = await client.Beta.Organization.RbacGroups.Members.Remove(
      "user_01AbCdEfGhIjKlMnOpQrSt",
      new() { RbacGroupID = "rbac_group_01UvWxYzAbCdEfGhIjKlMn" }
  );

  Console.WriteLine($"user_id: {removedMember.UserID}");
  ```

  ```go Go
  client := anthropic.NewClient()

  removedMember, err := client.Beta.Organization.RBACGroups.Members.Remove(
  	context.Background(),
  	"user_01AbCdEfGhIjKlMnOpQrSt",
  	anthropic.BetaOrganizationRBACGroupMemberRemoveParams{
  		RBACGroupID: "rbac_group_01UvWxYzAbCdEfGhIjKlMn",
  	},
  )
  if err != nil {
  	log.Fatal(err)
  }

  fmt.Printf("user_id: %s\n", removedMember.UserID)
  ```

  ```java Java
  import com.anthropic.models.beta.organization.rbacgroups.members.MemberRemoveParams;

  void main() {
      AnthropicClient client = AnthropicOkHttpClient.fromEnv();

      var params = MemberRemoveParams.builder()
          .rbacGroupId("rbac_group_01UvWxYzAbCdEfGhIjKlMn")
          .build();
      var removedMember = client.beta().organization().rbacGroups().members()
          .remove("user_01AbCdEfGhIjKlMnOpQrSt", params);

      IO.println("user_id: " + removedMember.userId());
  }
  ```

  ```php PHP
  $client = new Client();

  $removedMember = $client->beta->organization->rbacGroups->members->remove(
      userID: 'user_01AbCdEfGhIjKlMnOpQrSt',
      rbacGroupID: 'rbac_group_01UvWxYzAbCdEfGhIjKlMn',
  );

  echo "user_id: {$removedMember->userID}\n";
  ```

  ```ruby Ruby
  client = Anthropic::Client.new

  rbac_group_id = "rbac_group_01UvWxYzAbCdEfGhIjKlMn"
  removed_member = client.beta.organization.rbac_groups.members.remove(
    "user_01AbCdEfGhIjKlMnOpQrSt",
    rbac_group_id: rbac_group_id
  )

  puts "user_id: #{removed_member.user_id}"
  ```

  ```rust Rust
  let client = Client::from_env()?;

  let params = MemberRemoveParams::builder()
      .rbac_group_id("rbac_group_01UvWxYzAbCdEfGhIjKlMn")
      .user_id("user_01AbCdEfGhIjKlMnOpQrSt")
      .build();
  let removed_member = client
      .beta()
      .organization()
      .rbac_groups()
      .members()
      .remove(params)
      .await?;

  println!("user_id: {}", removed_member.user_id);
  ```
</CodeGroup>

```json
{
  "rbac_group_id": "rbac_group_01UvWxYzAbCdEfGhIjKlMn",
  "user_id": "user_01AbCdEfGhIjKlMnOpQrSt",
  "type": "rbac_group_member_deleted"
}
```
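
For cleanup jobs that might run more than once, you can treat the 404 as “already removed” while still surfacing the 400 for `scim` groups. The following minimal sketch sends the same request as the cURL example using only the Python standard library. The `remove_group_member` name and the 30-second timeout are illustrative assumptions.

```python
import os
import urllib.error
import urllib.request

API_BASE = "https://api.anthropic.com/v1/organizations"


def remove_group_member(rbac_group_id: str, user_id: str) -> bool:
    """Return True if the member was removed, False on a 404 (hypothetical helper)."""
    request = urllib.request.Request(
        f"{API_BASE}/rbac_groups/{rbac_group_id}/members/{user_id}",
        method="DELETE",
        headers={
            "x-api-key": os.environ["ANTHROPIC_API_KEY"],
            "anthropic-version": "2026-10-21",
        },
    )
    try:
        # The timeout value is an assumption; tune it for your environment.
        with urllib.request.urlopen(request, timeout=30):
            return True
    except urllib.error.HTTPError as error:
        if error.code == 404:
            return False  # Treated as "not in the group", so there is nothing to do.
        raise  # Re-raises everything else, including the 400 for scim groups.
```

A mistyped group ID might also produce a 404, so confirm the group exists before relying on a `False` result.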

## Custom roles

Custom roles are read-only through the API: these endpoints catalog your organization’s custom roles (defined in [claude.ai organization settings](https://claude.ai/admin-settings) or provisioned by Anthropic) and the permissions each role grants. Custom-role reads accept the `read:members` scope and work with an organization-level key. They return your own organization’s catalog.

Read a role’s name from its `display_name` field. For a role provisioned by Anthropic, `display_name` can differ from the label claude.ai shows, and Anthropic might change the name. To keep a lasting reference to a role, store its `id`.
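
As an illustration of keying on `id`, the following minimal sketch compares a locally stored map of role IDs to names against a fresh role listing and reports which labels changed. The `diff_role_labels` helper, the stored map, and the sample IDs and names are hypothetical; only the `id` and `display_name` fields come from the API.

```python
def diff_role_labels(
    stored: dict[str, str], current_roles: list[dict]
) -> tuple[dict[str, str], list[str]]:
    """Return (renamed roles, IDs no longer listed). Hypothetical helper."""
    # Join on the stable id, never on display_name.
    current = {role["id"]: role["display_name"] for role in current_roles}
    renamed = {
        role_id: current[role_id]
        for role_id, name in stored.items()
        if role_id in current and current[role_id] != name
    }
    missing = sorted(set(stored) - set(current))
    return renamed, missing


# Hypothetical data: one role was renamed and one is no longer listed.
stored = {"rbac_role_a": "Engineering base", "rbac_role_b": "Support"}
current_roles = [{"id": "rbac_role_a", "display_name": "Engineering"}]

renamed, missing = diff_role_labels(stored, current_roles)
print(renamed, missing)  # {'rbac_role_a': 'Engineering'} ['rbac_role_b']
```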

### List roles

`GET /v1/organizations/rbac_roles` returns your organization’s custom roles. Requires the `read:members` scope.

For complete parameter details and response schemas, see [List roles](https://platform.claude.com/docs/en/api/beta/organization/rbac_roles/list) in the API reference.

<CodeGroup>
  ```bash cURL
  curl "https://api.anthropic.com/v1/organizations/rbac_roles?limit=20" \
    -H "x-api-key: $ANTHROPIC_API_KEY" \
    -H "anthropic-version: 2026-10-21"
  ```

  ```bash CLI
  ant beta:organization:rbac-roles list --limit 20
  ```

  ```python Python
  client = anthropic.Anthropic()

  roles = client.beta.organization.rbac_roles.list(limit=20)

  for role in roles:
      print(f"{role.id}: {role.display_name}")
  ```

  ```typescript TypeScript
  const client = new Anthropic();

  const roles = await client.beta.organization.rbacRoles.list({ limit: 20 });

  for await (const role of roles) {
    console.log(`${role.id}: ${role.display_name}`);
  }
  ```

  ```csharp C#
  AnthropicClient client = new();

  var page = await client.Beta.Organization.RbacRoles.List(new() { Limit = 20 });

  await foreach (var role in page.Paginate())
  {
      Console.WriteLine($"{role.ID}: {role.DisplayName}");
  }
  ```

  ```go Go
  client := anthropic.NewClient()

  roles := client.Beta.Organization.RBACRoles.ListAutoPaging(context.Background(), anthropic.BetaOrganizationRBACRoleListParams{
  	Limit: anthropic.Int(20),
  })

  for roles.Next() {
  	role := roles.Current()
  	fmt.Printf("%s: %s\n", role.ID, role.DisplayName)
  }
  if err := roles.Err(); err != nil {
  	log.Fatal(err)
  }
  ```

  ```java Java
  import com.anthropic.models.beta.organization.rbacroles.RbacRoleListParams;

  void main() {
      AnthropicClient client = AnthropicOkHttpClient.fromEnv();

      var params = RbacRoleListParams.builder()
          .limit(20)
          .build();
      var roles = client.beta().organization().rbacRoles().list(params);

      for (var role : roles.autoPager()) {
          IO.println(role.id() + ": " + role.displayName());
      }
  }
  ```

  ```php PHP
  $client = new Client();

  $roles = $client->beta->organization->rbacRoles->list(limit: 20);

  foreach ($roles->pagingEachItem() as $role) {
      echo "{$role->id}: {$role->displayName}\n";
  }
  ```

  ```ruby Ruby
  client = Anthropic::Client.new

  roles = client.beta.organization.rbac_roles.list(limit: 20)

  roles.auto_paging_each do |role|
    puts "#{role.id}: #{role.display_name}"
  end
  ```

  ```rust Rust
  let client = Client::from_env()?;

  let params = RbacRoleListParams::new().limit(20);
  let mut roles = client
      .beta()
      .organization()
      .rbac_roles()
      .list(params)
      .auto_pager();

  while let Some(role) = roles.try_next().await? {
      println!("{}: {}", role.id, role.display_name);
  }
  ```
</CodeGroup>

```json
{
  "data": [
    {
      "type": "rbac_role",
      "id": "rbac_role_01CdEfGhIjKlMnOpQrStUv",
      "display_name": "Engineering base",
      "created_at": "2026-03-18T10:01:42Z",
      "updated_at": "2026-05-02T08:55:09Z"
    }
  ],
  "has_more": false,
  "next_page": null
}
```

### Get a role

`GET /v1/organizations/rbac_roles/{rbac_role_id}` returns one role by ID. Requires the `read:members` scope.

For complete parameter details and response schemas, see [Get role](https://platform.claude.com/docs/en/api/beta/organization/rbac_roles/retrieve) in the API reference.

<CodeGroup>
  ```bash cURL
  curl "https://api.anthropic.com/v1/organizations/rbac_roles/rbac_role_01CdEfGhIjKlMnOpQrStUv" \
    -H "x-api-key: $ANTHROPIC_API_KEY" \
    -H "anthropic-version: 2026-10-21"
  ```

  ```bash CLI
  ant beta:organization:rbac-roles retrieve \
    --rbac-role-id rbac_role_01CdEfGhIjKlMnOpQrStUv
  ```

  ```python Python
  client = anthropic.Anthropic()

  role = client.beta.organization.rbac_roles.retrieve("rbac_role_01CdEfGhIjKlMnOpQrStUv")

  print(f"id: {role.id}")
  print(f"display_name: {role.display_name}")
  ```

  ```typescript TypeScript
  const client = new Anthropic();

  const role = await client.beta.organization.rbacRoles.retrieve(
    "rbac_role_01CdEfGhIjKlMnOpQrStUv"
  );

  console.log(`id: ${role.id}`);
  console.log(`display_name: ${role.display_name}`);
  ```

  ```csharp C#
  AnthropicClient client = new();

  var role = await client.Beta.Organization.RbacRoles.Retrieve("rbac_role_01CdEfGhIjKlMnOpQrStUv");

  Console.WriteLine($"id: {role.ID}");
  Console.WriteLine($"display_name: {role.DisplayName}");
  ```

  ```go Go
  client := anthropic.NewClient()

  role, err := client.Beta.Organization.RBACRoles.Get(context.Background(), "rbac_role_01CdEfGhIjKlMnOpQrStUv")
  if err != nil {
  	log.Fatal(err)
  }

  fmt.Printf("id: %s\n", role.ID)
  fmt.Printf("display_name: %s\n", role.DisplayName)
  ```

  ```java Java
  AnthropicClient client = AnthropicOkHttpClient.fromEnv();

  var role = client.beta().organization().rbacRoles()
      .retrieve("rbac_role_01CdEfGhIjKlMnOpQrStUv");

  IO.println("id: " + role.id());
  IO.println("display_name: " + role.displayName());
  ```

  ```php PHP
  $client = new Client();

  $role = $client->beta->organization->rbacRoles->retrieve(
      rbacRoleID: 'rbac_role_01CdEfGhIjKlMnOpQrStUv',
  );

  echo "id: {$role->id}\n";
  echo "display_name: {$role->displayName}\n";
  ```

  ```ruby Ruby
  client = Anthropic::Client.new

  rbac_role_id = "rbac_role_01CdEfGhIjKlMnOpQrStUv"
  role = client.beta.organization.rbac_roles.retrieve(rbac_role_id)

  puts "id: #{role.id}"
  puts "display_name: #{role.display_name}"
  ```

  ```rust Rust
  let client = Client::from_env()?;

  let role = client
      .beta()
      .organization()
      .rbac_roles()
      .retrieve("rbac_role_01CdEfGhIjKlMnOpQrStUv")
      .await?;

  println!("id: {}", role.id);
  println!("display_name: {}", role.display_name);
  ```
</CodeGroup>

### List a role’s permissions

`GET /v1/organizations/rbac_roles/{rbac_role_id}/permissions` returns the role’s permissions. Each permission pairs a `resource` (what it applies to: the organization’s product features, a connector tool, a connector OAuth scope, one connector, or every connector) with an `action` (what it grants on that resource). Rows for features not enabled for your organization are omitted, so a page might contain fewer than `limit` rows while `has_more` is `true`. Requires the `read:members` scope.

Two `action` values need special care. An `organization` permission whose action is `capability_access_all` (every product feature) or `capability_access_all_ga` (every stable product feature, that is, every feature not labeled beta or research preview) is a blanket grant. It is listed as a single row rather than expanded into one row per feature. A blanket grant does not cover model access, the `permission_`-prefixed admin-panel permissions, or `inference_hooks_inspection`, which a role holds only through a row that names it. When you tally what a role grants, treat a blanket row as covering everything its variant describes, not just the features named in other rows.

For complete parameter details and response schemas, see [List role permissions](https://platform.claude.com/docs/en/api/beta/organization/rbac_roles/permissions/list) in the API reference.

<CodeGroup>
  ```bash cURL
  curl "https://api.anthropic.com/v1/organizations/rbac_roles/rbac_role_01CdEfGhIjKlMnOpQrStUv/permissions?limit=20" \
    -H "x-api-key: $ANTHROPIC_API_KEY" \
    -H "anthropic-version: 2026-10-21"
  ```

  ```bash CLI
  ant beta:organization:rbac-roles:permissions list \
    --rbac-role-id rbac_role_01CdEfGhIjKlMnOpQrStUv \
    --limit 20
  ```

  ```python Python
  client = anthropic.Anthropic()

  permissions = client.beta.organization.rbac_roles.permissions.list(
      "rbac_role_01CdEfGhIjKlMnOpQrStUv", limit=20
  )

  for permission in permissions:
      print(permission.action)
  ```

  ```typescript TypeScript
  const client = new Anthropic();

  const permissions = await client.beta.organization.rbacRoles.permissions.list(
    "rbac_role_01CdEfGhIjKlMnOpQrStUv",
    { limit: 20 }
  );

  for await (const permission of permissions) {
    console.log(permission.action);
  }
  ```

  ```csharp C#
  AnthropicClient client = new();

  var page = await client.Beta.Organization.RbacRoles.Permissions.List(
      "rbac_role_01CdEfGhIjKlMnOpQrStUv",
      new() { Limit = 20 }
  );

  await foreach (var permission in page.Paginate())
  {
      Console.WriteLine(permission.Action);
  }
  ```

  ```go Go
  client := anthropic.NewClient()

  permissions := client.Beta.Organization.RBACRoles.Permissions.ListAutoPaging(
  	context.Background(),
  	"rbac_role_01CdEfGhIjKlMnOpQrStUv",
  	anthropic.BetaOrganizationRBACRolePermissionListParams{
  		Limit: anthropic.Int(20),
  	},
  )

  for permissions.Next() {
  	permission := permissions.Current()
  	fmt.Println(permission.Action)
  }
  if err := permissions.Err(); err != nil {
  	log.Fatal(err)
  }
  ```

  ```java Java
  import com.anthropic.models.beta.organization.rbacroles.permissions.PermissionListParams;

  void main() {
      AnthropicClient client = AnthropicOkHttpClient.fromEnv();

      var params = PermissionListParams.builder()
          .limit(20)
          .build();
      var permissions = client.beta().organization().rbacRoles().permissions()
          .list("rbac_role_01CdEfGhIjKlMnOpQrStUv", params);

      for (var permission : permissions.autoPager()) {
          IO.println(permission.action());
      }
  }
  ```

  ```php PHP
  $client = new Client();

  $permissions = $client->beta->organization->rbacRoles->permissions->list(
      rbacRoleID: 'rbac_role_01CdEfGhIjKlMnOpQrStUv',
      limit: 20,
  );

  foreach ($permissions->pagingEachItem() as $permission) {
      echo "{$permission->action}\n";
  }
  ```

  ```ruby Ruby
  client = Anthropic::Client.new

  rbac_role_id = "rbac_role_01CdEfGhIjKlMnOpQrStUv"
  permissions = client.beta.organization.rbac_roles.permissions.list(rbac_role_id, limit: 20)

  permissions.auto_paging_each do |permission|
    puts permission.action
  end
  ```

  ```rust Rust
  let client = Client::from_env()?;

  let params = PermissionListParams::new("rbac_role_01CdEfGhIjKlMnOpQrStUv").limit(20);
  let mut permissions = client
      .beta()
      .organization()
      .rbac_roles()
      .permissions()
      .list(params)
      .auto_pager();

  while let Some(permission) = permissions.try_next().await? {
      println!("{}", permission.action);
  }
  ```
</CodeGroup>

```json
{
  "data": [
    {
      "type": "rbac_role_permission",
      "resource": {
        "type": "organization",
        "organization_id": "12345678-1234-5678-1234-567812345678"
      },
      "action": "capability_access_all_ga"
    },
    {
      "type": "rbac_role_permission",
      "resource": {
        "type": "connector_tool",
        "connector_id": "mcpsrv_01WxYzAbCdEfGhIjKlMnOp",
        "tool_name": "search_tickets"
      },
      "action": "use"
    }
  ],
  "has_more": false,
  "next_page": null
}
```
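
The blanket-grant rules can be sketched as a tally over the permission rows. This minimal sketch assumes you maintain your own catalog that maps each product-feature action to whether it is stable, and that the catalog leaves out model access. The helper names and the `feature_*` and `permission_example` actions are hypothetical placeholders.

```python
def blanket_eligible(action: str) -> bool:
    """Blanket grants skip admin-panel permissions and inference_hooks_inspection."""
    return not action.startswith("permission_") and action != "inference_hooks_inspection"


def effective_org_actions(rows: list[dict], features: dict[str, bool]) -> set[str]:
    """Expand blanket rows into concrete organization actions (hypothetical helper).

    Assumption: `features` maps action -> is_stable and excludes model access.
    """
    granted = set()
    for row in rows:
        if row["resource"]["type"] != "organization":
            continue  # Connector rows are outside this tally.
        action = row["action"]
        if action == "capability_access_all":
            granted.update(name for name in features if blanket_eligible(name))
        elif action == "capability_access_all_ga":
            granted.update(
                name for name, stable in features.items() if stable and blanket_eligible(name)
            )
        else:
            granted.add(action)  # An explicitly named action counts as-is.
    return granted


# Hypothetical catalog and rows.
features = {"feature_stable": True, "feature_beta": False, "inference_hooks_inspection": True}
rows = [
    {"resource": {"type": "organization"}, "action": "capability_access_all_ga"},
    {"resource": {"type": "organization"}, "action": "permission_example"},
    {"resource": {"type": "connector_tool"}, "action": "use"},
]

granted = effective_org_actions(rows, features)
print(sorted(granted))  # ['feature_stable', 'permission_example']
```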

## Example workflows

### Offboard a departing employee

1. Look up the member by email:

   <CodeGroup>
     ```bash cURL
     curl "https://api.anthropic.com/v1/organizations/users?email=departing@example.com" \
       -H "x-api-key: $ANTHROPIC_API_KEY" \
       -H "anthropic-version: 2026-10-21"
     ```

     ```bash CLI
     ant organization:users list --email departing@example.com
     ```

     ```python Python
     client = anthropic.Anthropic()

     users = client.organization.users.list(email="departing@example.com")

     for user in users:
         print(f"{user.id}: {user.email} ({user.role})")
     ```

     ```typescript TypeScript
     const client = new Anthropic();

     const users = await client.organization.users.list({ email: "departing@example.com" });

     for await (const user of users) {
       console.log(`${user.id}: ${user.email} (${user.role})`);
     }
     ```

     ```csharp C#
     AnthropicClient client = new();

     var page = await client.Organization.Users.List(new() { Email = "departing@example.com" });

     await foreach (var user in page.Paginate())
     {
         Console.WriteLine($"{user.ID}: {user.Email} ({user.Role.Raw()})");
     }
     ```

     ```go Go
     client := anthropic.NewClient()

     users := client.Organization.Users.ListAutoPaging(context.Background(), anthropic.OrganizationUserListParams{
     	Email: anthropic.String("departing@example.com"),
     })

     for users.Next() {
     	user := users.Current()
     	fmt.Printf("%s: %s (%s)\n", user.ID, user.Email, user.Role)
     }
     if err := users.Err(); err != nil {
     	log.Fatal(err)
     }
     ```

     ```java Java
     import com.anthropic.models.organization.users.UserListParams;

     void main() {
         AnthropicClient client = AnthropicOkHttpClient.fromEnv();

         var params = UserListParams.builder()
             .email("departing@example.com")
             .build();
         var users = client.organization().users().list(params);

         for (var user : users.autoPager()) {
             IO.println(user.id() + ": " + user.email() + " (" + user.role().asString() + ")");
         }
     }
     ```

     ```php PHP
     <?php

     require 'vendor/autoload.php';

     use Anthropic\Client;

     $client = new Client();

     $users = $client->organization->users->list(email: 'departing@example.com');

     foreach ($users->pagingEachItem() as $user) {
         echo "{$user->id}: {$user->email} ({$user->role})\n";
     }
     ```

     ```ruby Ruby
     require "anthropic"

     client = Anthropic::Client.new

     users = client.organization.users.list(email: "departing@example.com")

     users.auto_paging_each do |user|
       puts "#{user.id}: #{user.email} (#{user.role})"
     end
     ```

     ```rust Rust
     let client = Client::from_env()?;

     let params = UserListParams::new().email("departing@example.com");
     let mut users = client.organization().users().list(params).auto_pager();

     while let Some(user) = users.try_next().await? {
         println!("{}: {} ({})", user.id, user.email, user.role);
     }
     ```
   </CodeGroup>

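2. Check that the returned member is the right person, because the email match tolerates variants of the same address. Then remove them with `DELETE /v1/organizations/users/{user_id}`, using the `id` from the response. Their seat, if any, returns to the pool.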

3. If the person hasn’t accepted their invite yet, the lookup returns no member. List invites and withdraw their `pending` invite instead.
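
The three steps can be combined into one function. This minimal sketch uses only the Python standard library. The helpers `api`, `list_all`, and `offboard` are hypothetical names. The sketch assumes that list responses carry `data`, `has_more`, and `last_id` and accept an `after_id` cursor, that invites live under `/invites` and `/invites/{invite_id}`, and that each invite has `id`, `email`, and `status`. Check these against the API reference before you rely on it.

```python
import json
import os
import urllib.parse
import urllib.request

BASE_URL = "https://api.anthropic.com/v1/organizations"


def api(method, path, params=None):
    """Hypothetical helper: send one request and return the decoded JSON body."""
    url = BASE_URL + path
    if params:
        url += "?" + urllib.parse.urlencode(params)
    headers = {
        "x-api-key": os.environ["ANTHROPIC_API_KEY"],
        "anthropic-version": "2026-10-21",
    }
    request = urllib.request.Request(url, method=method, headers=headers)
    with urllib.request.urlopen(request) as response:
        body = response.read()
    return json.loads(body) if body else None


def list_all(call, path, params=None):
    """Hypothetical helper: yield every item across pages."""
    # Assumption: pages use data / has_more / last_id with an after_id cursor.
    params = dict(params or {})
    while True:
        page = call("GET", path, dict(params))
        yield from page["data"]
        if not page.get("has_more"):
            return
        params["after_id"] = page["last_id"]


def offboard(email, call=api):
    """Hypothetical helper: remove the member, or withdraw their pending invite."""
    target = email.casefold()

    # Step 1: look up the member by email.
    found = list(list_all(call, "/users", {"email": email}))
    if found:
        exact = [user for user in found if user["email"].casefold() == target]
        if len(exact) != 1:
            # The lookup tolerates address variants, so leave this case to a person.
            raise ValueError(f"No single exact match for {email}; review manually")
        # Step 2: remove the member.
        call("DELETE", f"/users/{exact[0]['id']}")
        return "removed member"

    # Step 3: no member, so withdraw the pending invite if one exists.
    # Assumption: the /invites paths and the id, email, and status fields.
    for invite in list_all(call, "/invites"):
        if invite["status"] == "pending" and invite["email"].casefold() == target:
            call("DELETE", f"/invites/{invite['id']}")
            return "withdrew invite"
    return "no match"
```

Call it as `offboard("departing@example.com")`. It stops instead of guessing when the lookup returns only a variant of the address, because removing the wrong member is the costlier mistake.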

### Respond to a lost or stolen device

Before you need this workflow, create a key with the `write:members` and `read:members` scopes for the [sign-out endpoint](https://platform.claude.com/docs/en/manage-claude/user-management#sign-a-member-out-everywhere). If you have no key yet, an owner can use the **Sign out everywhere** action on the Members page of [claude.ai organization settings](https://claude.ai/admin-settings) in place of steps 2 to 4. Owners can’t use this action on their own account; they sign out their own sessions from their account settings in claude.ai.

1. First, sign the person out of your identity provider, or disable their account there. Otherwise, whoever holds the lost device can sign in to Claude again through that device’s identity provider session or the person’s mailbox.

2. Look up the member by email address, as in step 1 of [Offboard a departing employee](https://platform.claude.com/docs/en/manage-claude/user-management#offboard-a-departing-employee). The email match tolerates variants of the same address, so check that the returned member is the right person.

3. Sign them out with `POST /v1/organizations/users/{user_id}/sign_out`, using the `id` from the response. [Sign a member out everywhere](https://platform.claude.com/docs/en/manage-claude/user-management#sign-a-member-out-everywhere) lists the headers that the request needs and what it ends.

4. If the request returns 503, send it again until it returns 200. If it returns 400 with `cannot_sign_out_primary_owner`, see [Who you can’t sign out](https://platform.claude.com/docs/en/manage-claude/user-management#who-you-cant-sign-out).

5. Check the [audit log export](https://platform.claude.com/docs/en/manage-claude/compliance-api#export-audit-logs) or [Activity Feed](https://platform.claude.com/docs/en/manage-claude/compliance-activity-feed) for a sign-in after the first request. If you find one, or if the person was signing in to an app such as Claude Code, send the request again after 5 minutes. If you can’t send the request, use the **Sign out everywhere** action again instead. A repeat sign-out also ends any session that the member has started since the first one, so tell them first.

6. Confirm the sign-out [where it is recorded](https://platform.claude.com/docs/en/manage-claude/user-management#where-the-sign-out-is-recorded), and review [what the request doesn’t end](https://platform.claude.com/docs/en/manage-claude/user-management#what-the-request-doesnt-end).
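
Steps 3 and 4 can be sketched as a request with a retry loop. The names `post_sign_out` and `sign_out` are hypothetical. The sketch looks for `cannot_sign_out_primary_owner` in the raw 400 response text. The exponential backoff and the attempt cap are choices made for this example, not API requirements. Pass any additional headers that the endpoint needs through `extra_headers`.

```python
import os
import time
import urllib.error
import urllib.request


def post_sign_out(user_id, extra_headers):
    """Hypothetical helper: send one sign-out request and return (status, body text)."""
    # extra_headers holds any other headers that the endpoint's documentation lists.
    request = urllib.request.Request(
        f"https://api.anthropic.com/v1/organizations/users/{user_id}/sign_out",
        method="POST",
        headers={
            "x-api-key": os.environ["ANTHROPIC_API_KEY"],
            "anthropic-version": "2026-10-21",
            **extra_headers,
        },
    )
    try:
        with urllib.request.urlopen(request) as response:
            return response.status, response.read().decode()
    except urllib.error.HTTPError as error:
        # urllib raises on 4xx and 5xx; return the status so the caller can decide.
        return error.code, error.read().decode()


def sign_out(send, max_attempts=10, sleep=time.sleep):
    """Hypothetical helper: call send() until it returns 200, retrying only on 503.

    Returns the number of attempts it took.
    """
    for attempt in range(1, max_attempts + 1):
        status, body = send()
        if status == 200:
            return attempt
        # Look for the error code in the raw response text.
        if status == 400 and "cannot_sign_out_primary_owner" in body:
            raise PermissionError("This member can't be signed out through the API")
        if status != 503:
            raise RuntimeError(f"Unexpected status {status}: {body}")
        if attempt < max_attempts:
            # Example backoff: 1, 2, 4, ... seconds, capped at 30.
            sleep(min(2 ** (attempt - 1), 30))
    raise TimeoutError("Still returning 503; the sign-out is not confirmed")
```

Call it as `sign_out(lambda: post_sign_out(user_id, extra_headers))`. If it raises `TimeoutError`, treat the member as still signed in and run it again.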

### Audit group membership

1. List groups and record each group’s `id`, `name`, and `role_ids`.

2. For each group that carries sensitive roles, page through `GET /v1/organizations/rbac_groups/{rbac_group_id}/members` and compare the member emails against your identity provider’s roster.

3. Remove members who should no longer be in the group with `DELETE /v1/organizations/rbac_groups/{rbac_group_id}/members/{user_id}`. For `scim` groups, make the change in your identity provider instead.
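
The comparison at the center of these steps can be sketched as a dry run that plans removals without sending them. The function `plan_removals` and its inputs are hypothetical: `list_members` stands in for your own paging call to the group members endpoint, and `roster` maps each group name to the emails your identity provider allows. The sketch assumes that each group member record has `user_id` and `email` fields.

```python
def plan_removals(groups, list_members, roster, sensitive_role_ids):
    """Hypothetical helper: return (group name, email, action) for each mismatch.

    groups: dicts with id, name, role_ids, and source_type
    list_members: callable that takes a group id and yields all of its members
    roster: group name -> emails allowed by the identity provider (assumed shape)
    """
    sensitive = set(sensitive_role_ids)
    plan = []
    for group in groups:
        # Only audit groups that carry at least one sensitive role.
        if not sensitive.intersection(group["role_ids"]):
            continue
        allowed = {email.casefold() for email in roster.get(group["name"], ())}
        for member in list_members(group["id"]):
            # Assumption: member records expose user_id and email.
            if member["email"].casefold() in allowed:
                continue
            if group["source_type"] == "scim":
                # The identity provider owns membership of SCIM groups.
                action = "change in identity provider"
            else:
                action = (
                    f"DELETE /v1/organizations/rbac_groups/{group['id']}"
                    f"/members/{member['user_id']}"
                )
            plan.append((group["name"], member["email"], action))
    return plan
```

A sensitive group that is missing from `roster` has all of its members flagged, so review the plan before you send any `DELETE` request.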

For a workflow that combines group membership with a temporary spend limit raise, see [Temporarily raise a member’s spend limit during an incident](https://platform.claude.com/docs/en/manage-claude/spend-limits-api#temporarily-raise-a-members-spend-limit-during-an-incident) on the Spend Limits API page.

## Frequently asked questions

### Is this a different API from the Admin API?

No. The member and invite endpoints are the same `/v1/organizations/` endpoints that Claude Console organizations use; this page documents their Claude Enterprise behavior. The group and custom-role endpoints are part of the same API and exist only for Claude Enterprise organizations. The [availability table](https://platform.claude.com/docs/en/manage-claude/user-management#which-endpoints-can-your-organization-use) shows which endpoints each organization type can call.

### Can the API assign the owner or membership admin role?

No. The API assigns only `user` and `managed`, on invite creation and role updates. Administrative roles are assigned in claude.ai organization settings, and members holding them cannot be modified or removed through the API.
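
A role-sync script can apply both limits before it sends any update. In this minimal sketch, `plan_role_updates` and `desired_roles` are hypothetical names. It assumes, conservatively, that any current role other than `user` or `managed` might be administrative and skips that member.

```python
ASSIGNABLE_ROLES = frozenset({"user", "managed"})


def plan_role_updates(members, desired_roles):
    """Hypothetical helper: split role changes into (updates, skipped).

    members: dicts with id, email, and role
    desired_roles: email -> role the member should have
    """
    updates, skipped = [], []
    for member in members:
        new_role = desired_roles.get(member["email"])
        if new_role is None or new_role == member["role"]:
            continue  # Nothing to change.
        if new_role not in ASSIGNABLE_ROLES:
            skipped.append((member["id"], "role must be assigned in claude.ai"))
        elif member["role"] not in ASSIGNABLE_ROLES:
            # Assumption: any other current role might be administrative.
            skipped.append((member["id"], "current role might be administrative"))
        else:
            updates.append((member["id"], new_role))
    return updates, skipped
```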

### Can the API create or modify groups?

Yes. With the `write:rbac_groups` scope, you can create, rename, and delete groups, and add or remove their members. The API cannot change two things: groups provisioned by your identity provider (`source_type: "scim"`), whose name and membership the identity provider owns, and [custom roles](https://platform.claude.com/docs/en/manage-claude/user-management#custom-roles), which are managed in claude.ai organization settings (the API can only read them).

### Does an unaccepted invite consume a seat?

On plans with a finite seat pool, yes: a `pending` invite holds a seat. Withdrawing the invite or letting it expire frees the seat. On plans without a seat pool, invites consume nothing.
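
To see how many seats invites are holding, you could count the `pending` ones and flag old ones as candidates to withdraw. In this minimal sketch, `invite_seat_report` and the age threshold are hypothetical, and it assumes that each invite has `id`, `status`, and an ISO 8601 `invited_at` timestamp with a time zone.

```python
from datetime import datetime, timedelta, timezone


def invite_seat_report(invites, max_age_days=14, now=None):
    """Hypothetical helper: return (seats held, ids of old pending invites)."""
    now = now or datetime.now(timezone.utc)
    cutoff = now - timedelta(days=max_age_days)

    # On plans with a finite seat pool, each pending invite holds one seat.
    pending = [invite for invite in invites if invite["status"] == "pending"]

    stale = []
    for invite in pending:
        # Assumption: invited_at is ISO 8601 with a zone. Replacing "Z" keeps
        # fromisoformat working on Python versions before 3.11.
        sent = datetime.fromisoformat(invite["invited_at"].replace("Z", "+00:00"))
        if sent < cutoff:
            stale.append(invite["id"])
    return len(pending), stale
```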

### Which operations work when your organization uses single sign-on?

If your identity provider provisions users automatically (JIT or SCIM), invite creation returns 400. If it manages roles (advanced SSO or advanced SCIM provisioning), role updates return 400. If it manages membership (SCIM provisioning), member removals return 400. Reads and [signing a member out everywhere](https://platform.claude.com/docs/en/manage-claude/user-management#sign-a-member-out-everywhere) work whichever single sign-on mode your organization uses.
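
An integration can encode these rules and skip writes that would return 400. In this minimal sketch, `IdentityProviderSetup`, its fields, and the operation names are hypothetical labels rather than API values, and you set the flags yourself from your organization’s configuration.

```python
from dataclasses import dataclass


@dataclass(frozen=True)
class IdentityProviderSetup:
    """Hypothetical description of what your identity provider controls."""

    provisions_users: bool = False  # JIT or SCIM
    manages_roles: bool = False  # advanced SSO or advanced SCIM provisioning
    manages_membership: bool = False  # SCIM provisioning


def blocked_operations(setup):
    """Return hypothetical labels for the writes that return 400 in this setup."""
    blocked = set()
    if setup.provisions_users:
        blocked.add("create_invite")
    if setup.manages_roles:
        blocked.add("update_role")
    if setup.manages_membership:
        blocked.add("remove_member")
    # Reads and sign-out never appear here because they work in every mode.
    return blocked


scim = IdentityProviderSetup(provisions_users=True, manages_membership=True)
print(sorted(blocked_operations(scim)))  # ['create_invite', 'remove_member']
```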

### Does signing a member out keep them out?

No. [Signing a member out](https://platform.claude.com/docs/en/manage-claude/user-management#sign-a-member-out-everywhere) ends their sign-in sessions, trusted devices, and OAuth tokens for your organization, but they can sign in again right away. To keep someone out, [remove them](https://platform.claude.com/docs/en/manage-claude/user-management#remove-a-member) or, if your organization requires single sign-on, disable their account in your identity provider. Disabling the account alone might not end sessions that are already open, so first sign the person out of your identity provider, then sign them out of Claude, and then remove them or disable their account.

### What happens to an Admin API key when the person who created it leaves?

The key keeps working. Admin API keys belong to the organization, not to individual users, and a key created in claude.ai does not expire. Removing the creator from the organization or deprovisioning them through your identity provider ends their own access but does not disable the keys they created. Downgrading their role does not change the keys either: each key stays active with its original scopes.

A key’s secret still works for anyone who has a copy. When you offboard someone who created Admin API keys, create replacement keys and switch your integrations to them, as [Replace an Admin API key](https://platform.claude.com/docs/en/manage-claude/admin-api-keys#replace-an-admin-api-key) describes. Then delete the old keys, either in the **Keys** section of the [API settings](https://claude.ai/admin-settings/api-access) page in claude.ai (listed as **API** under **Organization settings**) or on the [API keys page of admin.claude.com](https://admin.claude.com/api-keys).

## See also

<CardGroup cols={2}>
  <Card title="Admin API keys and tokens" href="https://platform.claude.com/docs/en/manage-claude/admin-api-keys">
    Where to create an Enterprise Admin API key and which scopes to select.
  </Card>

  <Card title="Compliance API" href="https://platform.claude.com/docs/en/manage-claude/compliance-api">
    Audit activity and retrieve or delete user content across your organization.
  </Card>

  <Card title="Usage and Cost Analytics API" href="https://platform.claude.com/docs/en/manage-claude/usage-cost-analytics-api">
    Track token usage and costs for your organization.
  </Card>

  <Card title="Spend Limits API" href="https://platform.claude.com/docs/en/manage-claude/spend-limits-api">
    Set per-member spend limits and review increase requests.
  </Card>
</CardGroup>