---
title: Workspaces
url: https://platform.claude.com/docs/en/manage-claude/workspaces
description: Organize API keys, manage team access, and control costs with workspaces.
---

Workspaces organize API usage within your organization. Use them to separate projects, environments, or teams while keeping billing and administration centralized.

## How workspaces work

Every organization has a **default workspace** that cannot be renamed, archived, or deleted. It has no member list of its own, because access to it follows each member’s organization role. When you create additional workspaces, you can assign members, service accounts, Developer API keys, and resource limits to each one.

Key characteristics:

* **Workspace identifiers** use the `wrkspc_` prefix (for example, `wrkspc_01JwQvzr7rXLA5AGx3HKfFUJ`).

* **Maximum 1,000 workspaces** for each organization by default (archived workspaces and the default workspace don’t count). Creating a workspace at the limit returns a `400` error with the message `Workspace limit reached`. Contact your account team if you need more.

* **The default workspace** has a `wrkspc_` ID like any other workspace:

  * API responses carry that ID in the [`anthropic-workspace-id` response header](https://platform.claude.com/docs/en/manage-claude/workspaces#identify-the-workspace-behind-an-api-response). [Get Workspace](https://platform.claude.com/docs/en/api/organization/workspaces/retrieve) and [Update Workspace](https://platform.claude.com/docs/en/api/organization/workspaces/update) accept it, but Update Workspace rejects a new name for the default workspace.
  * [List Workspaces](https://platform.claude.com/docs/en/api/organization/workspaces/list) includes the default workspace only when you pass `include_default=true`.
  * The [Usage and Cost Analytics API](https://platform.claude.com/docs/en/manage-claude/usage-cost-analytics-api) reports the default workspace’s usage and cost under that ID. Reports from the legacy [Usage and Cost API](https://platform.claude.com/docs/en/manage-claude/usage-cost-api) show `null` for its `workspace_id` instead.
  * For a Developer API key scoped to the default workspace, the key’s `scope` field carries that ID.

* **Developer API keys** are scoped to one workspace or to the organization. A key scoped to a workspace can only access resources within that workspace. With a key scoped to the organization, send a [workspace ID header](https://platform.claude.com/docs/en/manage-claude/api-keys#select-a-workspace) on each Claude API request to choose the workspace. For the key types, see [Key types](https://platform.claude.com/docs/en/manage-claude/api-keys#key-types) on the Developer API keys page.
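
The following sketch shows one way to choose a workspace with a key scoped to the organization, then read back which workspace served the request. It assumes the request header has the same name as the `anthropic-workspace-id` response header, and it uses the Messages endpoint as a sample target. The helpers `build_request` and `send` are hypothetical.

```python
import json
import urllib.request
from typing import Optional

# Assumption: the request header shares its name with the response header.
WORKSPACE_HEADER = "anthropic-workspace-id"


def build_request(api_key: str, workspace_id: str, body: dict) -> urllib.request.Request:
    """Hypothetical helper: build a request that names its workspace."""
    return urllib.request.Request(
        "https://api.anthropic.com/v1/messages",  # Sample target endpoint.
        data=json.dumps(body).encode("utf-8"),
        headers={
            "x-api-key": api_key,
            "anthropic-version": "2026-10-21",
            "content-type": "application/json",
            WORKSPACE_HEADER: workspace_id,
        },
        method="POST",
    )


def send(request: urllib.request.Request) -> tuple[dict, Optional[str]]:
    """Hypothetical helper: return the JSON body and the workspace ID from the response."""
    with urllib.request.urlopen(request) as response:
        return json.load(response), response.headers.get(WORKSPACE_HEADER)
```

Comparing the returned ID with the one you sent is a quick way to confirm that a request ran in the workspace you intended.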

### Claude Code workspace

When a member of your organization first signs in to [Claude Code](https://code.claude.com/docs/en/overview) with their Claude Console account, Anthropic automatically creates a **Claude Code** workspace in the organization and adds that member to it. Every subsequent member who signs in to Claude Code is added the same way.

The Claude Code workspace keeps Claude Code traffic separate from your other API workloads:

* Claude Code mints a per-user API key in this workspace at sign-in. You cannot create keys in it manually from the Console.
* Unlike a workspace key, a Claude Code key stops working if its owner is removed from the workspace or organization.
* Claude Code usage is rate-limited separately, and admins can cap its share of the organization’s limits under [Rate limits in the Claude Console](https://platform.claude.com/spending/rate-limits).
* The Claude Code workspace is the only workspace that supports per-user monthly spend limits.

<Warning>
  Archiving the Claude Code workspace disables Claude Code sign-in through Console billing for the whole organization.
</Warning>

## Workspace roles and permissions

A member can have a different role in each workspace, which allows fine-grained access control.

| Role | Permissions |
| ----- | ----- |
| Workspace User | Use the playground only |
| Workspace Limited Developer | Create and manage API keys, use the API (with some limits in the Claude Console, listed after this table) |
| Workspace Developer | Create and manage API keys, use the API |
| Workspace Admin | Manage workspace settings and members (adding service accounts also requires the organization developer or admin role) |
| Workspace Billing | View workspace billing information (inherited from organization billing role) |

The following limits apply only to the Claude Console’s interface, not to the API. In the Console, a Workspace Limited Developer cannot:

* Open or start sessions, open memory stores, or manage deployments for [Claude Managed Agents](https://platform.claude.com/docs/en/managed-agents/overview)
* Download or delete files on the [Files](https://platform.claude.com/files) page

These limits help keep members from seeing session content by accident. They aren’t a security control. With an API key or [`ant auth login`](https://platform.claude.com/docs/en/cli-sdks-libraries/cli/authentication#interactive-login), a Workspace Limited Developer has the same access as a Workspace Developer. In the Admin API, the Workspace Limited Developer role is `workspace_restricted_developer`.

### Role inheritance

* **Organization admins** automatically receive Workspace Admin access to all workspaces.
* **Organization billing members** automatically receive Workspace Billing access to all workspaces.
* **Organization users and developers** must be explicitly added to each workspace.
* **Service accounts** are added to workspaces on the [Service accounts](https://platform.claude.com/keys/service-accounts) page (`platform.claude.com/keys/service-accounts`) in the Claude Console: select **Add to workspace** in the account’s menu or on its own page. To see the accounts in one workspace, filter the list by workspace. To add one, you must be an organization admin, or an organization developer who is a Workspace Admin in that workspace.

<Note>
  The Workspace Billing role cannot be assigned manually. Members inherit it from the organization billing role.
</Note>
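
The inheritance rules for members can be sketched as a small lookup. This is a simplified model for workspaces other than the default one, not the platform’s access logic. The function name is hypothetical. An inherited role can’t be changed while the member holds the organization role, with one exception: billing members can be upgraded to the Workspace Admin role.

```python
from typing import Optional

# Organization roles that grant access to every workspace.
INHERITED_ROLES = {
    "admin": "workspace_admin",
    "billing": "workspace_billing",
}


def effective_workspace_role(
    org_role: str, assigned_role: Optional[str] = None
) -> Optional[str]:
    """Hypothetical helper: return a member's workspace role, or None for no access."""
    if assigned_role == "workspace_billing":
        raise ValueError("Workspace Billing cannot be assigned manually")
    if org_role == "billing" and assigned_role == "workspace_admin":
        # Billing members can be upgraded to Workspace Admin.
        return assigned_role
    if org_role in INHERITED_ROLES:
        # Otherwise, the inherited role can't be changed while the organization role is held.
        return INHERITED_ROLES[org_role]
    # Users and developers get only the role they were explicitly given.
    return assigned_role


print(effective_workspace_role("admin"))  # workspace_admin
print(effective_workspace_role("developer"))  # None
print(effective_workspace_role("developer", "workspace_developer"))  # workspace_developer
```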

### Key creation by role

Workspace Limited Developers, Workspace Developers, and Workspace Admins can create two [key types](https://platform.claude.com/docs/en/manage-claude/api-keys#key-types) in their workspace: personal keys and legacy workspace keys. The [Claude Code workspace](https://platform.claude.com/docs/en/manage-claude/workspaces#claude-code-workspace) is an exception, because you cannot create keys in it manually from the Console. A member’s [organization role](https://platform.claude.com/docs/en/manage-claude/admin-api#organization-roles-and-permissions) determines whether they can create service account keys, keys for the default workspace, or keys scoped to the organization. See [Who can create which key](https://platform.claude.com/docs/en/manage-claude/api-keys#who-can-create-which-key) on the Developer API keys page.

### Access on cloud platforms

On the following platforms, your cloud provider’s identity and access management (IAM) controls who can call the API in a workspace. You don’t assign members or [workspace roles](https://platform.claude.com/docs/en/manage-claude/workspaces#workspace-roles-and-permissions), even in the Claude Console.

* **Claude Platform on AWS:** A request names its workspace in the `anthropic-workspace-id` header. IAM policies that name the workspace’s [Amazon Resource Name (ARN)](https://platform.claude.com/docs/en/build-with-claude/claude-platform-on-aws#workspace-scoping) grant or deny access to that workspace.

  * If you use a workspace for each of your customers, these policies can limit each IAM principal to one customer’s workspace.
  * A Claude Console session covers the whole organization, and some Console pages [bypass IAM checks](https://platform.claude.com/docs/en/api/claude-platform-on-aws-iam-actions#console-access).

* **Claude Models on Google Cloud (Anthropic managed):** A request names its workspace in the [base URL](https://platform.claude.com/docs/en/build-with-claude/claude-models-on-google-cloud/anthropic-managed#making-requests). You grant [IAM roles](https://platform.claude.com/docs/en/build-with-claude/claude-models-on-google-cloud/anthropic-managed#iam-roles) on your Google Cloud project, so a role applies to every workspace in that project.

  * Workspaces in that project keep resources apart, but they don’t limit who can read, use, or manage those resources.
  * When people or services must not reach certain resources, keep those resources in a separate project. Each project has its own Anthropic organization, so repeat the [account setup](https://platform.claude.com/docs/en/build-with-claude/claude-models-on-google-cloud/anthropic-managed#set-up-your-account) in each project, starting from step 2 (enabling the services).
  * If you use a workspace for each of your customers, separation depends on your application sending the right workspace ID.
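
If you use a workspace for each customer, one option is to resolve the workspace ID in a single place and fail when a customer has no mapping. The following minimal sketch does that. The customer name, the in-memory mapping, and both helpers are hypothetical. It builds the header used on Claude Platform on AWS; on Google Cloud, the same ID would go into the base URL instead.

```python
# Hypothetical mapping; a real application might load this from its own database.
CUSTOMER_WORKSPACES = {
    "customer-a": "wrkspc_01JwQvzr7rXLA5AGx3HKfFUJ",
}


def workspace_for(customer_id: str) -> str:
    """Hypothetical helper: return the customer's workspace ID, or raise if none is mapped."""
    try:
        return CUSTOMER_WORKSPACES[customer_id]
    except KeyError:
        # Fail closed instead of falling back to a shared workspace.
        raise LookupError(f"No workspace mapped for {customer_id!r}") from None


def aws_workspace_header(customer_id: str) -> dict:
    """Hypothetical helper: build the header that names the workspace on AWS."""
    return {"anthropic-workspace-id": workspace_for(customer_id)}


print(aws_workspace_header("customer-a"))
```

Derive the customer ID from the authenticated session rather than from request input, so that one customer can’t name another customer’s workspace.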

## Managing workspaces

<Note>
  Only organization admins can create workspaces. Organization users and developers must be added to workspaces by an admin.
</Note>

### Using the Console

Create and manage workspaces on the [Workspaces](https://platform.claude.com/settings/workspaces) page in the Claude Console.

#### Create a workspace

<Steps>
  <Step title="Open workspace settings">
    In the Claude Console, go to the [Workspaces](https://platform.claude.com/settings/workspaces) page (`platform.claude.com/settings/workspaces`).
  </Step>

  <Step title="Open the Create workspace page">
    Click **Create workspace** to open the [Create workspace](https://platform.claude.com/settings/workspaces/new) page (`platform.claude.com/settings/workspaces/new`) in the Console.
  </Step>

  <Step title="Configure the workspace">
    Enter a workspace name and select a color for visual identification.
  </Step>

  <Step title="Create the workspace">
    Click **Create workspace** to finalize.
  </Step>
</Steps>

<Tip>
  To switch between workspaces in the Console, open a page that belongs to a workspace, such as [Files](https://platform.claude.com/files) (`platform.claude.com/files`), and use the workspace picker in the sidebar.
</Tip>

#### Edit workspace details

To modify a workspace’s name or color:

1. Select the workspace from the list.
2. Open the **More actions** menu (three dots) and select **Edit details**.
3. Update the name or color and save your changes.

<Note>
  The default workspace cannot be renamed, archived, or deleted.
</Note>

#### Add members to a workspace

1. In the Claude Console, go to the [Members](https://platform.claude.com/settings/members) page (`platform.claude.com/settings/members`).
2. Click **Add to workspace**.
3. Select the workspace, the organization member to add, and their [workspace role](https://platform.claude.com/docs/en/manage-claude/workspaces#workspace-roles-and-permissions).
4. Click **Add to workspace** to confirm.

#### Remove members from a workspace

1. On the [Members](https://platform.claude.com/settings/members) page in the Claude Console, select the workspace from the **Workspace** dropdown menu. If the menu is set to **All**, selecting **Remove member** removes the member from your entire organization instead.
2. At the end of the member’s row, open the **More actions** menu (three dots) and select **Remove member**.
3. Click **Remove** to confirm.

<Note>
  Organization admins and billing members cannot be removed from workspaces while they hold those organization roles.
</Note>

#### Set workspace limits

You set a workspace’s spend limits and rate limits on different Console pages. For the steps, see [Setting workspace limits](https://platform.claude.com/docs/en/manage-claude/workspaces#setting-workspace-limits).

#### Archive a workspace

<Warning>
  Archiving a workspace can’t be undone. Within seconds, every Developer API key created for that workspace is archived, and keys scoped to the organization can no longer act in the workspace.
</Warning>

If you archive the Claude Code workspace, members of your organization can no longer sign in to Claude Code through Console billing. See this page’s [Claude Code workspace](https://platform.claude.com/docs/en/manage-claude/workspaces#claude-code-workspace) section.

To archive a workspace, open its **More actions** menu (three dots) and select **Archive workspace**. Archiving deactivates the workspace and keeps its historical data for reporting.

The Admin API still lists the workspace’s keys, marked as archived.

### Using the Admin API

Manage workspaces programmatically with the [Admin API](https://platform.claude.com/docs/en/manage-claude/admin-api).

<Check>
  **Admin API credentials required.** These endpoints are part of the Admin API.
</Check>

Authenticate with a [Console Admin API key](https://platform.claude.com/docs/en/manage-claude/admin-api-keys) or an access token with the `org:admin` scope. You can also use a personal or service account key scoped to the organization. A personal or service account key has the permissions of its user or service account. Keys scoped to a single workspace, including workspace keys, don’t work. See [Admin API authentication](https://platform.claude.com/docs/en/manage-claude/admin-api#authentication).

On Claude Models on Google Cloud (Anthropic managed) and Claude Platform on AWS, use the platform’s base URL and credentials instead. See the Admin API page’s [Cloud platforms](https://platform.claude.com/docs/en/manage-claude/admin-api#cloud-platforms) section.

The following examples read the Admin API key from the `ANTHROPIC_API_KEY` environment variable. The SDK exposes these endpoints under `client.organization.workspaces` (C# and Go: `client.Organization.Workspaces`; Java and Rust: `client.organization().workspaces()`; PHP: `$client->organization->workspaces`).

Create a workspace:

<CodeGroup>
  ```bash cURL
  curl -X POST "https://api.anthropic.com/v1/organizations/workspaces" \
    -H "x-api-key: $ANTHROPIC_API_KEY" \
    -H "anthropic-version: 2026-10-21" \
    -H "content-type: application/json" \
    -d '{"name": "Production"}'
  ```

  ```bash CLI
  ant organization:workspaces create --name Production
  ```

  ```python Python
  import anthropic

  client = anthropic.Anthropic()

  workspace = client.organization.workspaces.create(name="Production")

  print(f"id: {workspace.id}")
  print(f"name: {workspace.name}")
  ```

  ```typescript TypeScript
  import Anthropic from "@anthropic-ai/sdk";

  const client = new Anthropic();

  const workspace = await client.organization.workspaces.create({ name: "Production" });

  console.log(`id: ${workspace.id}`);
  console.log(`name: ${workspace.name}`);
  ```

  ```csharp C#
  using Anthropic;

  AnthropicClient client = new();

  var workspace = await client.Organization.Workspaces.Create(new()
  {
      Name = "Production"
  });

  Console.WriteLine($"id: {workspace.ID}");
  Console.WriteLine($"name: {workspace.Name}");
  ```

  ```go Go
  client := anthropic.NewClient()

  workspace, err := client.Organization.Workspaces.New(context.Background(), anthropic.OrganizationWorkspaceNewParams{
  	Name: "Production",
  })
  if err != nil {
  	log.Fatal(err)
  }

  fmt.Printf("id: %s\n", workspace.ID)
  fmt.Printf("name: %s\n", workspace.Name)
  ```

  ```java Java
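  import com.anthropic.client.AnthropicClient;
  import com.anthropic.client.okhttp.AnthropicOkHttpClient;
  import com.anthropic.models.organization.workspaces.WorkspaceCreateParams;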

  void main() {
      AnthropicClient client = AnthropicOkHttpClient.fromEnv();

      var params = WorkspaceCreateParams.builder()
          .name("Production")
          .build();
      var workspace = client.organization().workspaces().create(params);

      IO.println("id: " + workspace.id());
      IO.println("name: " + workspace.name());
  }
  ```

  ```php PHP
  use Anthropic\Client;

  $client = new Client();

  $workspace = $client->organization->workspaces->create(
      name: 'Production',
  );

  echo "id: {$workspace->id}\n";
  echo "name: {$workspace->name}\n";
  ```

  ```ruby Ruby
  require "anthropic"

  client = Anthropic::Client.new

  workspace = client.organization.workspaces.create(name: "Production")

  puts "id: #{workspace.id}"
  puts "name: #{workspace.name}"
  ```

  ```rust Rust
  // cargo add anthropic --features admin
  let client = Client::from_env()?;

  let params = WorkspaceCreateParams::new("Production");
  let workspace = client.organization().workspaces().create(params).await?;

  println!("id: {}", workspace.id);
  println!("name: {}", workspace.name);
  ```
</CodeGroup>
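
A script that creates workspaces might need to tell the workspace limit apart from other `400` errors. The following sketch uses only the Python standard library and assumes that the `Workspace limit reached` message appears in the text of the error body. The exception class and helper names are hypothetical.

```python
import json
import os
import urllib.error
import urllib.request


class WorkspaceLimitReached(Exception):
    """Hypothetical exception: the organization is at its workspace limit."""


def is_limit_error(status: int, body_text: str) -> bool:
    # Assumption: the documented message appears somewhere in the error body.
    return status == 400 and "Workspace limit reached" in body_text


def create_workspace(name: str) -> dict:
    """Hypothetical helper: create a workspace and return the parsed response."""
    request = urllib.request.Request(
        "https://api.anthropic.com/v1/organizations/workspaces",
        data=json.dumps({"name": name}).encode("utf-8"),
        headers={
            "x-api-key": os.environ["ANTHROPIC_API_KEY"],
            "anthropic-version": "2026-10-21",
            "content-type": "application/json",
        },
        method="POST",
    )
    try:
        with urllib.request.urlopen(request) as response:
            return json.load(response)
    except urllib.error.HTTPError as error:
        if is_limit_error(error.code, error.read().decode("utf-8")):
            raise WorkspaceLimitReached(name) from error
        raise  # Re-raise any other HTTP error.
```

Retrying won’t clear this error. Because archived workspaces don’t count toward the limit, you can archive unused workspaces or contact your account team.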

List workspaces:

<CodeGroup>
  ```bash cURL
  # Returns one page.
  curl "https://api.anthropic.com/v1/organizations/workspaces?limit=10&include_archived=false" \
    -H "x-api-key: $ANTHROPIC_API_KEY" \
    -H "anthropic-version: 2026-10-21"
  ```

  ```bash CLI
  ant organization:workspaces list --limit 10 --include-archived=false
  ```

  ```python Python
  import anthropic

  client = anthropic.Anthropic()

  workspaces = client.organization.workspaces.list(limit=10, include_archived=False)

  # Automatically fetches more pages as needed, so `limit` sets the page size, not the total.
  for workspace in workspaces:
      print(f"{workspace.id}: {workspace.name}")
  ```

  ```typescript TypeScript
  import Anthropic from "@anthropic-ai/sdk";

  const client = new Anthropic();

  const workspaces = await client.organization.workspaces.list({
    limit: 10,
    include_archived: false
  });

  // Automatically fetches more pages as needed, so `limit` sets the page size, not the total.
  for await (const workspace of workspaces) {
    console.log(`${workspace.id}: ${workspace.name}`);
  }
  ```

  ```csharp C#
  using Anthropic;

  AnthropicClient client = new();

  var workspaces = await client.Organization.Workspaces.List(new()
  {
      Limit = 10,
      IncludeArchived = false
  });

  // Automatically fetches more pages as needed, so `Limit` sets the page size, not the total.
  await foreach (var workspace in workspaces.Paginate())
  {
      Console.WriteLine($"{workspace.ID}: {workspace.Name}");
  }
  ```

  ```go Go
  client := anthropic.NewClient()

  workspaces := client.Organization.Workspaces.ListAutoPaging(context.Background(), anthropic.OrganizationWorkspaceListParams{
  	Limit:           anthropic.Int(10),
  	IncludeArchived: anthropic.Bool(false),
  })

  // Automatically fetches more pages as needed, so `Limit` sets the page size, not the total.
  for workspaces.Next() {
  	workspace := workspaces.Current()
  	fmt.Printf("%s: %s\n", workspace.ID, workspace.Name)
  }
  if err := workspaces.Err(); err != nil {
  	log.Fatal(err)
  }
  ```

  ```java Java
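  import com.anthropic.client.AnthropicClient;
  import com.anthropic.client.okhttp.AnthropicOkHttpClient;
  import com.anthropic.models.organization.workspaces.WorkspaceListParams;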

  void main() {
      AnthropicClient client = AnthropicOkHttpClient.fromEnv();

      var params = WorkspaceListParams.builder()
          .limit(10)
          .includeArchived(false)
          .build();
      var workspaces = client.organization().workspaces().list(params);

      // Automatically fetches more pages as needed, so `limit` sets the page size, not the total.
      for (var workspace : workspaces.autoPager()) {
          IO.println(workspace.id() + ": " + workspace.name());
      }
  }
  ```

  ```php PHP
  use Anthropic\Client;

  $client = new Client();

  $workspaces = $client->organization->workspaces->list(
      limit: 10,
      includeArchived: false,
  );

  // Automatically fetches more pages as needed, so `limit` sets the page size, not the total.
  foreach ($workspaces->pagingEachItem() as $workspace) {
      echo "{$workspace->id}: {$workspace->name}\n";
  }
  ```

  ```ruby Ruby
  require "anthropic"

  client = Anthropic::Client.new

  workspaces = client.organization.workspaces.list(limit: 10, include_archived: false)

  # Automatically fetches more pages as needed, so `limit` sets the page size, not the total.
  workspaces.auto_paging_each do |workspace|
    puts "#{workspace.id}: #{workspace.name}"
  end
  ```

  ```rust Rust
  let client = Client::from_env()?;

  let params = WorkspaceListParams::new().limit(10).include_archived(false);
  let mut workspaces = client.organization().workspaces().list(params).auto_pager();

  // Automatically fetches more pages as needed, so `limit` sets the page size, not the total.
  while let Some(workspace) = workspaces.try_next().await? {
      println!("{}: {}", workspace.id, workspace.name);
  }
  ```
</CodeGroup>
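
These list calls leave out the default workspace because they don’t pass `include_default=true`. The following minimal sketch builds the same request URL with that parameter added. The helper `list_workspaces_url` is hypothetical, and the URL covers one page of results.

```python
from urllib.parse import urlencode

WORKSPACES_URL = "https://api.anthropic.com/v1/organizations/workspaces"


def list_workspaces_url(
    limit: int = 10, include_archived: bool = False, include_default: bool = True
) -> str:
    """Hypothetical helper: build the URL for one page of List Workspaces."""
    query = urlencode(
        {
            "limit": limit,
            # Send lowercase true/false, matching the cURL example.
            "include_archived": str(include_archived).lower(),
            "include_default": str(include_default).lower(),
        }
    )
    return f"{WORKSPACES_URL}?{query}"


print(list_workspaces_url())
# https://api.anthropic.com/v1/organizations/workspaces?limit=10&include_archived=false&include_default=true
```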

Archive a workspace:

<CodeGroup>
  ```bash cURL
  curl -X POST "https://api.anthropic.com/v1/organizations/workspaces/wrkspc_01JwQvzr7rXLA5AGx3HKfFUJ/archive" \
    -H "x-api-key: $ANTHROPIC_API_KEY" \
    -H "anthropic-version: 2026-10-21"
  ```

  ```bash CLI
  ant organization:workspaces archive \
    --workspace-id wrkspc_01JwQvzr7rXLA5AGx3HKfFUJ
  ```

  ```python Python
  import anthropic

  client = anthropic.Anthropic()

  workspace = client.organization.workspaces.archive("wrkspc_01JwQvzr7rXLA5AGx3HKfFUJ")

  print(f"id: {workspace.id}")
  print(f"archived_at: {workspace.archived_at}")
  ```

  ```typescript TypeScript
  import Anthropic from "@anthropic-ai/sdk";

  const client = new Anthropic();

  const workspace = await client.organization.workspaces.archive(
    "wrkspc_01JwQvzr7rXLA5AGx3HKfFUJ"
  );

  console.log(`id: ${workspace.id}`);
  console.log(`archived_at: ${workspace.archived_at}`);
  ```

  ```csharp C#
  using Anthropic;

  AnthropicClient client = new();

  var workspace = await client.Organization.Workspaces.Archive(
      "wrkspc_01JwQvzr7rXLA5AGx3HKfFUJ"
  );

  Console.WriteLine($"id: {workspace.ID}");
  Console.WriteLine($"archived_at: {workspace.ArchivedAt:O}");
  ```

  ```go Go
  client := anthropic.NewClient()

  workspace, err := client.Organization.Workspaces.Archive(context.Background(), "wrkspc_01JwQvzr7rXLA5AGx3HKfFUJ")
  if err != nil {
  	log.Fatal(err)
  }

  fmt.Printf("id: %s\n", workspace.ID)
  fmt.Printf("archived_at: %s\n", workspace.ArchivedAt)
  ```

  ```java Java
  import com.anthropic.client.AnthropicClient;
  import com.anthropic.client.okhttp.AnthropicOkHttpClient;

  void main() {
      AnthropicClient client = AnthropicOkHttpClient.fromEnv();

      var workspace = client.organization().workspaces()
          .archive("wrkspc_01JwQvzr7rXLA5AGx3HKfFUJ");

      IO.println("id: " + workspace.id());
      IO.println("archived_at: " + workspace.archivedAt().orElseThrow());
  }
  ```

  ```php PHP
  use Anthropic\Client;

  $client = new Client();

  $workspace = $client->organization->workspaces->archive(
      workspaceID: 'wrkspc_01JwQvzr7rXLA5AGx3HKfFUJ',
  );

  echo "id: {$workspace->id}\n";
  echo "archived_at: {$workspace->archivedAt?->format(DATE_ATOM)}\n";
  ```

  ```ruby Ruby
  require "anthropic"

  client = Anthropic::Client.new

  workspace_id = "wrkspc_01JwQvzr7rXLA5AGx3HKfFUJ"
  workspace = client.organization.workspaces.archive(workspace_id)

  puts "id: #{workspace.id}"
  puts "archived_at: #{workspace.archived_at}"
  ```

  ```rust Rust
  use anthropic::Client;

  #[tokio::main]
  async fn main() -> anthropic::Result<()> {
      let client = Client::from_env()?;

      let workspace = client
          .organization()
          .workspaces()
          .archive("wrkspc_01JwQvzr7rXLA5AGx3HKfFUJ")
          .await?;

      println!("id: {}", workspace.id);
      if let Some(archived_at) = &workspace.archived_at {
          println!("archived_at: {archived_at}");
      }
      Ok(())
  }
  ```
</CodeGroup>
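
Because archiving can’t be undone, a cleanup script might check its input before making the call. The following sketch refuses IDs on a protected list, such as your Claude Code workspace, and requires the operator to retype the ID. The `guarded_archive` helper, its parameters, and the protected ID are hypothetical.

```python
from typing import Any, Callable

# Hypothetical placeholder: replace with IDs you never want a script to archive.
PROTECTED_IDS = {"wrkspc_example_claude_code"}


def guarded_archive(
    archive: Callable[[str], Any], workspace_id: str, typed_id: str
) -> Any:
    """Hypothetical helper: call `archive` only after both checks pass."""
    if workspace_id in PROTECTED_IDS:
        raise PermissionError(f"{workspace_id} is protected")
    if typed_id != workspace_id:
        raise ValueError("Confirmation does not match the workspace ID")
    return archive(workspace_id)
```

With the Python SDK, you could pass `client.organization.workspaces.archive` as `archive` and the result of `input()` as `typed_id`.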

For complete parameter details and response schemas, see the [Workspaces API reference](https://platform.claude.com/docs/en/api/organization/workspaces/retrieve).

### Managing workspace members

The examples in this section read an [access token with the `org:admin` scope](https://platform.claude.com/docs/en/manage-claude/admin-api-keys#get-a-token-with-the-org-admin-scope) from `ANTHROPIC_AUTH_TOKEN`. Unset `ANTHROPIC_API_KEY` first. When both are set, the SDK and the `ant` CLI send the API key.
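
A script can enforce this order itself by removing the API key from its own environment before it creates a client. The following is a minimal sketch, and the helper `prefer_auth_token` is hypothetical. It also returns the headers that the cURL examples send, in case you make raw HTTP requests.

```python
import os
from typing import MutableMapping


def prefer_auth_token(env: MutableMapping[str, str] = os.environ) -> dict:
    """Hypothetical helper: drop the API key and return bearer-token headers."""
    token = env.get("ANTHROPIC_AUTH_TOKEN")
    if not token:
        raise RuntimeError("ANTHROPIC_AUTH_TOKEN is not set")
    # When both variables are set, the API key is sent, so remove it here.
    env.pop("ANTHROPIC_API_KEY", None)
    return {
        "authorization": f"Bearer {token}",
        "anthropic-version": "2026-10-21",
        "content-type": "application/json",
    }
```

Call it before constructing the client. The change affects only the current process and any processes it starts, not the shell that launched it.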

Add a member to a workspace:

<CodeGroup>
  ```bash cURL
  curl -X POST "https://api.anthropic.com/v1/organizations/workspaces/wrkspc_01JwQvzr7rXLA5AGx3HKfFUJ/members" \
    -H "authorization: Bearer $ANTHROPIC_AUTH_TOKEN" \
    -H "anthropic-version: 2026-10-21" \
    -H "content-type: application/json" \
    -d '{
      "user_id": "user_01WxYzAbCdEfGhJkMnPqRsTu",
      "workspace_role": "workspace_developer"
    }'
  ```

  ```bash CLI
  ant organization:workspaces:members add \
    --workspace-id wrkspc_01JwQvzr7rXLA5AGx3HKfFUJ \
    --user-id user_01WxYzAbCdEfGhJkMnPqRsTu \
    --workspace-role workspace_developer
  ```

  ```python Python
  import anthropic

  client = anthropic.Anthropic()

  member = client.organization.workspaces.members.add(
      "wrkspc_01JwQvzr7rXLA5AGx3HKfFUJ",
      user_id="user_01WxYzAbCdEfGhJkMnPqRsTu",
      workspace_role="workspace_developer",
  )

  print(f"user_id: {member.user_id}")
  print(f"workspace_role: {member.workspace_role}")
  ```

  ```typescript TypeScript
  import Anthropic from "@anthropic-ai/sdk";

  const client = new Anthropic();

  const member = await client.organization.workspaces.members.add(
    "wrkspc_01JwQvzr7rXLA5AGx3HKfFUJ",
    {
      user_id: "user_01WxYzAbCdEfGhJkMnPqRsTu",
      workspace_role: "workspace_developer"
    }
  );

  console.log(`user_id: ${member.user_id}`);
  console.log(`workspace_role: ${member.workspace_role}`);
  ```

  ```csharp C#
  using Anthropic;
  using Anthropic.Models.Organization.Workspaces;

  AnthropicClient client = new();

  var member = await client.Organization.Workspaces.Members.Add(
      "wrkspc_01JwQvzr7rXLA5AGx3HKfFUJ",
      new()
      {
          UserID = "user_01WxYzAbCdEfGhJkMnPqRsTu",
          WorkspaceRole = NoBillingWorkspaceRole.WorkspaceDeveloper
      }
  );

  Console.WriteLine($"user_id: {member.UserID}");
  Console.WriteLine($"workspace_role: {member.WorkspaceRole.Raw()}");
  ```

  ```go Go
  client := anthropic.NewClient()

  member, err := client.Organization.Workspaces.Members.Add(
  	context.Background(),
  	"wrkspc_01JwQvzr7rXLA5AGx3HKfFUJ",
  	anthropic.OrganizationWorkspaceMemberAddParams{
  		UserID:        "user_01WxYzAbCdEfGhJkMnPqRsTu",
  		WorkspaceRole: anthropic.NoBillingWorkspaceRoleWorkspaceDeveloper,
  	},
  )
  if err != nil {
  	log.Fatal(err)
  }

  fmt.Printf("user_id: %s\n", member.UserID)
  fmt.Printf("workspace_role: %s\n", member.WorkspaceRole)
  ```

  ```java Java
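  import com.anthropic.client.AnthropicClient;
  import com.anthropic.client.okhttp.AnthropicOkHttpClient;
  import com.anthropic.models.organization.workspaces.NoBillingWorkspaceRole;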
  import com.anthropic.models.organization.workspaces.members.MemberAddParams;

  void main() {
      AnthropicClient client = AnthropicOkHttpClient.fromEnv();

      var params = MemberAddParams.builder()
          .userId("user_01WxYzAbCdEfGhJkMnPqRsTu")
          .workspaceRole(NoBillingWorkspaceRole.WORKSPACE_DEVELOPER)
          .build();
      var member = client.organization().workspaces().members()
          .add("wrkspc_01JwQvzr7rXLA5AGx3HKfFUJ", params);

      IO.println("user_id: " + member.userId());
      IO.println("workspace_role: " + member.workspaceRole().asString());
  }
  ```

  ```php PHP
  use Anthropic\Client;
  use Anthropic\Organization\Workspaces\NoBillingWorkspaceRole;
  // ...

  $client = new Client();

  $member = $client->organization->workspaces->members->add(
      workspaceID: 'wrkspc_01JwQvzr7rXLA5AGx3HKfFUJ',
      userID: 'user_01WxYzAbCdEfGhJkMnPqRsTu',
      workspaceRole: NoBillingWorkspaceRole::WORKSPACE_DEVELOPER,
  );

  echo "user_id: {$member->userID}\n";
  echo "workspace_role: {$member->workspaceRole}\n";
  ```

  ```ruby Ruby
  require "anthropic"

  client = Anthropic::Client.new

  workspace_id = "wrkspc_01JwQvzr7rXLA5AGx3HKfFUJ"
  member = client.organization.workspaces.members.add(
    workspace_id,
    user_id: "user_01WxYzAbCdEfGhJkMnPqRsTu",
    workspace_role: :workspace_developer
  )

  puts "user_id: #{member.user_id}"
  puts "workspace_role: #{member.workspace_role}"
  ```

  ```rust Rust
  use anthropic::{
      Client,
      types::organization::workspaces::{NoBillingWorkspaceRole, members::MemberAddParams},
  };

  #[tokio::main]
  async fn main() -> anthropic::Result<()> {
      let client = Client::from_env()?;

      let params = MemberAddParams::builder()
          .workspace_id("wrkspc_01JwQvzr7rXLA5AGx3HKfFUJ")
          .user_id("user_01WxYzAbCdEfGhJkMnPqRsTu")
          .workspace_role(NoBillingWorkspaceRole::WorkspaceDeveloper)
          .build();
      let member = client
          .organization()
          .workspaces()
          .members()
          .add(params)
          .await?;

      println!("user_id: {}", member.user_id);
      println!("workspace_role: {}", member.workspace_role);
      Ok(())
  }
  ```
</CodeGroup>

Update a member’s role:

<CodeGroup>
  ```bash cURL
  curl -X POST "https://api.anthropic.com/v1/organizations/workspaces/wrkspc_01JwQvzr7rXLA5AGx3HKfFUJ/members/user_01WxYzAbCdEfGhJkMnPqRsTu" \
    -H "authorization: Bearer $ANTHROPIC_AUTH_TOKEN" \
    -H "anthropic-version: 2026-10-21" \
    -H "content-type: application/json" \
    -d '{"workspace_role": "workspace_admin"}'
  ```

  ```bash CLI
  ant organization:workspaces:members update \
    --user-id user_01WxYzAbCdEfGhJkMnPqRsTu \
    --workspace-id wrkspc_01JwQvzr7rXLA5AGx3HKfFUJ \
    --workspace-role workspace_admin
  ```

  ```python Python
  import anthropic

  client = anthropic.Anthropic()

  member = client.organization.workspaces.members.update(
      "user_01WxYzAbCdEfGhJkMnPqRsTu",
      workspace_id="wrkspc_01JwQvzr7rXLA5AGx3HKfFUJ",
      workspace_role="workspace_admin",
  )

  print(f"user_id: {member.user_id}")
  print(f"workspace_role: {member.workspace_role}")
  ```

  ```typescript TypeScript
  import Anthropic from "@anthropic-ai/sdk";

  const client = new Anthropic();

  const member = await client.organization.workspaces.members.update(
    "user_01WxYzAbCdEfGhJkMnPqRsTu",
    {
      workspace_id: "wrkspc_01JwQvzr7rXLA5AGx3HKfFUJ",
      workspace_role: "workspace_admin"
    }
  );

  console.log(`user_id: ${member.user_id}`);
  console.log(`workspace_role: ${member.workspace_role}`);
  ```

  ```csharp C#
  using Anthropic;
  using Anthropic.Models.Organization.Workspaces;

  AnthropicClient client = new();

  var member = await client.Organization.Workspaces.Members.Update(
      "user_01WxYzAbCdEfGhJkMnPqRsTu",
      new()
      {
          WorkspaceID = "wrkspc_01JwQvzr7rXLA5AGx3HKfFUJ",
          WorkspaceRole = WorkspaceRole.WorkspaceAdmin
      }
  );

  Console.WriteLine($"user_id: {member.UserID}");
  Console.WriteLine($"workspace_role: {member.WorkspaceRole.Raw()}");
  ```

  ```go Go
  client := anthropic.NewClient()

  member, err := client.Organization.Workspaces.Members.Update(
  	context.Background(),
  	"user_01WxYzAbCdEfGhJkMnPqRsTu",
  	anthropic.OrganizationWorkspaceMemberUpdateParams{
  		WorkspaceID:   "wrkspc_01JwQvzr7rXLA5AGx3HKfFUJ",
  		WorkspaceRole: anthropic.WorkspaceRoleWorkspaceAdmin,
  	},
  )
  if err != nil {
  	log.Fatal(err)
  }

  fmt.Printf("user_id: %s\n", member.UserID)
  fmt.Printf("workspace_role: %s\n", member.WorkspaceRole)
  ```

  ```java Java
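  import com.anthropic.client.AnthropicClient;
  import com.anthropic.client.okhttp.AnthropicOkHttpClient;
  import com.anthropic.models.organization.workspaces.WorkspaceRole;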
  import com.anthropic.models.organization.workspaces.members.MemberUpdateParams;

  void main() {
      AnthropicClient client = AnthropicOkHttpClient.fromEnv();

      var params = MemberUpdateParams.builder()
          .workspaceId("wrkspc_01JwQvzr7rXLA5AGx3HKfFUJ")
          .workspaceRole(WorkspaceRole.WORKSPACE_ADMIN)
          .build();
      var member = client.organization().workspaces().members()
          .update("user_01WxYzAbCdEfGhJkMnPqRsTu", params);

      IO.println("user_id: " + member.userId());
      IO.println("workspace_role: " + member.workspaceRole().asString());
  }
  ```

  ```php PHP
  use Anthropic\Client;
  use Anthropic\Organization\Workspaces\WorkspaceRole;
  // ...

  $client = new Client();

  $member = $client->organization->workspaces->members->update(
      userID: 'user_01WxYzAbCdEfGhJkMnPqRsTu',
      workspaceID: 'wrkspc_01JwQvzr7rXLA5AGx3HKfFUJ',
      workspaceRole: WorkspaceRole::WORKSPACE_ADMIN,
  );

  echo "user_id: {$member->userID}\n";
  echo "workspace_role: {$member->workspaceRole}\n";
  ```

  ```ruby Ruby
  require "anthropic"

  client = Anthropic::Client.new

  user_id = "user_01WxYzAbCdEfGhJkMnPqRsTu"
  member = client.organization.workspaces.members.update(
    user_id,
    workspace_id: "wrkspc_01JwQvzr7rXLA5AGx3HKfFUJ",
    workspace_role: :workspace_admin
  )

  puts "user_id: #{member.user_id}"
  puts "workspace_role: #{member.workspace_role}"
  ```

  ```rust Rust
  use anthropic::{
      Client,
      types::organization::workspaces::{WorkspaceRole, members::MemberUpdateParams},
  };

  #[tokio::main]
  async fn main() -> anthropic::Result<()> {
      let client = Client::from_env()?;

      let params = MemberUpdateParams::builder()
          .workspace_id("wrkspc_01JwQvzr7rXLA5AGx3HKfFUJ")
          .user_id("user_01WxYzAbCdEfGhJkMnPqRsTu")
          .workspace_role(WorkspaceRole::WorkspaceAdmin)
          .build();
      let member = client
          .organization()
          .workspaces()
          .members()
          .update(params)
          .await?;

      println!("user_id: {}", member.user_id);
      println!("workspace_role: {}", member.workspace_role);
      Ok(())
  }
  ```
</CodeGroup>

Remove a member from a workspace:

<CodeGroup>
  ```bash cURL
  curl -X DELETE "https://api.anthropic.com/v1/organizations/workspaces/wrkspc_01JwQvzr7rXLA5AGx3HKfFUJ/members/user_01WxYzAbCdEfGhJkMnPqRsTu" \
    -H "authorization: Bearer $ANTHROPIC_AUTH_TOKEN" \
    -H "anthropic-version: 2026-10-21"
  ```

  ```bash CLI
  ant organization:workspaces:members remove \
    --user-id user_01WxYzAbCdEfGhJkMnPqRsTu \
    --workspace-id wrkspc_01JwQvzr7rXLA5AGx3HKfFUJ
  ```

  ```python Python
  import anthropic

  client = anthropic.Anthropic()

  removed_member = client.organization.workspaces.members.remove(
      "user_01WxYzAbCdEfGhJkMnPqRsTu",
      workspace_id="wrkspc_01JwQvzr7rXLA5AGx3HKfFUJ",
  )

  print(f"user_id: {removed_member.user_id}")
  ```

  ```typescript TypeScript
  import Anthropic from "@anthropic-ai/sdk";

  const client = new Anthropic();

  const removedMember = await client.organization.workspaces.members.remove(
    "user_01WxYzAbCdEfGhJkMnPqRsTu",
    { workspace_id: "wrkspc_01JwQvzr7rXLA5AGx3HKfFUJ" }
  );

  console.log(`user_id: ${removedMember.user_id}`);
  ```

  ```csharp C#
  using Anthropic;

  AnthropicClient client = new();

  var removedMember = await client.Organization.Workspaces.Members.Remove(
      "user_01WxYzAbCdEfGhJkMnPqRsTu",
      new() { WorkspaceID = "wrkspc_01JwQvzr7rXLA5AGx3HKfFUJ" }
  );

  Console.WriteLine($"user_id: {removedMember.UserID}");
  ```

  ```go Go
  package main

  import (
  	"context"
  	"fmt"
  	"log"

  	"github.com/anthropics/anthropic-sdk-go/v2"
  )

  func main() {
  	client := anthropic.NewClient()

  	removedMember, err := client.Organization.Workspaces.Members.Remove(
  		context.Background(),
  		"user_01WxYzAbCdEfGhJkMnPqRsTu",
  		anthropic.OrganizationWorkspaceMemberRemoveParams{
  			WorkspaceID: "wrkspc_01JwQvzr7rXLA5AGx3HKfFUJ",
  		},
  	)
  	if err != nil {
  		log.Fatal(err)
  	}

  	fmt.Printf("user_id: %s\n", removedMember.UserID)
  }
  ```

  ```java Java
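  import com.anthropic.client.AnthropicClient;
  import com.anthropic.client.okhttp.AnthropicOkHttpClient;
  import com.anthropic.models.organization.workspaces.members.MemberRemoveParams;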

  void main() {
      AnthropicClient client = AnthropicOkHttpClient.fromEnv();

      var params = MemberRemoveParams.builder()
          .workspaceId("wrkspc_01JwQvzr7rXLA5AGx3HKfFUJ")
          .build();
      var removedMember = client.organization().workspaces().members()
          .remove("user_01WxYzAbCdEfGhJkMnPqRsTu", params);

      IO.println("user_id: " + removedMember.userId());
  }
  ```

  ```php PHP
  use Anthropic\Client;

  $client = new Client();

  $removedMember = $client->organization->workspaces->members->remove(
      userID: 'user_01WxYzAbCdEfGhJkMnPqRsTu',
      workspaceID: 'wrkspc_01JwQvzr7rXLA5AGx3HKfFUJ',
  );

  echo "user_id: {$removedMember->userID}\n";
  ```

  ```ruby Ruby
  require "anthropic"

  client = Anthropic::Client.new

  user_id = "user_01WxYzAbCdEfGhJkMnPqRsTu"
  removed_member = client.organization.workspaces.members.remove(
    user_id,
    workspace_id: "wrkspc_01JwQvzr7rXLA5AGx3HKfFUJ"
  )

  puts "user_id: #{removed_member.user_id}"
  ```

  ```rust Rust
  let client = Client::from_env()?;

  let params = MemberRemoveParams::builder()
      .workspace_id("wrkspc_01JwQvzr7rXLA5AGx3HKfFUJ")
      .user_id("user_01WxYzAbCdEfGhJkMnPqRsTu")
      .build();
  let removed_member = client
      .organization()
      .workspaces()
      .members()
      .remove(params)
      .await?;

  println!("user_id: {}", removed_member.user_id);
  ```
</CodeGroup>

For complete parameter details, see the [Workspace Members API reference](https://platform.claude.com/docs/en/api/organization/workspaces/members/retrieve).

## API keys and resource scoping

Apart from organization-level requests, such as Admin API requests, every request runs in exactly one workspace and can access only the resources in that workspace. Which workspace a key’s requests run in depends on the key’s type and scope: see [Key types](https://platform.claude.com/docs/en/manage-claude/api-keys#key-types) on the Developer API keys page.

On Claude Models on Google Cloud (Anthropic managed) and Claude Platform on AWS, these key types don’t apply. The request names the workspace, as [Access on cloud platforms](https://platform.claude.com/docs/en/manage-claude/workspaces#access-on-cloud-platforms) describes.

Resources scoped to workspaces include:

* **Files** created through the [Files API](https://platform.claude.com/docs/en/build-with-claude/files)
* **Message Batches** created through the [Batch API](https://platform.claude.com/docs/en/build-with-claude/batch-processing)
* **Skills** created through the [Skills API](https://platform.claude.com/docs/en/build-with-claude/skills-guide)

[Prompt caches](https://platform.claude.com/docs/en/build-with-claude/prompt-caching) are also isolated by workspace on the Claude API and on [some cloud platforms](https://platform.claude.com/docs/en/build-with-claude/prompt-caching#cache-storage-and-sharing).
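
Because a resource ID is usable only from its own workspace, an application that works across several workspaces might store each ID together with the workspace that created it. The following is a minimal sketch of that bookkeeping. `ScopedResource`, `accessible_ids`, the resource IDs, and `wrkspc_other` are hypothetical names, not part of the API.

```python
from dataclasses import dataclass
from typing import List


@dataclass(frozen=True)
class ScopedResource:
    """Hypothetical record pairing a resource ID with the workspace that owns it."""

    resource_id: str
    workspace_id: str


def accessible_ids(resources: List[ScopedResource], workspace_id: str) -> List[str]:
    """Return the IDs that belong to workspace_id, in their stored order."""
    return [r.resource_id for r in resources if r.workspace_id == workspace_id]


# Placeholder IDs for illustration only
stored = [
    ScopedResource("example-file", "wrkspc_01JwQvzr7rXLA5AGx3HKfFUJ"),
    ScopedResource("example-batch", "wrkspc_other"),
]
print(accessible_ids(stored, "wrkspc_01JwQvzr7rXLA5AGx3HKfFUJ"))  # ['example-file']
```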

Some resources are managed differently:

* **[MCP tunnels](https://platform.claude.com/docs/en/agents-and-tools/mcp-tunnels/overview)** are managed with a `workspace:manage_tunnels` access token obtained through [Workload Identity Federation](https://platform.claude.com/docs/en/manage-claude/workload-identity-federation), not an API key.

  * Tunnels are created in a workspace. The Console **MCP tunnels** list and the MCP server picker for Claude Managed Agents show tunnels in the current workspace only.
  * The cap of 10 active tunnels applies organization-wide.
  * In the Claude Console, managing tunnels requires the admin organization role. Organization developers can view tunnels there but not change them.

* **Workspaces** themselves and **organization members** are managed at the organization level through the [Admin API](https://platform.claude.com/docs/en/manage-claude/admin-api). For the credentials it accepts, see [Using the Admin API](https://platform.claude.com/docs/en/manage-claude/workspaces#using-the-admin-api).

To find a workspace’s ID, use either of these:

* The **ID** column on the [Workspaces](https://platform.claude.com/settings/workspaces) page in the Claude Console. The page lists the default workspace too.
* [List Workspaces](https://platform.claude.com/docs/en/api/organization/workspaces/list) in the Admin API. It includes the default workspace only when you pass `include_default=true`.
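
The API lookup can be sketched with the standard library as follows. The sketch assumes that the list endpoint is `/v1/organizations/workspaces` and that a response page holds a `data` array of objects with `id` and `name` fields; check the List Workspaces reference for the exact shape. The helper names and the sample page are hypothetical.

```python
import urllib.parse
import urllib.request
from typing import Optional

# Assumption: the list endpoint is the workspaces collection path
WORKSPACES_URL = "https://api.anthropic.com/v1/organizations/workspaces"


def list_workspaces_request(token: str) -> urllib.request.Request:
    """Build (but don't send) a List Workspaces request that includes the default workspace."""
    query = urllib.parse.urlencode({"include_default": "true"})
    return urllib.request.Request(
        f"{WORKSPACES_URL}?{query}",
        headers={
            "authorization": f"Bearer {token}",
            "anthropic-version": "2026-10-21",
        },
    )


def find_workspace_id(page: dict, name: str) -> Optional[str]:
    """Return the ID of the first workspace on this page with the given name."""
    # Assumption: each page has a "data" array of objects with "id" and "name"
    for workspace in page["data"]:
        if workspace["name"] == name:
            return workspace["id"]
    return None


# Hypothetical response page
sample_page = {"data": [{"id": "wrkspc_01JwQvzr7rXLA5AGx3HKfFUJ", "name": "Default"}]}
print(find_workspace_id(sample_page, "Default"))  # wrkspc_01JwQvzr7rXLA5AGx3HKfFUJ
```

The lookup searches a single page, so repeat it for each page if your results are paginated.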

## Identify the workspace behind an API response

Claude API responses include an `anthropic-workspace-id` header alongside the `request-id` and `anthropic-organization-id` [response headers](https://platform.claude.com/docs/en/api/overview#response-headers). Its value is the `wrkspc_`-prefixed ID of the workspace that the request’s API key or access token resolved to, including when that workspace is the default workspace. For example, a successful response includes headers like these:

```http
HTTP/1.1 200 OK
request-id: req_018EeWyXxfu5pfWkrYcMdjWG
anthropic-organization-id: 0d0e7a3b-52f1-4c7e-9a51-3f6f2f7c1b9e
anthropic-workspace-id: wrkspc_01JwQvzr7rXLA5AGx3HKfFUJ
```

The header is absent when the credential doesn’t resolve to a workspace (for example, on Admin API requests) or when the request fails before authentication completes (for example, with a `401` error).
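
Code that logs the workspace for every response therefore needs to treat the header as optional. The following minimal sketch assumes the headers are available as a plain mapping; `workspace_id_from` is a hypothetical helper, not an SDK function.

```python
from typing import Mapping, Optional


def workspace_id_from(headers: Mapping[str, str]) -> Optional[str]:
    """Hypothetical helper: return the workspace ID, or None if the header is absent."""
    # HTTP header names are case-insensitive, so compare in lowercase
    for name, value in headers.items():
        if name.lower() == "anthropic-workspace-id":
            return value
    return None


print(workspace_id_from({"Anthropic-Workspace-Id": "wrkspc_01JwQvzr7rXLA5AGx3HKfFUJ"}))
# wrkspc_01JwQvzr7rXLA5AGx3HKfFUJ
print(workspace_id_from({"request-id": "req_018EeWyXxfu5pfWkrYcMdjWG"}))
# None
```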

The following examples send a Messages API request and read the workspace ID from the response headers. Set `ANTHROPIC_API_KEY` to a key scoped to a single workspace (see [Developer API key scope](https://platform.claude.com/docs/en/manage-claude/api-keys#scope)), not to an Admin API key:

<CodeGroup>
  ```bash cURL
  # -i prints the response headers, including anthropic-workspace-id, before the body
  curl -sS -i https://api.anthropic.com/v1/messages \
    -H "x-api-key: $ANTHROPIC_API_KEY" \
    -H "anthropic-version: 2026-10-21" \
    -H "content-type: application/json" \
    -d '{
      "model": "claude-opus-5-6",
      "max_tokens": 1024,
      "messages": [{"role": "user", "content": "Hello, Claude"}]
    }'
  ```

  ```bash CLI
  # --debug prints the HTTP response, including the Anthropic-Workspace-Id
  # header, to stderr
  ant --debug messages create \
    --model claude-opus-5-6 \
    --max-tokens 1024 \
    --message '{role: user, content: "Hello, Claude"}'
  ```

  ```python Python
  import anthropic

  client = anthropic.Anthropic()

  response = client.messages.with_raw_response.create(
      model="claude-opus-5-6",
      max_tokens=1024,
      messages=[{"role": "user", "content": "Hello, Claude"}],
  )
  workspace_id = response.headers.get("anthropic-workspace-id")
  print(f"Workspace ID: {workspace_id}")
  ```

  ```typescript TypeScript
  import Anthropic from "@anthropic-ai/sdk";

  const client = new Anthropic();

  const { response } = await client.messages
    .create({
      model: "claude-opus-5-6",
      max_tokens: 1024,
      messages: [{ role: "user", content: "Hello, Claude" }]
    })
    .withResponse();
  console.log("Workspace ID:", response.headers.get("anthropic-workspace-id"));
  ```

  ```csharp C#
  using Anthropic;
  using Anthropic.Models.Messages;

  AnthropicClient client = new();

  using var response = await client.WithRawResponse.Messages.Create(new()
  {
      Model = Model.ClaudeOpus5_6,
      MaxTokens = 1024,
      Messages = [new UserMessageParam { Content = "Hello, Claude" }]
  });
  var workspaceId = response.GetHeaderValues("anthropic-workspace-id").First();
  Console.WriteLine($"Workspace ID: {workspaceId}");
  ```

  ```go Go
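  package main

  import (
  	"context"
  	"fmt"
  	"log"
  	"net/http"

  	"github.com/anthropics/anthropic-sdk-go/v2"
  	"github.com/anthropics/anthropic-sdk-go/v2/option"
  )

  func main() {
  	client := anthropic.NewClient()

  	// WithResponseInto stores the raw HTTP response so its headers can be read
  	var response *http.Response
  	_, err := client.Messages.New(
  		context.Background(),
  		anthropic.MessageNewParams{
  			Model:     anthropic.ModelClaudeOpus5_6,
  			MaxTokens: 1024,
  			Messages: []anthropic.MessageParam{
  				anthropic.NewUserMessage(anthropic.NewTextBlock("Hello, Claude")),
  			},
  		},
  		option.WithResponseInto(&response),
  	)
  	if err != nil {
  		log.Fatal(err)
  	}

  	fmt.Println("Workspace ID:", response.Header.Get("anthropic-workspace-id"))
  }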
  ```

  ```java Java
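  import com.anthropic.client.AnthropicClient;
  import com.anthropic.client.okhttp.AnthropicOkHttpClient;
  import com.anthropic.core.http.HttpResponseFor;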
  import com.anthropic.models.messages.Message;
  import com.anthropic.models.messages.MessageCreateParams;
  import com.anthropic.models.messages.Model;

  void main() {
      AnthropicClient client = AnthropicOkHttpClient.fromEnv();

      HttpResponseFor<Message> response = client.messages().withRawResponse().create(
          MessageCreateParams.builder()
              .model(Model.CLAUDE_OPUS_5_6)
              .maxTokens(1024)
              .addUserMessage("Hello, Claude")
              .build()
      );

      String workspaceId = response.headers().values("anthropic-workspace-id").getFirst();
      IO.println("Workspace ID: " + workspaceId);
  }
  ```

  ```php PHP
  use Anthropic\Client;
  use Anthropic\Messages\Model;

  $client = new Client();

  $response = $client->messages->raw->create([
      'model' => Model::CLAUDE_OPUS_5_6,
      'maxTokens' => 1024,
      'messages' => [['role' => 'user', 'content' => 'Hello, Claude']],
  ]);
  echo 'Workspace ID: ' . $response->getHeaderLine('anthropic-workspace-id') . "\n";
  ```

  ```ruby Ruby
  require "anthropic"

  client = Anthropic::Client.new

  # Read response headers in per-request middleware, which receives the
  # raw HTTP response before the SDK parses it
  workspace_id = nil
  read_workspace_id = lambda do |request, call_next|
    response = call_next.call(request)
    # Keys in response.headers are lowercase
    workspace_id = response.headers["anthropic-workspace-id"]
    response
  end

  client.messages.create(
    model: Anthropic::Model::CLAUDE_OPUS_5_6,
    max_tokens: 1024,
    messages: [{ role: "user", content: "Hello, Claude" }],
    request_options: { middleware: [read_workspace_id] }
  )
  puts "Workspace ID: #{workspace_id}"
  ```

  ```rust Rust
  let client = Client::from_env()?;

  let question = MessageParam::user("Hello, Claude");
  let params = MessageCreateParams::builder()
      .model(Model::ClaudeOpus5_6)
      .max_tokens(1024)
      .messages([question])
      .build();
  let message = client.messages().create(params).await?;
  if let Some(workspace_id) = message.request_workspace_id() {
      println!("Workspace ID: {workspace_id}");
  }
  ```
</CodeGroup>

```text Output wrap
Workspace ID: wrkspc_01JwQvzr7rXLA5AGx3HKfFUJ
```

The same approach reads the header from other Claude API endpoints, including the [Claude Managed Agents](https://platform.claude.com/docs/en/managed-agents/overview) APIs. For example, read `anthropic-workspace-id` from the response that [creates a session](https://platform.claude.com/docs/en/managed-agents/sessions) to record which workspace the session belongs to.

With the workspace ID from a response, you can:

* Confirm which workspace’s usage, cost, and [rate limits](https://platform.claude.com/docs/en/api/rate-limits) the request counted toward
* Match it against the `workspace_id` field in [Usage and Cost Analytics API](https://platform.claude.com/docs/en/manage-claude/usage-cost-analytics-api) rows, which carry this same ID for the default workspace
* Match it against the `scope` field of Developer API keys in the [Admin API](https://platform.claude.com/docs/en/manage-claude/admin-api), which carries the ID of the workspace that a key is scoped to, including the default workspace
* Pass it to [Get Workspace](https://platform.claude.com/docs/en/api/organization/workspaces/retrieve) with an [Admin API key](https://platform.claude.com/docs/en/manage-claude/admin-api-keys) to check whether it’s your default workspace, which comes back with `"name": "Default"`
* Find the request’s resources, such as sessions, files, message batches, and skills: look up the workspace’s name on the [Workspaces](https://platform.claude.com/settings/workspaces) page in the Claude Console, then select it in the workspace picker on a page such as [Files](https://platform.claude.com/files)
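
The default workspace check from this list can be sketched as follows. The sketch assumes that Get Workspace is served at `/v1/organizations/workspaces/{workspace_id}` and that the Admin API key goes in the `x-api-key` header. The helper names and sample values are hypothetical.

```python
import urllib.parse
import urllib.request


def get_workspace_request(workspace_id: str, admin_key: str) -> urllib.request.Request:
    """Build (but don't send) a Get Workspace request for the ID from a response header."""
    # Assumptions: this path, and an Admin API key passed as x-api-key
    path = urllib.parse.quote(workspace_id, safe="")
    return urllib.request.Request(
        f"https://api.anthropic.com/v1/organizations/workspaces/{path}",
        headers={"x-api-key": admin_key, "anthropic-version": "2026-10-21"},
    )


def is_default_workspace(workspace: dict) -> bool:
    """Check a parsed Get Workspace response for the default workspace's name."""
    return workspace.get("name") == "Default"


# Hypothetical parsed responses
print(is_default_workspace({"name": "Default"}))  # True
print(is_default_workspace({"name": "Dev - Internal Tools"}))  # False
```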

## Workspace limits

You can set spend and rate limits for each workspace to cap its usage and keep one workspace from consuming capacity that other workspaces need.

### Setting workspace limits

Workspace limits can keep a workspace below your organization’s limits, but they can’t raise those limits:

* **Spend limits:** Cap monthly spending for a workspace. To set these, go to [Spend limits in the Claude Console](https://platform.claude.com/spending/spend-limits?workspace=default) (`platform.claude.com/spending/spend-limits`). Under **Workspace limits**, select the workspace from the dropdown menu. Then click **Set limit** or **Adjust limit** next to **Monthly spend limit**. If Anthropic bills your organization directly, you can also set up email alerts for when spending reaches an amount you choose: click **Add notification** or **Edit** next to **Email notifications**.
* **Rate limits:** Limit requests per minute, input tokens per minute, or output tokens per minute. To set these, go to [Rate limits in the Claude Console](https://platform.claude.com/spending/rate-limits?workspace=default), select the workspace from the **Workspace** dropdown menu, and click **Edit** next to a model.

Workspace limits follow these rules:

* If you don’t set a workspace limit, the workspace uses the organization’s limit.
* Organization-wide limits always apply, even if the workspace limits add up to more than the organization’s limit.
* Spend limits are not available for the default workspace on [Claude Models on Google Cloud (Anthropic managed)](https://platform.claude.com/docs/en/build-with-claude/claude-models-on-google-cloud/anthropic-managed#spend-limits) or [Claude Platform on AWS](https://platform.claude.com/docs/en/build-with-claude/claude-platform-on-aws#spend-limits).

A spend limit on the default workspace might not count or block some usage in that workspace. This includes usage from the Claude Console (such as the playground) and from Claude Managed Agents sessions. It also includes Claude Code or Claude Desktop usage when a member signs in with a Claude Console account and uses the default workspace. Your organization’s [spend limit](https://platform.claude.com/docs/en/api/rate-limits#setting-your-own-spend-limit) applies to all of this usage.

For detailed information on rate limits and how they work, see [Rate limits](https://platform.claude.com/docs/en/api/rate-limits). You can also read your current organization and workspace rate limits and set workspace rate limits programmatically with the [Rate Limits API](https://platform.claude.com/docs/en/manage-claude/rate-limits-api). If you set a workspace limit above the organization’s, the API stores it but enforces the lower of the two.
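
The way workspace and organization limits combine can be sketched as follows. This is a simplified model that uses plain counters, not the API’s enforcement logic. The function names and all numbers are hypothetical.

```python
from typing import Optional


def effective_limit(org_limit: int, workspace_limit: Optional[int] = None) -> int:
    """An unset limit falls back to the organization's; otherwise the lower one applies."""
    if workspace_limit is None:
        return org_limit
    return min(workspace_limit, org_limit)


def has_headroom(
    workspace_used: int,
    org_used: int,
    org_limit: int,
    workspace_limit: Optional[int] = None,
) -> bool:
    """Simplified model: both the workspace and the organization must be under their limits."""
    return (
        workspace_used < effective_limit(org_limit, workspace_limit)
        and org_used < org_limit
    )


# Hypothetical requests-per-minute values
print(effective_limit(1000))  # 1000
print(effective_limit(1000, 600))  # 600
print(effective_limit(1000, 1500))  # 1000

# The workspace is under its own limit, but the organization is already at its limit
print(has_headroom(300, 1000, 1000, 600))  # False
```

The last call shows why workspace limits that add up to more than the organization’s limit don’t reserve capacity: other workspaces can use up the shared limit first.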

## Usage and cost tracking

Track usage and costs by workspace using the [Usage and Cost Analytics API](https://platform.claude.com/docs/en/manage-claude/usage-cost-analytics-api):

<CodeGroup>
  ```bash cURL
  curl --globoff "https://api.anthropic.com/v1/organizations/analytics/usage?\
  starting_at=2026-09-01T00:00:00Z&\
  ending_at=2026-09-08T00:00:00Z&\
  workspace_ids[]=wrkspc_01JwQvzr7rXLA5AGx3HKfFUJ&\
  group_by[]=workspace_id&\
  time_bucket_width=1d" \
    -H "anthropic-version: 2026-10-21" \
    -H "anthropic-beta: analytics-usage-cost-2026-08-24" \
    -H "x-api-key: $ANTHROPIC_API_KEY"
  ```

  ```bash CLI
  ant beta:organization:analytics:usage list \
    --starting-at 2026-09-01T00:00:00Z \
    --ending-at 2026-09-08T00:00:00Z \
    --time-bucket-width 1d \
    --workspace-id wrkspc_01JwQvzr7rXLA5AGx3HKfFUJ \
    --group-by workspace_id
  ```

  ```python Python
  import anthropic

  client = anthropic.Anthropic()

  rows = client.beta.organization.analytics.usage.list(
      starting_at="2026-09-01T00:00:00Z",
      ending_at="2026-09-08T00:00:00Z",
      time_bucket_width="1d",
      workspace_ids=["wrkspc_01JwQvzr7rXLA5AGx3HKfFUJ"],
      group_by=["workspace_id"],
  )

  for row in rows:
      print(f"{row.starting_at} {row.group.workspace_id}: {row.usage.total_tokens}")
  ```

  ```typescript TypeScript
  import Anthropic from "@anthropic-ai/sdk";

  const client = new Anthropic();

  const rows = await client.beta.organization.analytics.usage.list({
    starting_at: "2026-09-01T00:00:00Z",
    ending_at: "2026-09-08T00:00:00Z",
    time_bucket_width: "1d",
    workspace_ids: ["wrkspc_01JwQvzr7rXLA5AGx3HKfFUJ"],
    group_by: ["workspace_id"]
  });

  for await (const row of rows) {
    console.log(`${row.starting_at} ${row.group.workspace_id}: ${row.usage.total_tokens}`);
  }
  ```

  ```csharp C#
  using Anthropic;
  using Anthropic.Models.Beta.Organization.Analytics;
  using Anthropic.Models.Beta.Organization.Analytics.Usage;

  AnthropicClient client = new();

  var page = await client.Beta.Organization.Analytics.Usage.List(
      new()
      {
          StartingAt = DateTimeOffset.Parse("2026-09-01T00:00:00Z"),
          EndingAt = DateTimeOffset.Parse("2026-09-08T00:00:00Z"),
          TimeBucketWidth = BetaAnalyticsTimeBucketWidth.Day,
          WorkspaceIds = ["wrkspc_01JwQvzr7rXLA5AGx3HKfFUJ"],
          GroupBy = [BetaAnalyticsUsageGroupBy.WorkspaceID],
      }
  );

  await foreach (var row in page.Paginate())
  {
      Console.WriteLine($"{row.StartingAt} {row.Group.WorkspaceID}: {row.Usage.TotalTokens}");
  }
  ```

  ```go Go
  package main

  import (
  	"context"
  	"fmt"
  	"log"
  	"time"

  	"github.com/anthropics/anthropic-sdk-go/v2"
  )

  func main() {
  	client := anthropic.NewClient()

  	rows := client.Beta.Organization.Analytics.Usage.ListAutoPaging(context.Background(), anthropic.BetaOrganizationAnalyticsUsageListParams{
  		StartingAt:      time.Date(2026, time.September, 1, 0, 0, 0, 0, time.UTC),
  		EndingAt:        anthropic.Time(time.Date(2026, time.September, 8, 0, 0, 0, 0, time.UTC)),
  		TimeBucketWidth: anthropic.BetaAnalyticsTimeBucketWidthDay,
  		WorkspaceIDs:    []string{"wrkspc_01JwQvzr7rXLA5AGx3HKfFUJ"},
  		GroupBy:         []anthropic.BetaAnalyticsUsageGroupBy{anthropic.BetaAnalyticsUsageGroupByWorkspaceID},
  	})

  	for rows.Next() {
  		row := rows.Current()
  		fmt.Printf("%s %s: %d\n", row.StartingAt.Format(time.RFC3339), row.Group.WorkspaceID, row.Usage.TotalTokens)
  	}
  	if err := rows.Err(); err != nil {
  		log.Fatal(err)
  	}
  }
  ```

  ```java Java
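  import com.anthropic.client.AnthropicClient;
  import com.anthropic.client.okhttp.AnthropicOkHttpClient;
  import com.anthropic.models.beta.organization.analytics.BetaAnalyticsTimeBucketWidth;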
  import com.anthropic.models.beta.organization.analytics.usage.BetaAnalyticsUsageGroupBy;
  import com.anthropic.models.beta.organization.analytics.usage.UsageListParams;
  import java.time.OffsetDateTime;

  void main() {
      AnthropicClient client = AnthropicOkHttpClient.fromEnv();

      var params = UsageListParams.builder()
          .startingAt(OffsetDateTime.parse("2026-09-01T00:00:00Z"))
          .endingAt(OffsetDateTime.parse("2026-09-08T00:00:00Z"))
          .timeBucketWidth(BetaAnalyticsTimeBucketWidth.DAY)
          .addWorkspaceId("wrkspc_01JwQvzr7rXLA5AGx3HKfFUJ")
          .addGroupBy(BetaAnalyticsUsageGroupBy.WORKSPACE_ID)
          .build();
      var rows = client.beta().organization().analytics().usage().list(params);

      for (var row : rows.autoPager()) {
          IO.println(row.startingAt() + " " + row.group().workspaceId().orElse(null) + ": " + row.usage().totalTokens());
      }
  }
  ```

  ```php PHP
  use Anthropic\Client;

  $client = new Client();

  $rows = $client->beta->organization->analytics->usage->list(
      startingAt: new \DateTimeImmutable('2026-09-01T00:00:00Z'),
      endingAt: new \DateTimeImmutable('2026-09-08T00:00:00Z'),
      timeBucketWidth: '1d',
      workspaceIDs: ['wrkspc_01JwQvzr7rXLA5AGx3HKfFUJ'],
      groupBy: ['workspace_id'],
  );

  foreach ($rows->pagingEachItem() as $row) {
      $startingAt = $row->startingAt->format(\DateTimeInterface::ATOM);
      echo "{$startingAt} {$row->group->workspaceID}: {$row->usage->totalTokens}\n";
  }
  ```

  ```ruby Ruby
  require "anthropic"

  client = Anthropic::Client.new

  page = client.beta.organization.analytics.usage.list(
    starting_at: Time.utc(2026, 9, 1),
    ending_at: Time.utc(2026, 9, 8),
    time_bucket_width: :"1d",
    workspace_ids: ["wrkspc_01JwQvzr7rXLA5AGx3HKfFUJ"],
    group_by: [:workspace_id]
  )

  page.auto_paging_each do |row|
    puts "#{row.starting_at} #{row.group.workspace_id}: #{row.usage.total_tokens}"
  end
  ```

  ```rust Rust
  use anthropic::{
      Client, Timestamp,
      types::beta::organization::analytics::{
          BetaAnalyticsTimeBucketWidth,
          usage::{BetaAnalyticsUsageGroupBy, UsageListParams},
      },
  };

  #[tokio::main]
  async fn main() -> anthropic::Result<()> {
      let client = Client::from_env()?;

      let params = UsageListParams::builder()
          .starting_at(Timestamp::try_from("2026-09-01T00:00:00Z")?)
          .ending_at(Timestamp::try_from("2026-09-08T00:00:00Z")?)
          .time_bucket_width(BetaAnalyticsTimeBucketWidth::Day)
          .workspace_ids(["wrkspc_01JwQvzr7rXLA5AGx3HKfFUJ"])
          .group_by([BetaAnalyticsUsageGroupBy::WorkspaceId])
          .build();
      let mut rows = client
          .beta()
          .organization()
          .analytics()
          .usage()
          .list(params)
          .auto_pager();

      while let Some(row) = rows.try_next().await? {
          println!(
              "{} {}: {}",
              row.starting_at,
              row.group.workspace_id.as_deref().unwrap_or("none"),
              row.usage.total_tokens
          );
      }
      Ok(())
  }
  ```
</CodeGroup>

Usage and costs in the default workspace are reported under the default workspace’s own ID.
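
With daily buckets grouped by `workspace_id`, you get rows per day, so a total for the whole period means summing them. The following minimal sketch assumes the rows are parsed into dictionaries with the `group.workspace_id` and `usage.total_tokens` fields used in the SDK examples. `tokens_by_workspace`, the `wrkspc_a` and `wrkspc_b` IDs, and the token counts are hypothetical.

```python
from collections import defaultdict
from typing import Dict, Iterable


def tokens_by_workspace(rows: Iterable[dict]) -> Dict[str, int]:
    """Sum total_tokens across time buckets for each workspace ID."""
    totals: Dict[str, int] = defaultdict(int)
    for row in rows:
        # Assumption: rows mirror the group and usage fields of the SDK row objects
        totals[row["group"]["workspace_id"]] += row["usage"]["total_tokens"]
    return dict(totals)


# Hypothetical rows: two daily buckets for wrkspc_a, one for wrkspc_b
sample_rows = [
    {"group": {"workspace_id": "wrkspc_a"}, "usage": {"total_tokens": 1200}},
    {"group": {"workspace_id": "wrkspc_b"}, "usage": {"total_tokens": 300}},
    {"group": {"workspace_id": "wrkspc_a"}, "usage": {"total_tokens": 800}},
]
print(tokens_by_workspace(sample_rows))  # {'wrkspc_a': 2000, 'wrkspc_b': 300}
```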

## Common use cases

### Environment separation

Create separate workspaces for development, staging, and production:

| Workspace | Purpose |
| ----- | ----- |
| Development | Testing and experimentation with lower rate limits |
| Staging | Pre-production testing with production-like limits |
| Production | Live traffic with full rate limits and monitoring |
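
One way to wire this up is to create a key scoped to each workspace and select the key by environment at startup. The following is a minimal sketch; the environment variable names and the `api_key_for` helper are hypothetical.

```python
import os
from typing import Mapping

# Hypothetical variable names, each holding a key scoped to one workspace
KEY_VARIABLES = {
    "development": "CLAUDE_KEY_DEVELOPMENT",
    "staging": "CLAUDE_KEY_STAGING",
    "production": "CLAUDE_KEY_PRODUCTION",
}


def api_key_for(environment: str, variables: Mapping[str, str] = os.environ) -> str:
    """Return the key for an environment, raising an error instead of falling back."""
    if environment not in KEY_VARIABLES:
        raise ValueError(f"Unknown environment: {environment}")
    name = KEY_VARIABLES[environment]
    if name not in variables:
        raise RuntimeError(f"{name} is not set")
    return variables[name]


print(api_key_for("staging", {"CLAUDE_KEY_STAGING": "placeholder"}))  # placeholder
```

Raising an error when a key is missing keeps development traffic from silently running in the production workspace.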

### Team or department isolation

Assign workspaces to different teams for cost allocation and access control:

* **Engineering team** with developer access
* **Data science team** with its own API keys
* **Support team** with limited access for customer tools

These examples rely on [workspace roles](https://platform.claude.com/docs/en/manage-claude/workspaces#workspace-roles-and-permissions) and API keys, which work differently on Claude Models on Google Cloud (Anthropic managed) and Claude Platform on AWS. Before you plan your workspaces, read [Access on cloud platforms](https://platform.claude.com/docs/en/manage-claude/workspaces#access-on-cloud-platforms).

### Project-based organization

Create workspaces for specific projects or products to track usage and costs separately.

## Best practices

<Steps>
  <Step title="Plan your workspace structure">
    Consider how you’ll organize workspaces before creating them. Think about billing, access control, and usage tracking needs.
  </Step>

  <Step title="Use meaningful names">
    Name workspaces clearly to indicate their purpose (for example, “Production - Customer Chatbot” or “Dev - Internal Tools”).
  </Step>

  <Step title="Set appropriate limits">
    Configure spend limits to prevent unexpected costs, and rate limits to share capacity fairly across workspaces.
  </Step>

  <Step title="Audit access regularly">
    Review workspace membership periodically and remove users who no longer need access.
  </Step>

  <Step title="Monitor usage">
    Use the [Usage and Cost Analytics API](https://platform.claude.com/docs/en/manage-claude/usage-cost-analytics-api) to track workspace-level consumption.
  </Step>
</Steps>
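
The access audit step can be sketched as a comparison between a workspace’s members and your own list of approved users. The sketch skips organization admins and billing members, because they can’t be removed from a workspace while they hold those roles. It assumes you already have each member’s organization role; the helper name, user IDs, and the role strings other than `billing` are hypothetical.

```python
from typing import Dict, List, Set

# Assumption: "admin" is the role string for organization admins
AUTOMATIC_ACCESS_ROLES = {"admin", "billing"}


def members_to_review(org_roles: Dict[str, str], approved: Set[str]) -> List[str]:
    """Return removable members who aren't approved, sorted by user ID.

    org_roles maps each workspace member's user ID to their organization role.
    """
    return sorted(
        user_id
        for user_id, role in org_roles.items()
        if user_id not in approved and role not in AUTOMATIC_ACCESS_ROLES
    )


# Hypothetical members
members = {"user_a": "developer", "user_b": "user", "user_c": "admin"}
print(members_to_review(members, approved={"user_a"}))  # ['user_b']
```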

## FAQ

<AccordionGroup>
  <Accordion title="What’s the default workspace?">
    Every organization has a default workspace that cannot be renamed, archived, or deleted. For how it differs from other workspaces, see [How workspaces work](https://platform.claude.com/docs/en/manage-claude/workspaces#how-workspaces-work).
  </Accordion>

  <Accordion title="What’s the Claude Code workspace?">
    Anthropic creates the Claude Code workspace automatically the first time a member of your organization signs in to Claude Code with their Console account. It isolates Claude Code’s API keys, usage, and rate limits from your other workloads. See [Claude Code workspace](https://platform.claude.com/docs/en/manage-claude/workspaces#claude-code-workspace) for details.
  </Accordion>

  <Accordion title="Are there limits on workspaces?">
    Yes. Each organization can have up to 1,000 workspaces by default, and archived workspaces and the default workspace don’t count toward this limit. If you need more, contact your account team.
  </Accordion>

  <Accordion title="How do organization roles affect workspace access?">
    Organization admins automatically get the Workspace Admin role in all workspaces. Organization billing members automatically get the Workspace Billing role. Organization users and developers must be manually added to each workspace.
  </Accordion>

  <Accordion title="Which roles can be assigned in workspaces?">
    Organization users and developers can be assigned Workspace Admin, Workspace Developer, Workspace Limited Developer, or Workspace User roles. The Workspace Billing role cannot be manually assigned; it’s inherited from having the organization `billing` role.
  </Accordion>

  <Accordion title="Can organization admin or billing members’ workspace roles be changed?">
    Not while they hold those organization roles, with one exception: billing members can be upgraded to the Workspace Admin role. Organization admins and billing members also cannot be removed from workspaces while they hold those roles. To change their workspace access in any other way, change their organization role first.
  </Accordion>

  <Accordion title="What happens to workspace access when organization roles change?">
    If an organization admin or billing member is demoted to user or developer, they lose access to all workspaces except those where they were manually assigned a role. Members who are promoted to the admin or billing role automatically gain access to all workspaces.
  </Accordion>

  <Accordion title="What happens to API keys when a user is removed from a workspace?">
    Behavior depends on the [key type](https://platform.claude.com/docs/en/manage-claude/api-keys#key-types).

    A personal or service account key stops working in a workspace shortly after its user or service account is removed from it. A service account key keeps working even if the user who created it is removed. Workspace keys (legacy keys without an owner) continue to work. In the [Claude Code workspace](https://platform.claude.com/docs/en/manage-claude/workspaces#claude-code-workspace), each key is bound to the member who created it and stops working when that member is removed.

    Personal keys are archived when their user is removed from the organization. If the user is re-invited, they need to create new keys; archived keys are not restored.
  </Accordion>
</AccordionGroup>
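
The role rules in these answers can be summarized as one function of a member’s organization role and any manually assigned workspace role. This is a sketch for workspaces other than the default workspace, not the platform’s implementation. The function name is hypothetical, and the role strings other than `billing` and `workspace_admin` are assumptions.

```python
from typing import Optional


def workspace_role(org_role: str, assigned_role: Optional[str] = None) -> Optional[str]:
    """Hypothetical model: return the member's workspace role, or None for no access."""
    # Assumption: "admin" and "workspace_billing" are the role strings
    if org_role == "admin":
        return "workspace_admin"
    if org_role == "billing":
        # Billing members can be upgraded to Workspace Admin, but not changed otherwise
        if assigned_role == "workspace_admin":
            return "workspace_admin"
        return "workspace_billing"
    # Users and developers have access only where a role was manually assigned
    return assigned_role


print(workspace_role("billing"))  # workspace_billing
print(workspace_role("billing", "workspace_admin"))  # workspace_admin
print(workspace_role("developer"))  # None
```

In this model, demoting an admin or billing member leaves only the manually assigned role, so they lose access wherever no role was assigned.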

## See also

* [Admin API](https://platform.claude.com/docs/en/manage-claude/admin-api)
* [Admin API reference](https://platform.claude.com/docs/en/api/organization)
* [Rate limits](https://platform.claude.com/docs/en/api/rate-limits)
* [Usage and Cost Analytics API](https://platform.claude.com/docs/en/manage-claude/usage-cost-analytics-api) and the legacy [Usage and Cost API](https://platform.claude.com/docs/en/manage-claude/usage-cost-api)
