---
title: Linked cloud accounts
url: https://platform.claude.com/docs/en/manage-claude/linked-cloud-accounts
description: Link an AWS account, Google Cloud project, or Azure subscription to your Anthropic organization, so that the programs you're approved for can apply where you use Claude.
---

A linked cloud account is an AWS account, Google Cloud project, or Azure subscription that you’ve proved you administer, so that your organization’s programs can apply there. For example, your security team might be approved for the [Cyber Verification Program](https://support.claude.com/en/articles/14604842), one of the programs that give approved organizations more access. If the team calls Claude from an AWS account that isn’t linked, Anthropic can’t tell that the account is yours.

## When to use linked cloud accounts

Use linked cloud accounts when you:

* Use Claude through AWS, Google Cloud, or Microsoft Azure, and want an Anthropic program to apply there
* Start using Claude in another account, project, or subscription that needs the same programs
* Send [user profile](https://platform.claude.com/docs/en/manage-claude/user-profiles) IDs from Claude Models on Google Cloud (Google managed) or Amazon Bedrock

Two cases use a different linking process:

* If your own customers use Claude through your product on Claude in Microsoft Foundry, don’t link the Azure subscription yourself. Your Anthropic account team links your Foundry organization instead. For what to send them, see [If you use Microsoft Foundry](https://platform.claude.com/docs/en/manage-claude/user-profiles/platforms#microsoft-foundry) in Use user profiles on a cloud platform.
* To get Enterprise Frontier Safeguards (EFS) or zero data retention (ZDR) on Amazon Bedrock, start the link from AWS. For EFS, follow [Enterprise Frontier Safeguards on Amazon Bedrock](https://platform.claude.com/docs/en/manage-claude/enterprise-frontier-safeguards/setup-amazon-bedrock). For ZDR for your end customers, follow [Set up ZDR for your end customers](https://platform.claude.com/docs/en/manage-claude/user-profiles/offer-zero-data-retention?cloud=aws_bedrock#set-up-zdr). For ZDR for your company’s own use, ask your account team how to start.
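
The choice of linking process can be sketched as a small decision function. This is a minimal sketch, not an Anthropic API: the `Route` enum, `choose_route`, and the platform and goal strings are hypothetical names, and only the rules come from the cases above.

```python
from enum import Enum
from typing import Optional


class Route(Enum):
    """Hypothetical labels for how a link gets started."""

    SELF = "Link the account yourself"
    TEAM_LINKS_FOUNDRY = "Your account team links your Foundry organization"
    FROM_AWS = "Start the link from AWS"
    ASK_TEAM = "Ask your account team how to start"


def choose_route(
    platform: str,
    serves_customers: bool = False,
    goal: Optional[str] = None,
) -> Route:
    """Pick a route. The platform and goal strings are hypothetical labels."""
    # Your customers use Claude through your product on Foundry.
    if platform == "microsoft_foundry" and serves_customers:
        return Route.TEAM_LINKS_FOUNDRY

    if platform == "amazon_bedrock":
        # EFS and ZDR for end customers each have a guide that starts from AWS.
        if goal in ("efs", "zdr_end_customers"):
            return Route.FROM_AWS
        # For ZDR for your own use, the account team tells you how to start.
        if goal == "zdr_own_use":
            return Route.ASK_TEAM

    # Assumption: every other case uses the standard setup.
    return Route.SELF


print(choose_route("amazon_bedrock", goal="efs").value)  # Start the link from AWS
```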

## How linked cloud accounts work

You enter the account’s ID in the Verification Portal, where organizations request Anthropic’s programs. An admin of the account runs a short setup in your cloud, and the portal checks the result. Only someone who administers the account can run the setup, so the link shows Anthropic that the account is yours.
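
A quick format check can catch a mistyped ID before you enter it. The following is a minimal sketch for the IDs that the portal asks for: the AWS account ID, the Google Cloud project ID (not the project number), or the Azure subscription ID and directory (tenant) ID. The cloud keys and `looks_like_account_id` are hypothetical names, and the portal’s own validation might differ.

```python
import re

# The portal asks for these ID types. The keys are hypothetical.
ID_PATTERNS = {
    # AWS account IDs are 12 digits.
    "aws": re.compile(r"[0-9]{12}"),
    # Google Cloud project IDs are 6 to 30 lowercase letters, digits, or
    # hyphens. They start with a letter and don't end with a hyphen.
    "gcp": re.compile(r"[a-z][a-z0-9-]{4,28}[a-z0-9]"),
    # Azure subscription IDs and directory (tenant) IDs are GUIDs in
    # 8-4-4-4-12 hexadecimal form. Check each of the two.
    "azure": re.compile(
        r"[0-9a-f]{8}(-[0-9a-f]{4}){3}-[0-9a-f]{12}", re.IGNORECASE
    ),
}


def looks_like_account_id(cloud: str, value: str) -> bool:
    """Return True if value has the usual shape of an ID for this cloud."""
    return ID_PATTERNS[cloud].fullmatch(value.strip()) is not None


print(looks_like_account_id("aws", "123456789012"))  # True
print(looks_like_account_id("gcp", "My Project"))  # False
```

A matching format proves nothing about who owns the account, which is why an admin still has to run the setup.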

A link isn’t an approval. Your organization still needs approval for each program, and some programs have access levels that you turn on for each account. Programs that you’re already approved for can apply once an account is linked, so link only the accounts that should have them.
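
One way to think about these conditions is as separate checks that must all pass. This sketch is only a mental model, not how Anthropic evaluates access: `CloudAccount`, `program_can_apply`, and the program labels are hypothetical, and it assumes the platform offers the program.

```python
from dataclasses import dataclass, field
from typing import Set


@dataclass
class CloudAccount:
    """Hypothetical record of one account, project, or subscription."""

    linked: bool = False
    # Programs whose access level you turned on for this account.
    access_on: Set[str] = field(default_factory=set)


def program_can_apply(
    program: str,
    approved: Set[str],
    has_access_levels: Set[str],
    account: CloudAccount,
) -> bool:
    """Assumption: the platform offers the program."""
    if not account.linked:
        return False  # Anthropic can't tell that the account is yours.
    if program not in approved:
        return False  # A link isn't an approval.
    if program in has_access_levels:
        return program in account.access_on  # Turned on for each account.
    return True  # An approved program can apply once the account is linked.


account = CloudAccount(linked=True)
print(program_can_apply("cyber", {"cyber"}, {"cyber"}, account))  # False
account.access_on.add("cyber")
print(program_can_apply("cyber", {"cyber"}, {"cyber"}, account))  # True
```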

<CardGroup cols={1}>
  <Card title="Link a cloud account" icon="rocket" href="https://platform.claude.com/docs/en/manage-claude/linked-cloud-accounts/setup">
    Complete the setup so that your account shows as Linked in the Verification Portal
  </Card>
</CardGroup>

## Turn on program access for a linked account

The Cyber Verification Program has access levels that you turn on for each linked AWS account or Google Cloud project. Once your organization is approved, turn them on under **Access on linked accounts** on the program’s page in the portal. The portal can ask for billing details first, and a change can take some time to reach the account.

For what each platform needs, see [What to do after you’re approved](https://support.claude.com/en/articles/14604842-cyber-verification-program#h_f043681e51) in the Claude Help Center. If you use EFS, read [Use the Cyber Verification Program with Enterprise Frontier Safeguards](https://platform.claude.com/docs/en/manage-claude/enterprise-frontier-safeguards/cyber-verification-program) first, because some platforms need different steps.

## Refresh a linked account

If you set up Claude Models on Google Cloud (Anthropic managed) or Claude Platform on AWS after you link the account, refresh the account. A refresh verifies the account again and links its new Claude Platform organization to yours.

You can’t undo that link yourself, so first [check for reasons to wait](https://platform.claude.com/docs/en/manage-claude/linked-cloud-accounts/setup#check-first), as you would before you link an account.

To refresh, open the account on the portal’s **Linked accounts** page and click **Refresh**. The button appears only for an AWS account or Google Cloud project that you linked with the steps in [Link a cloud account](https://platform.claude.com/docs/en/manage-claude/linked-cloud-accounts/setup).
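
The refresh rules can be summarized as a short check. This is a sketch for planning, assuming you track these facts yourself. The function, its parameters, the cloud keys, and the returned strings are hypothetical and don’t call the portal.

```python
def refresh_advice(
    cloud: str,
    linked_with_setup_steps: bool,
    new_platform_since_link: bool,
    reason_to_wait: bool,
) -> str:
    """Hypothetical helper. You supply every input yourself."""
    # Only AWS accounts and Google Cloud projects linked with the setup
    # steps have the Refresh button.
    if cloud not in ("aws", "gcp") or not linked_with_setup_steps:
        return "no button"
    # Assumption: the reason to refresh is a platform set up after linking.
    if not new_platform_since_link:
        return "not needed"
    # You can't undo the new link yourself, so hold off if a reason applies.
    if reason_to_wait:
        return "wait"
    return "refresh"


print(refresh_advice("aws", True, True, False))  # refresh
print(refresh_advice("azure", True, True, False))  # no button
```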

## Considerations

Before you link a cloud account, plan for the following:

* **Data retention:** Contact your Anthropic account team first if the account already has ZDR or a data retention exemption, or if you offer end customers ZDR. Setup starts with a step to [check for reasons to wait](https://platform.claude.com/docs/en/manage-claude/linked-cloud-accounts/setup#check-first).
* **Unlinking:** Only Anthropic can unlink an account or move it to another organization, as [Remove access or unlink the account](https://platform.claude.com/docs/en/manage-claude/linked-cloud-accounts/setup#remove-access) explains.
* **Program availability:** A link can’t make a program work on a platform that doesn’t offer it. The Claude Help Center lists the [platforms that offer the Cyber Verification Program](https://support.claude.com/en/articles/14604842-cyber-verification-program#h_fd157f3bb1).
* **Access to your cloud:** When you [grant verification access](https://platform.claude.com/docs/en/manage-claude/linked-cloud-accounts/setup#grant-verification-access), Anthropic gets read access that differs by cloud. You can remove it later.
* **Limits:** An account can be linked to only one organization at a time. By default, you can link 10 accounts on each cloud, and organizations that are linked together in the portal share that limit. Once you reach the limit, the portal says [“Account limit reached”](https://platform.claude.com/docs/en/manage-claude/linked-cloud-accounts/troubleshooting#account-limit-reached).
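
The shared limit is easy to miscount, so the following sketch shows one way to work out how many links are left on a cloud. It assumes the default limit of 10 and a list of links that you keep yourself. The function, cloud keys, account IDs, and organization names are hypothetical.

```python
from typing import Dict, Set, Tuple

DEFAULT_LIMIT = 10  # Default number of linked accounts on each cloud.

# Hypothetical record: (cloud, account ID) -> organization. A dict key has one
# value, which matches one organization for each account at a time.
Links = Dict[Tuple[str, str], str]


def links_left(
    links: Links, group: Set[str], cloud: str, limit: int = DEFAULT_LIMIT
) -> int:
    """Count the links left on one cloud for organizations linked together."""
    used = sum(
        1
        for (link_cloud, _account_id), org in links.items()
        if link_cloud == cloud and org in group
    )
    return max(limit - used, 0)


# Hypothetical data: two organizations that are linked together in the portal.
links: Links = {("aws", f"a-{i}"): "org-a" for i in range(6)}
links.update({("aws", f"b-{i}"): "org-b" for i in range(4)})
links[("gcp", "b-project")] = "org-b"

group = {"org-a", "org-b"}
print(links_left(links, group, "aws"))  # 0
print(links_left(links, group, "gcp"))  # 9
```

In this example, neither organization has 10 AWS links of its own, but together they’ve used the shared AWS limit. The Google Cloud count is separate.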

## Availability

A link covers these platforms in the account:

| What you link | Platforms that the link covers |
| ----- | ----- |
| AWS account | Amazon Bedrock and Claude Platform on AWS |
| Google Cloud project | Claude Models on Google Cloud (Anthropic managed) and Claude Models on Google Cloud (Google managed) |
| Azure subscription | Claude in Microsoft Foundry |
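
To work backward from the platform you use to the thing you link, you can invert this table. The names in this sketch come from the table, while `COVERAGE` and `what_to_link` are hypothetical names for illustration.

```python
# The availability table as data. COVERAGE is a hypothetical name.
COVERAGE = {
    "AWS account": ["Amazon Bedrock", "Claude Platform on AWS"],
    "Google Cloud project": [
        "Claude Models on Google Cloud (Anthropic managed)",
        "Claude Models on Google Cloud (Google managed)",
    ],
    "Azure subscription": ["Claude in Microsoft Foundry"],
}


def what_to_link(platforms):
    """Hypothetical helper: return the sorted link types for these platforms."""
    link_for = {p: link for link, ps in COVERAGE.items() for p in ps}
    # A set removes repeats, because one link can cover two platforms.
    return sorted({link_for[p] for p in platforms})


print(what_to_link(["Amazon Bedrock", "Claude Platform on AWS"]))  # ['AWS account']
```

The result is the type of link. If you use the same platform in several accounts, link each account that needs the programs.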

## More on linked cloud accounts

<CardGroup cols={2}>
  <Card title="Link a cloud account" icon="settings" href="https://platform.claude.com/docs/en/manage-claude/linked-cloud-accounts/setup">
    Identify the account, grant verification access, and verify
  </Card>

  <Card title="Linked cloud accounts troubleshooting" icon="wrench" href="https://platform.claude.com/docs/en/manage-claude/linked-cloud-accounts/troubleshooting">
    Match what you see in the portal to its fix
  </Card>
</CardGroup>