---
title: Plugins API
url: https://platform.claude.com/docs/en/manage-claude/plugins-api
description: "Inventory and manage the plugins in your Claude Enterprise organization: upload plugins and versions, choose the version members are served, control who can use each plugin, download plugin files for review, and validate a marketplace before you connect it."
---

The Plugins API lets you do the following:

* Inventory the plugins in your Claude Enterprise organization
* Publish plugins and new versions from your own pipelines
* Choose which version members are served
* Control who can use each plugin
* Download plugin files for review
* Check a Git marketplace before you connect it

For plugin *usage* reporting (which plugins and skills members use, and how often), see [Analytics APIs](https://platform.claude.com/docs/en/manage-claude/analytics-api).

<Check>
  **Enterprise Admin API key required**

  These endpoints require an Enterprise Admin API key. `GET` endpoints accept the `read:plugins` scope, and `POST` and `DELETE` endpoints accept the `write:plugins` scope. Some endpoints also accept other scopes: see [Scopes](https://platform.claude.com/docs/en/manage-claude/plugins-api#scopes).
</Check>

The Plugins API is available to Claude Enterprise organizations only. It is not available to Claude Platform (Claude Console) organizations or to organizations with HIPAA readiness enabled.

## Endpoints

The API exposes 18 endpoints across five resources:

| Resource | Endpoints |
| ----- | ----- |
| **Plugins:** list the plugins in the organization, upload a new one, look one up, choose the version members are served (roll back or promote), delete one | `GET /v1/organizations/plugins`<br />`POST /v1/organizations/plugins`<br />`GET /v1/organizations/plugins/{plugin_id}`<br />`POST /v1/organizations/plugins/{plugin_id}`<br />`DELETE /v1/organizations/plugins/{plugin_id}` |
| **Plugin versions:** list a plugin’s version history, upload a new version, look one up, download a version’s files | `GET /v1/organizations/plugins/{plugin_id}/versions`<br />`POST /v1/organizations/plugins/{plugin_id}/versions`<br />`GET /v1/organizations/plugins/{plugin_id}/versions/{version}`<br />`GET /v1/organizations/plugins/{plugin_id}/versions/{version}/content` |
| **Installation settings:** read who can use an organization-owned plugin, set it for the whole organization or for one group, remove either setting | `GET /v1/organizations/plugins/{plugin_id}/installation_settings`<br />`POST /v1/organizations/plugins/{plugin_id}/installation_settings/{target}`<br />`DELETE /v1/organizations/plugins/{plugin_id}/installation_settings/{target}` |
| **Shares:** read who a member has shared their own plugin with (read-only) | `GET /v1/organizations/plugins/{plugin_id}/shares` |
| **Plugin marketplaces:** find a marketplace’s ID, look one up, set the default installation setting for its plugins, check marketplace content before connecting it | `GET /v1/organizations/plugin_marketplaces`<br />`GET /v1/organizations/plugin_marketplaces/{marketplace_id}`<br />`POST /v1/organizations/plugin_marketplaces/{marketplace_id}`<br />`POST /v1/organizations/plugin_marketplaces/validate_repository`<br />`POST /v1/organizations/plugin_marketplaces/validate_archive` |

Plugins that Anthropic publishes are not inventoried; their usage is reported by the [Analytics APIs](https://platform.claude.com/docs/en/manage-claude/analytics-api). Marketplaces are created, connected to repositories, and deleted in claude.ai, not through this API.

Members and administrators can add plugins in claude.ai, so the inventory might list plugins that none of your pipelines created.

## Prerequisites

* Your organization must be on a Claude Enterprise plan.
* Your primary owner creates an Enterprise Admin API key on the [API settings](https://claude.ai/admin-settings/api-access) page in claude.ai (**API** under **Organization settings**). See [Create a key for a Claude Enterprise organization](https://platform.claude.com/docs/en/manage-claude/admin-api-keys#create-a-key-for-a-claude-enterprise-organization). The key needs the `read:plugins` scope, the `write:plugins` scope, or both. Two other scopes also allow reads: see [Scopes](https://platform.claude.com/docs/en/manage-claude/plugins-api#scopes).
* Without the SDK or the CLI, a request carries the `x-api-key` and `anthropic-version: 2026-10-21` headers. A request with a JSON body also carries `content-type: application/json`. For the `anthropic-version` header’s values, see [API versions](https://platform.claude.com/docs/en/api/versioning).
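
A minimal sketch of these headers using only the Python standard library. `build_request` is a hypothetical helper, and the sketch assumes the key is in the `ANTHROPIC_API_KEY` environment variable.

```python
import json
import os
import urllib.request
from typing import Optional

BASE_URL = "https://api.anthropic.com"


def build_request(
    method: str, path: str, body: Optional[dict] = None
) -> urllib.request.Request:
    """Build, but do not send, a request. Hypothetical helper, not part of the SDK."""
    headers = {
        # Assumption: the Enterprise Admin API key is in this environment variable.
        "x-api-key": os.environ["ANTHROPIC_API_KEY"],
        "anthropic-version": "2026-10-21",
    }
    data = None
    if body is not None:
        # Only requests with a JSON body carry this content type.
        headers["content-type"] = "application/json"
        data = json.dumps(body).encode("utf-8")
    return urllib.request.Request(
        BASE_URL + path, data=data, headers=headers, method=method
    )
```

To send a request, pass the result to `urllib.request.urlopen`, for example `urllib.request.urlopen(build_request("GET", "/v1/organizations/plugins"))`.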

The SDK exposes these endpoints under `client.organization` (C#, Go: `client.Organization`; Java, Rust: `client.organization()`; PHP: `$client->organization`), and the [`ant` CLI](https://platform.claude.com/docs/en/cli-sdks-libraries/cli/quickstart) exposes them under `ant organization`. Both send the `anthropic-version` header for you. The examples on this page read the Enterprise Admin API key from the `ANTHROPIC_API_KEY` environment variable. Where the SDK or the CLI fetches more pages for you, `limit` (C#, Go: `Limit`; Java, Rust: `.limit()`) sets the page size, not the total (see [Pagination](https://platform.claude.com/docs/en/manage-claude/plugins-api#pagination)).

A request that sends the [beta header](https://platform.claude.com/docs/en/api/beta-headers) `anthropic-beta: ce-plugins-2026-09-01` gets `content_scan.reason` values with hyphens in place of underscores, such as `credential-exposure` for `credential_exposure`. Some releases of the SDK and the `ant` CLI send this header for you. An upgrade to a release that does not send it changes the values you get.
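
One way to keep your code working across such an upgrade is to normalize the value before you compare it. This sketch assumes the two forms differ only in hyphens versus underscores; `normalize_reason` is a hypothetical helper.

```python
from typing import Optional


def normalize_reason(reason: Optional[str]) -> Optional[str]:
    """Return the underscore form of content_scan.reason. Hypothetical helper."""
    if reason is None:
        return None
    # Assumption: hyphens versus underscores is the only difference between the forms.
    return reason.replace("-", "_")


print(normalize_reason("credential-exposure"))  # credential_exposure
```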

API keys belong to the organization and keep working after the person who created them leaves. Do not share them or check them into source control.

## Quick start

List the plugins in your organization’s own marketplaces, newest first:

<CodeGroup>
  ```bash cURL
  curl "https://api.anthropic.com/v1/organizations/plugins?owner_type=organization&limit=20" \
    -H "x-api-key: $ANTHROPIC_API_KEY" \
    -H "anthropic-version: 2026-10-21"
  ```

  ```bash CLI
  ant organization:plugins list --owner-type organization --limit 20
  ```

  ```python Python
  import anthropic

  client = anthropic.Anthropic()

  plugins = client.organization.plugins.list(owner_type="organization", limit=20)

  # Automatically fetches more pages as needed.
  for plugin in plugins:
      print(f"{plugin.id}: {plugin.name}")
  ```

  ```typescript TypeScript
  import Anthropic from "@anthropic-ai/sdk";

  const client = new Anthropic();

  const plugins = await client.organization.plugins.list({
    owner_type: "organization",
    limit: 20
  });

  for await (const plugin of plugins) {
    console.log(`${plugin.id}: ${plugin.name}`);
  }
  ```

  ```csharp C#
  using Anthropic;
  using Anthropic.Models.Organization.Plugins;

  AnthropicClient client = new();

  var page = await client.Organization.Plugins.List(
      new() { OwnerType = PluginOwnerType.Organization, Limit = 20 }
  );

  await foreach (var plugin in page.Paginate())
  {
      Console.WriteLine($"{plugin.ID}: {plugin.Name}");
  }
  ```

  ```go Go
  package main

  import (
  	"context"
  	"fmt"
  	"log"

  	"github.com/anthropics/anthropic-sdk-go/v2"
  )

  func main() {
  	client := anthropic.NewClient()

  	plugins := client.Organization.Plugins.ListAutoPaging(context.Background(), anthropic.OrganizationPluginListParams{
  		OwnerType: anthropic.PluginOwnerTypeOrganization,
  		Limit:     anthropic.Int(20),
  	})

  	for plugins.Next() {
  		plugin := plugins.Current()
  		fmt.Printf("%s: %s\n", plugin.ID, plugin.Name)
  	}
  	if err := plugins.Err(); err != nil {
  		log.Fatal(err)
  	}
  }
  ```

  ```java Java
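  import com.anthropic.client.AnthropicClient;
  import com.anthropic.client.okhttp.AnthropicOkHttpClient;
  import com.anthropic.models.organization.plugins.PluginListParams;
  import com.anthropic.models.organization.plugins.PluginOwnerType;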

  void main() {
      AnthropicClient client = AnthropicOkHttpClient.fromEnv();

      var params = PluginListParams.builder()
          .ownerType(PluginOwnerType.ORGANIZATION)
          .limit(20)
          .build();
      var plugins = client.organization().plugins().list(params);

      for (var plugin : plugins.autoPager()) {
          IO.println(plugin.id() + ": " + plugin.name());
      }
  }
  ```

  ```php PHP
  use Anthropic\Client;
  use Anthropic\Organization\Plugins\PluginOwnerType;
  // ...

  $client = new Client();

  $plugins = $client->organization->plugins->list(
      limit: 20,
      ownerType: PluginOwnerType::ORGANIZATION,
  );

  // Only this page; for the next, call list() again with page: $plugins->nextPage.
  foreach ($plugins->getItems() as $plugin) {
      echo "{$plugin->id}: {$plugin->name}\n";
  }
  ```

  ```ruby Ruby
  require "anthropic"

  client = Anthropic::Client.new

  page = client.organization.plugins.list(owner_type: :organization, limit: 20)

  page.auto_paging_each do |plugin|
    puts "#{plugin.id}: #{plugin.name}"
  end
  ```

  ```rust Rust
  // cargo add anthropic --features admin
  use anthropic::types::organization::plugins::{PluginListParams, PluginOwnerType};

  let client = anthropic::Client::from_env()?;

  let params = PluginListParams::new()
      .owner_type(PluginOwnerType::Organization)
      .limit(20);
  let mut plugins = client.organization().plugins().list(params).auto_pager();

  // Automatically fetches more pages as needed.
  while let Some(plugin) = plugins.try_next().await? {
      println!("{}: {}", plugin.id, plugin.name);
  }
  ```
</CodeGroup>

```json
{
  "data": [
    {
      "type": "plugin",
      "id": "plugin_01Hq3vX8kZcN2mB7pR4tY9wL",
      "name": "sales-toolkit",
      "display_name": "Sales Toolkit",
      "description": "Account research and call prep for the sales team.",
      "served_version_id": "pluginver_01Km7tL4pR9xF5sU2zV3jP6q",
      "served_version_pinned": true,
      "latest_version_id": "pluginver_01Jd5sK2nQ8wE4rT6yU1iO3p",
      "manifest_version": "1.4.0",
      "owner": { "type": "organization" },
      "marketplace_id": "marketplace_01Lp8uM5qS1yG6tV3aW4kQ7r",
      "created_by": { "type": "api_actor", "api_key_id": "apikey_01Nq9vN6rT2zH7uW4bX5mR8s" },
      "organization_installation_preference": "available",
      "organization_installation_preference_inherited": true,
      "content_scan": { "status": "completed", "assessment": "pass", "reason": null },
      "components": [
        {
          "type": "skill",
          "name": "account-research",
          "description": "Researches a customer account before a call."
        },
        { "type": "mcp_server", "name": "crm", "description": null }
      ],
      "reach": "remote",
      "created_at": "2026-09-01T17:04:11Z",
      "updated_at": "2026-09-15T14:12:30Z"
    }
  ],
  "next_page": "page_xK9f2LqT7vNw3pRzBd8sHy"
}
```

In this example response, the plugin is pinned to an earlier version (`served_version_id`): a newer version (`latest_version_id`) is stored but not served.
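
As a sketch, you could walk every page of this response shape and report the plugins whose newest version is not served. `fetch_page` is a hypothetical callable that takes the previous `next_page` value (`None` for the first call) and returns the parsed JSON. The sketch assumes `next_page` is `null` or absent on the last page.

```python
from typing import Callable, Iterator, Optional


def iter_plugins(fetch_page: Callable[[Optional[str]], dict]) -> Iterator[dict]:
    """Yield plugins from every page. fetch_page is a hypothetical callable you supply."""
    cursor = None
    while True:
        page = fetch_page(cursor)
        yield from page["data"]
        cursor = page.get("next_page")
        if cursor is None:  # Assumption: no cursor means this was the last page.
            return


def with_unserved_latest(fetch_page: Callable[[Optional[str]], dict]) -> list[str]:
    """Return the names of plugins whose newest version is not the served one."""
    return [
        plugin["name"]
        for plugin in iter_plugins(fetch_page)
        if plugin["served_version_id"] != plugin["latest_version_id"]
    ]
```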

## Scopes

| Scope | Grants |
| ----- | ----- |
| `read:plugins` | Every `GET` endpoint on this page, including archive downloads, plus marketplace validation. |
| `write:plugins` | Every `POST` and `DELETE` endpoint on this page: create a plugin, create a version, change the served version, delete a plugin, set and remove installation settings, and set a marketplace’s default, plus marketplace validation. It does not grant reads. |
| `read:org_audit` | A read-only scope for security-audit integrations: every `GET` endpoint on this page, including archive downloads, plus the [User management](https://platform.claude.com/docs/en/manage-claude/user-management) and [Compliance API](https://platform.claude.com/docs/en/manage-claude/compliance-api) read endpoints. It does not grant marketplace validation or any write. |
| `read:compliance_org_data` | The Compliance API’s scope for organization metadata (names, types, roles, and groups) and effective settings. Grants every `GET` endpoint on this page while the Compliance API is on, so a Compliance Access Key can read plugins without a second key. It does not grant marketplace validation or any write. |

A key can carry several scopes. An integration that uploads a plugin and then reads it back needs both `read:plugins` and `write:plugins`. Wherever this page says a `GET` endpoint requires the `read:plugins` scope, a key with `read:org_audit` works too, and so does a key with `read:compliance_org_data` while the Compliance API is on.

While the Compliance API is off, a `GET` request returns `400` if the key has `read:compliance_org_data` but neither `read:plugins` nor `read:org_audit`. A key with no organization of its own gets `404` instead (see [Reading another organization under the same parent](https://platform.claude.com/docs/en/manage-claude/plugins-api#reading-another-organization-under-the-same-parent)).
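
The scope rules can be sketched as a preflight check. The operation names (`read`, `validate`, `write`) and the `allows` helper are hypothetical, the sketch assumes a key that has an organization of its own, and the server's response remains the authority.

```python
def allows(scopes: set[str], operation: str, compliance_api_on: bool) -> bool:
    """Approximate the scope table. Hypothetical helper with hypothetical operation names.

    Assumption: the key has an organization of its own.
    """
    if operation == "read":  # Any GET endpoint, including archive downloads.
        if scopes & {"read:plugins", "read:org_audit"}:
            return True
        return "read:compliance_org_data" in scopes and compliance_api_on
    if operation == "validate":  # Marketplace validation.
        return bool(scopes & {"read:plugins", "write:plugins"})
    if operation == "write":  # Every other POST or DELETE endpoint.
        return "write:plugins" in scopes
    raise ValueError(f"unknown operation: {operation}")


print(allows({"write:plugins"}, "read", compliance_api_on=True))  # False
```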

### Access to members’ plugin files

Each of these read scopes can download the files of plugins in members’ personal marketplaces: `read:plugins`, `read:org_audit`, and `read:compliance_org_data`. That includes files that claude.ai’s admin settings do not show. A `read:org_audit` or `read:compliance_org_data` key bound to your parent organization can do this in any organization under it that has access to this API. To do so, pass `organization_id` (see [Reading another organization under the same parent](https://platform.claude.com/docs/en/manage-claude/plugins-api#reading-another-organization-under-the-same-parent)). The Compliance API Activity Feed can record these downloads, but a record is not guaranteed (see [Download a version’s files](https://platform.claude.com/docs/en/manage-claude/plugins-api#download-a-versions-files)).

### Reading another organization under the same parent

`read:plugins` and `write:plugins` keys read and write only the organization they were created in. Some companies have several Claude organizations linked under one parent organization. A `read:org_audit` or `read:compliance_org_data` key created for all linked organizations can also read any linked organization that has access to this API. To create such a key with `read:compliance_org_data`, see [Keys under Centralized Management](https://platform.claude.com/docs/en/manage-claude/admin-api-keys#keys-under-centralized-management) on the Admin API keys and tokens page.

To read a linked organization, pass its ID in the `organization_id` query parameter on any `GET` endpoint on this page. The ID is the organization UUID shown in claude.ai’s settings (its `org_`-prefixed form is accepted too). Without the parameter, the key reads the organization it was created in. A key with no organization of its own must always pass `organization_id`. Writes do not accept `organization_id`.

A `404` means the named organization is not under the key’s parent or the API is not available to it. A key that can’t read linked organizations also gets `404` if it names an organization other than its own. A key with no organization of its own gets `404` on every request while the Compliance API is off. A value that is not a UUID or `org_` ID returns `400`.
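
A minimal sketch of building such a read, with a local check that catches most values the API would reject with `400`. `list_plugins_url` is a hypothetical helper, and its format check is an assumption that might be looser than the server's.

```python
import uuid
from typing import Optional
from urllib.parse import urlencode

LIST_URL = "https://api.anthropic.com/v1/organizations/plugins"


def list_plugins_url(organization_id: Optional[str] = None) -> str:
    """Return the list URL, optionally for a linked organization. Hypothetical helper."""
    if organization_id is None:
        return LIST_URL  # Reads the organization the key was created in.
    if not organization_id.startswith("org_"):
        # Assumption: anything Python parses as a UUID is plausible.
        # Raises ValueError for a malformed value.
        uuid.UUID(organization_id)
    return f"{LIST_URL}?{urlencode({'organization_id': organization_id})}"
```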

## Key concepts

### Plugins and components

A **plugin** is a package that extends Claude for your organization’s members. It contains any combination of these components:

| Component | What it is |
| ----- | ----- |
| Skill | Instructions and files that Claude loads when a task calls for it. |
| Command | A saved prompt a member runs by typing `/` followed by the command’s name. |
| Agent | A helper assistant with its own instructions, to which Claude can hand part of a task. |
| Hook | An action that runs automatically when an event occurs in a session, such as before Claude uses a tool. |
| MCP server | A connection from Claude to tools and data in another system (Model Context Protocol). |
| CLI | A command-line program that the plugin lets Claude run. |

Each plugin has a name that is unique within its marketplace. For how to package a plugin, see [Upload requirements](https://platform.claude.com/docs/en/manage-claude/plugins-api#upload-requirements).

### Marketplaces

A **marketplace** is a container of plugins. Each marketplace has an owner and a source.

* **Owner.** The organization owns its marketplaces. Each member can also have personal marketplaces.
* **Source.** `manual` means plugins are uploaded. Uploads happen in claude.ai or, for an organization marketplace, through this API. `github`, `gitlab`, and `public_git` mean plugins are synchronized from a Git repository the owner connected. Nothing can be uploaded to a synchronized marketplace, and this API cannot delete its plugins, because the next synchronization would undo either change. Change the repository instead.

Your organization’s **library marketplace** is the organization-owned `manual` marketplace that uploads go to when you do not name a marketplace. It is created the first time something is uploaded to it.

### Organization-owned and member-owned plugins

A plugin’s `owner.type` says whose marketplace it lives in:

* `organization`: you can manage it through this API, except that a plugin in a marketplace synchronized from Git cannot receive uploads or be deleted here. Its [installation settings](https://platform.claude.com/docs/en/manage-claude/plugins-api#installation-settings) say who can use it.
* `user`: it lives in one member’s personal marketplace. You can read its details and download its files. You can delete it if its marketplace is `manual`. Uploading versions and choosing the served version return `403`. Its [shares](https://platform.claude.com/docs/en/manage-claude/plugins-api#shares) say who can use it, and only the member manages them, in claude.ai.
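
These ownership rules, combined with the marketplace’s source, can be sketched as a lookup. The action names and the `api_actions` helper are hypothetical, and the sketch ignores scopes.

```python
def api_actions(owner_type: str, marketplace_source: str) -> set[str]:
    """Approximate what this API allows for a plugin. Hypothetical action names."""
    actions = {"read", "download"}  # Available for every plugin in the inventory.
    is_manual = marketplace_source == "manual"
    if is_manual:
        actions.add("delete")  # Plugins synchronized from Git cannot be deleted here.
    if owner_type == "organization":
        actions |= {"choose_served_version", "set_installation_settings"}
        if is_manual:
            actions.add("upload_version")
    return actions


print(sorted(api_actions("user", "manual")))  # ['delete', 'download', 'read']
```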

Removing a member from the organization does not remove their plugins. They stay in the inventory under the member’s `user_id`, and the `owner_user_id` filter still finds them. You can therefore review and remove a departed member’s content. These plugins can stay in the inventory after the member’s account is deleted, so do not rely on that deletion to remove them.

### Versions and the served version

Every upload creates a new, immutable **version**, whether it comes from this API, from claude.ai, or from a Git synchronization. A plugin has two pointers to its versions:

* `latest_version_id`: the newest version
* `served_version_id`: the version members are served

By default, `served_version_pinned` (Java, PHP: `servedVersionPinned`; C#, Go: `ServedVersionPinned`) is `false`: the served version normally follows the newest one. When content scanning is on, an unpinned organization-owned plugin serves a new version according to where the version came from:

* **Uploaded through this API:** It is normally served at once.
* **Saved in claude.ai or stored by a Git synchronization:** It might **wait** for its content scan: it is stored, and the served version does not change. Otherwise, it is served at once.
* **Published into the plugin by a member or an administrator:** It is served and pinned when the publish goes through (see [Pins](https://platform.claude.com/docs/en/manage-claude/plugins-api#pins)).

A version that is served at once can leave members without the plugin during its scan and after a failed one (see [Content scanning](https://platform.claude.com/docs/en/manage-claude/plugins-api#content-scanning)).

On a pinned plugin, a version saved in claude.ai can wait too. While a version waits, the two pointers differ, and these rules apply:

* While scanning is on, the waiting version is served only when its `content_scan` (Java, PHP: `contentScan`; C#, Go: `ContentScan`) reads `completed` with `pass` or `warn`. It is then normally served without anyone choosing it.
* The waiting version might never be served, for example when the scan fails or an upload cancels the wait. Do not poll for the pointers to match.
* The plugin’s own `content_scan` does not describe the waiting version, and storing that version might not change the plugin’s `updated_at` (Java, PHP: `updatedAt`; C#, Go: `UpdatedAt`). Read the version itself, which is normally the newest one (see [Get a version](https://platform.claude.com/docs/en/manage-claude/plugins-api#get-a-version)).

On a member-owned plugin, a version saved in claude.ai or stored by a Git synchronization can wait for its content scan in the same way. Only the plugin’s owner can choose its served version, and they do so in claude.ai.
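
A sketch of reading the newest version’s scan instead of the plugin’s. `get_version` is a hypothetical callable that wraps `GET /v1/organizations/plugins/{plugin_id}/versions/{version}`; the sketch assumes that endpoint accepts a version ID and that the waiting version is the newest one.

```python
from typing import Callable, Optional


def newest_version_scan(
    plugin: dict, get_version: Callable[[str, str], dict]
) -> Optional[dict]:
    """Return the content_scan of the plugin's newest version. Hypothetical helper."""
    if plugin["served_version_id"] == plugin["latest_version_id"]:
        # The plugin's content_scan describes the served version, which is the newest.
        return plugin["content_scan"]
    # Assumption: the waiting version is the newest one, looked up by its ID.
    version = get_version(plugin["id"], plugin["latest_version_id"])
    return version["content_scan"]
```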

#### Pins

An organization-owned plugin becomes **pinned** to a version (`served_version_pinned: true`) in any of these ways:

* You choose the version with `POST /v1/organizations/plugins/{plugin_id}`.
* An administrator chooses the version in claude.ai.
* A member or an administrator publishes the version into the plugin, and the publish goes through.

A plugin stays pinned permanently: it cannot be unpinned. Any of these actions can pin it again later, to the same version or to another one.

While a plugin is pinned, a new version from this API or from a Git synchronization is stored and advances `latest_version_id`. It is not served until someone chooses it.

The table shows what happens to a version that an administrator saves in claude.ai. The result depends on where the pin was last set and on the plugin’s newest version before the save.

| Where the pin was last set | The plugin’s newest version before the save | The version saved in claude.ai |
| ----- | ----- | ----- |
| Through this API | Any version | Is stored and is not served until someone chooses it. |
| In claude.ai | The served version or a waiting version | Might become the served version without anyone choosing it. `served_version_pinned` stays `true`. |
| In claude.ai | Another version (for example, an upload of yours that is not served yet) | Is stored and is not served until someone chooses it. |

Treat a pin that was set through this API before November 8, 2026, as set in claude.ai. To replace it, use this API to set the version you want served.
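
The table and the cutoff date can be sketched as one check. The function and its parameters are hypothetical, and the sketch assumes you take `pin_set_by` and `pin_date` from your own records.

```python
from datetime import date

API_PIN_CUTOFF = date(2026, 11, 8)


def save_might_be_served(
    pin_set_by: str, pin_date: date, newest_is_served_or_waiting: bool
) -> bool:
    """Could a version saved in claude.ai be served without anyone choosing it?

    Hypothetical helper. Assumption: pin_set_by ("api" or "claude.ai") and
    pin_date come from your own records.
    """
    # An API pin set before the cutoff counts as set in claude.ai.
    if pin_set_by == "api" and pin_date >= API_PIN_CUTOFF:
        return False
    return newest_is_served_or_waiting


print(save_might_be_served("api", date(2026, 10, 1), True))  # True
```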

No field shows where the pin was last set. If your pipeline should determine what is served, [set the served version](https://platform.claude.com/docs/en/manage-claude/plugins-api#change-the-served-version) through this API on every run. Send the request with the version you want served, even if that version is already served. Each successful request sets the pin through this API again and cancels any wait.

A pin lets a release pipeline upload each build, test it, and then promote it. For the steps, see [Publish each build from a release pipeline](https://platform.claude.com/docs/en/manage-claude/plugins-api#publish-each-build-from-a-release-pipeline).

To roll back, set `served_version_id` to an earlier version. Roll forward the same way.
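
A minimal sketch of that request, assuming the endpoint takes a JSON body with a `served_version_id` field. `set_served_version_request` is a hypothetical helper that builds the request without sending it.

```python
import json
import os
import urllib.request


def set_served_version_request(
    plugin_id: str, version_id: str
) -> urllib.request.Request:
    """Build the request that pins a plugin to a version. Hypothetical helper."""
    # Assumption: the body is {"served_version_id": "<version ID>"}.
    body = json.dumps({"served_version_id": version_id}).encode("utf-8")
    return urllib.request.Request(
        f"https://api.anthropic.com/v1/organizations/plugins/{plugin_id}",
        data=body,
        method="POST",
        headers={
            "x-api-key": os.environ["ANTHROPIC_API_KEY"],
            "anthropic-version": "2026-10-21",
            "content-type": "application/json",
        },
    )
```

The same request covers a rollback, a promotion, and setting the pin again on the version that is already served. Only `version_id` differs.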

### Installation settings

**Installation settings** determine who can use an organization-owned plugin. Each setting has one of four values, carried in the fields named `installation_preference` (and, on the plugin and marketplace objects, `organization_installation_preference` and `default_installation_preference`):

| Value | Members see |
| ----- | ----- |
| `required` | The plugin is installed and cannot be removed. |
| `auto_install` | The plugin is installed and can be removed. |
| `available` | The plugin can be installed on request. |
| `not_available` | The plugin is hidden. |

A plugin can hold an organization-wide setting and one setting for each group (the role-based access control [groups managed in User management](https://platform.claude.com/docs/en/manage-claude/user-management#groups)). A member gets a value by these rules:

1. The organization-wide value is the plugin’s own organization-wide setting if it has one, otherwise its marketplace’s default, otherwise `not_available`. The plugin reports this value in `organization_installation_preference`, with `organization_installation_preference_inherited: true` while it comes from the marketplace default.
2. A member who belongs to no group holding a setting for the plugin gets the organization-wide value.
3. A member who belongs to one or more groups holding a setting gets the most permissive of those groups’ settings instead, ranked `required`, `auto_install`, `available`, `not_available`.

A group’s setting replaces the organization-wide value for its members; it does not add to it. For example, if the organization-wide value is `required` and the Pilot group holds `available`, Pilot members get `available`. When you move a plugin from a pilot group to the whole organization, set the organization-wide value and then remove the group’s setting. Setting the organization-wide value stops the plugin from inheriting its marketplace default; [removing the organization-wide setting](https://platform.claude.com/docs/en/manage-claude/plugins-api#remove-an-installation-setting) returns the plugin to that default.
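
The three rules can be sketched as follows. `effective_preference` and its parameters are hypothetical, and the sketch assumes you have already collected the settings held by the groups the member belongs to.

```python
from typing import Optional

# Most permissive first, as ranked in rule 3.
RANK = ["required", "auto_install", "available", "not_available"]


def effective_preference(
    plugin_setting: Optional[str],
    marketplace_default: Optional[str],
    member_group_settings: list[str],
) -> str:
    """Return the value a member gets. Hypothetical helper."""
    if member_group_settings:
        # Rule 3: group settings replace the organization-wide value.
        return min(member_group_settings, key=RANK.index)
    # Rules 1 and 2: plugin setting, then marketplace default, then not_available.
    return plugin_setting or marketplace_default or "not_available"


# The Pilot example: required for the organization, available for the group.
print(effective_preference("required", None, ["available"]))  # available
```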

A plugin created through this API starts with no settings of its own, so it inherits its marketplace’s default: `not_available` unless someone has set a default. Deleting a group removes its settings from every plugin.

### Shares

**Shares** determine who can use a member-owned plugin. The owner shares it in claude.ai with every member, with a group, or with named members. This API lists shares but cannot change them.

If your organization has turned off a kind of sharing in its claude.ai settings, shares of that kind still appear in the list but give no one access while the setting is off. The list does not show whether the setting is off.

### Content scanning

Content scanning is an organization setting in claude.ai. When it is on, newly stored versions are scanned (claude.ai exempts some) and the result is reported in `content_scan`. A version that was not scanned has `content_scan: null`. For example, it might have been stored before scanning was turned on. Scanning is not offered to organizations that use customer-managed encryption keys or zero data retention.

While scanning is on, a version’s `content_scan` determines whether members can get the plugin while that version is served. It also determines what a request to [make that version the served version](https://platform.claude.com/docs/en/manage-claude/plugins-api#change-the-served-version) returns.

| The version’s `content_scan` | Does the scan withhold the plugin from members? | Request to change the served version to this one |
| ----- | ----- | ----- |
| `null` (the version was never scanned) | No | Allowed |
| `status` is `completed` and `assessment` is `pass` or `warn` | No | Allowed |
| `status` is `processing` | Yes | Returns `409 scan_pending` |
| `status` is `completed` and `assessment` is `fail` or `unknown` | Yes | Returns `400 scan_failed` |
| `status` is `errored` and `reason` is not `scan_unavailable` | Yes | Returns `400 scan_failed` |
| `status` is `errored` and `reason` is `scan_unavailable` | The response does not show this | Checks the scan again, and the result determines the response. Returns `503` if the result is still unavailable or `400 scan_failed` if the scan could not run. |

When the scan withholds a plugin, an earlier version is not served instead. Members also need the plugin to be available to them (see [Installation settings](https://platform.claude.com/docs/en/manage-claude/plugins-api#installation-settings)). For what each field means, see the [`content_scan` object](https://platform.claude.com/docs/en/manage-claude/plugins-api#content-scan-object). For what to do next, see [If the scan blocks a version](https://platform.claude.com/docs/en/manage-claude/plugins-api/troubleshooting#if-the-scan-blocks-a-version).

A version you upload through this API never waits for its content scan. The scan runs in the background, and you read the version to see its result. When the upload becomes the served version, members lose the plugin until its `content_scan` reads `completed` with `pass` or `warn`. To keep members on the current version while a new one is scanned, pin the plugin first. A pin cannot be undone (see [Pins](https://platform.claude.com/docs/en/manage-claude/plugins-api#pins)).

When your upload becomes the served version, it also cancels any wait (see [Versions and the served version](https://platform.claude.com/docs/en/manage-claude/plugins-api#versions-and-the-served-version)). The version that was waiting is then served only if someone chooses it.

The plugin object shows only its served version’s scan. To see a waiting version’s scan, read the version (see [Get a version](https://platform.claude.com/docs/en/manage-claude/plugins-api#get-a-version)).

#### Failed scans allowed in claude.ai

In claude.ai, organization owners can allow a version whose scan failed. So can members whose [custom role](https://platform.claude.com/docs/en/manage-claude/user-management#custom-roles) can manage **Libraries**. This API can then report that scan as `completed` with `warn` and the failed scan’s `reason`. While it does, the rules for `warn` apply: the version can be served to members, and you can make it the served version.

Nothing in the response shows that it was allowed, so a `warn` is either a warning or a failed scan that was allowed. Allowing a version whose scan reads `warn` does not change its `content_scan`.

When a version stops being allowed, this API reports the verdict of its newest completed scan. A served version whose scan then reads `fail` or `unknown` is withheld from members.

### Reach

`reach` summarizes, in one value, how far a version reaches on members’ machines and beyond:

| Value | Meaning |
| ----- | ----- |
| `remote` | Declares an MCP server, a CLI, or something that counts as one, whatever else it declares. |
| `privileged` | Is not `remote`, but meets at least one condition in the list after this table, or the server could not rule one out. |
| `contained` | Is neither `remote` nor `privileged`. Typically, a plugin that holds only skills, commands, and agents, with no file that meets one of those conditions. |

A `privileged` version meets at least one of these conditions, or the server could not rule one out:

* It declares a hook of any type, even one that posts to a URL (see the [Claude Code hooks reference](https://code.claude.com/docs/en/hooks)).
* It declares a monitor (a background command that keeps running during a session). A `monitors/monitors.json` file counts as one.
* It declares an LSP (Language Server Protocol) server. A `.lsp.json` file at the plugin’s root counts as one.
* It declares a workflow (a script that Claude Code can run). Any file in a `workflows/` folder at the plugin’s root counts as one.
* It declares settings that the plugin applies to the member’s app.
* It contains a Markdown file whose frontmatter pre-approves tools (`allowed-tools`). The file can be a skill, a command, or any other Markdown file. An `allowed-tools` value does not count if it is empty or if it lists one or more of `AskUserQuestion`, `TodoWrite`, and `ToolSearch` and nothing else.
* One of its skills or commands contains the syntax for a shell command below its frontmatter. Claude Code can run such a command before it sends the text to Claude (see [Inject dynamic context](https://code.claude.com/docs/en/skills#inject-dynamic-context) in the Claude Code documentation). Text that an argument or a plugin option can turn into such a command counts too.

Anything in this list that runs or takes effect does so where the member’s session runs, which can be the member’s own computer. From there, some of these can still send data elsewhere, as a hook that posts to a URL does.
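
The `allowed-tools` condition has an exception that is easy to misread, so here is a sketch of it. `allowed_tools_counts` is a hypothetical helper, and it assumes you have already parsed the frontmatter value into a list of tool names.

```python
# Listing only these tools does not make a version privileged.
EXEMPT_TOOLS = {"AskUserQuestion", "TodoWrite", "ToolSearch"}


def allowed_tools_counts(tools: list[str]) -> bool:
    """Does this allowed-tools value count toward privileged? Hypothetical helper.

    Assumption: tools is the frontmatter value, already parsed into names.
    """
    # An empty value, or one with only exempt tools, leaves nothing after subtraction.
    return bool(set(tools) - EXEMPT_TOOLS)


print(allowed_tools_counts(["TodoWrite", "ToolSearch"]))  # False
```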

`reach` counts everything that the version declares. That includes monitors, LSP servers, workflows, and app settings, which `components` does not list. A version with an empty `components` list can therefore still be `privileged`. Such a version can also be `remote` if something else it declares makes it `remote`.

`reach` can be `null` for these versions:

* A version stored before components were recorded
* A version whose reach could not be determined because a skill’s `SKILL.md` file or a command file could not be read

A version that declares an MCP server or a CLI is `remote` even if a `SKILL.md` or command file could not be read. Under the current rules, a version with an unreadable `SKILL.md` or command file is never `contained`: if it is not `remote`, it is `null` or `privileged`. Treat `null` as unclassified, not as `contained`.

The server normally works out the value when a version is stored, under the rules of that time. An older version’s value can therefore understate its reach.
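
A minimal sketch of reading `reach` defensively, so that `null` and any value added later are never mistaken for `contained`. The helper names and the `unclassified` and `unrecognized` labels are hypothetical, not part of the API.

```python
from typing import Optional

KNOWN_REACH = {"contained", "privileged", "remote"}


def describe_reach(reach: Optional[str]) -> str:
    """Hypothetical helper: return a label for a report."""
    if reach is None:
        return "unclassified"  # JSON null: not the same as "contained"
    if reach in KNOWN_REACH:
        return reach
    return "unrecognized"  # a value this code does not know about


def is_contained(reach: Optional[str]) -> bool:
    """Hypothetical helper: only an exact "contained" counts as contained."""
    return reach == "contained"
```

Testing for `contained` directly is safer than testing for “neither `privileged` nor `remote`”, which would let `null` through.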

## Example workflows

### Publish each build from a release pipeline

Upload every tagged build from CI and let the pipeline determine when a build is served. The plugin must be organization-owned and in a `manual` [marketplace](https://platform.claude.com/docs/en/manage-claude/plugins-api#marketplaces), because a marketplace synchronized from Git accepts no uploads. The key needs the `read:plugins` and `write:plugins` scopes.

This workflow has a one-time setup and then steps for each new build. Where you start depends on the plugin:

* **A new plugin:** Start at step 1 of the setup.
* **An existing plugin in a `manual` marketplace, pinned or not:** Decide on the version you want served (see [List a plugin’s versions](https://platform.claude.com/docs/en/manage-claude/plugins-api#list-a-plugins-versions)) and keep its ID. Then start at step 3 of the setup.

The setup and the steps for each new build check a version’s scan in the same way. Read the version with `GET /v1/organizations/plugins/{plugin_id}/versions/{version}`. If its `content_scan` is not `null`, read the version again every 30 seconds until `content_scan.status` is no longer `processing`. Most scans complete in about 1–2 minutes. This API sets no time limit, so stop after a limit of your own, such as 15 minutes.
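
A minimal sketch of that polling loop. `wait_for_scan` is a hypothetical helper, and `read_version` stands in for whatever function you use to send the `GET` request and return the parsed JSON. The 15-minute limit is your own choice, not one the API sets.

```python
import time
from typing import Callable, Optional


def wait_for_scan(
    read_version: Callable[[], dict],  # assumed: returns the version as a dict
    interval: float = 30.0,
    limit: float = 15 * 60.0,
    sleep: Callable[[float], None] = time.sleep,
) -> Optional[dict]:
    """Hypothetical helper: return content_scan once it stops processing."""
    deadline = time.monotonic() + limit
    while True:
        scan = read_version()["content_scan"]
        # None means the version was not scanned, so there is nothing to wait for.
        if scan is None or scan["status"] != "processing":
            return scan
        # Give up if the next read would fall after the pipeline's own limit.
        if time.monotonic() + interval > deadline:
            raise TimeoutError("content scan is still processing")
        sleep(interval)
```

Raising on timeout keeps “still processing” distinct from the `None` result, which the workflow treats as safe to continue.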

Set up the plugin once:

<Steps>
  <Step title="Find the marketplace">
    Find the marketplace to upload into with `GET /v1/organizations/plugin_marketplaces?owner_type=organization&source=manual`. Pass its ID as `marketplace_id` in step 2. To use the library marketplace, omit `marketplace_id`.
  </Step>

  <Step title="Create the plugin">
    [Create the plugin](https://platform.claude.com/docs/en/manage-claude/plugins-api#create-a-plugin) from your first build with `POST /v1/organizations/plugins`. That build becomes the served version and is the version you want served, so keep its ID, which the response returns as `latest_version_id`. If the request returns a `5xx` or its response is lost, see [If an upload fails](https://platform.claude.com/docs/en/manage-claude/plugins-api/troubleshooting#retrying-uploads) before you send it again.
  </Step>

  <Step title="Check the scan of the version you want served">
    Check the scan of the version you want served. Then, act on the result:

    * **`content_scan` is `null`:** The version was not scanned, so there is nothing to check. Go on to step 4.
    * **`completed` with `pass` or `warn`:** Go on to step 4.
    * **Any other result:** Follow [If the scan blocks a version](https://platform.claude.com/docs/en/manage-claude/plugins-api/troubleshooting#if-the-scan-blocks-a-version) before you go on.
  </Step>

  <Step title="Pin the plugin">
    To keep members on one version while each new build is checked, pin the plugin. A plugin cannot be unpinned, so every later build you want served must be promoted. [Set `served_version_id`](https://platform.claude.com/docs/en/manage-claude/plugins-api#change-the-served-version) to the version you want served, even if that version is already served. Keep that version’s ID. If the plugin is already pinned, this request sets the pin through this API, no matter how it was set before (see [Pins](https://platform.claude.com/docs/en/manage-claude/plugins-api#pins)). After the pin is set, each upload is stored without being served.
  </Step>
</Steps>
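
Steps 3 and 4 of the setup can be sketched as a scan check followed by the pin request. Both function names are hypothetical, and the headers are assumed to match the cURL examples on this page.

```python
import json
import urllib.request
from typing import Optional

BASE_URL = "https://api.anthropic.com/v1/organizations"


def scan_allows_serving(scan: Optional[dict]) -> bool:
    """Hypothetical helper: True for no scan, or a completed pass or warn."""
    if scan is None:
        return True
    return scan["status"] == "completed" and scan["assessment"] in ("pass", "warn")


def build_pin_request(
    api_key: str, plugin_id: str, version_id: str
) -> urllib.request.Request:
    """Hypothetical helper: build, but do not send, the request that pins."""
    return urllib.request.Request(
        f"{BASE_URL}/plugins/{plugin_id}",
        data=json.dumps({"served_version_id": version_id}).encode("utf-8"),
        # Assumed: the same headers as the cURL examples on this page.
        headers={
            "content-type": "application/json",
            "x-api-key": api_key,
            "anthropic-version": "2026-10-21",
        },
        method="POST",
    )
```

Pass the request to `urllib.request.urlopen` only after `scan_allows_serving` returns `True`, and remember that the plugin cannot be unpinned afterward.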

Then follow these steps for each new build:

<Steps>
  <Step title="Upload the build">
    Record the plugin’s `latest_version_id`. Then, [upload a version](https://platform.claude.com/docs/en/manage-claude/plugins-api#create-a-version) with `POST /v1/organizations/plugins/{plugin_id}/versions`. If the upload returns a `5xx` or its response is lost, see [If an upload fails](https://platform.claude.com/docs/en/manage-claude/plugins-api/troubleshooting#retrying-uploads) before you send it again.
  </Step>

  <Step title="Check the new version’s scan">
    Check the new version’s scan. Then, act on the result:

    * **`content_scan` is `null`:** There is no scan to check, so you can promote the build.
    * **`completed` with `pass` or `warn`:** You can promote the build.
    * **Any other result:** Do not promote the build in this run. Keep the version’s ID and follow [If the scan blocks a version](https://platform.claude.com/docs/en/manage-claude/plugins-api/troubleshooting#if-the-scan-blocks-a-version).

    Go on to the next step even if you do not promote the build.
  </Step>

  <Step title="Set the served version">
    To [promote the build](https://platform.claude.com/docs/en/manage-claude/plugins-api#change-the-served-version), send `POST /v1/organizations/plugins/{plugin_id}` with `{"served_version_id": "<the new version's ID>"}`. To roll back, send an earlier version’s ID the same way. If a run promotes no build, still send the request with the version you want served, even if that version is already served. Keep the ID of each version you set, because your pipeline needs it for such a run. Do not take that ID from `served_version_id`, which might name a version saved in claude.ai. Each successful request sets the pin through this API again and cancels any wait (see [Change the served version](https://platform.claude.com/docs/en/manage-claude/plugins-api#change-the-served-version)).
  </Step>
</Steps>
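
A minimal sketch of steps 2 and 3, showing that every run sends the request whether or not it promotes the build. `finish_build` is a hypothetical helper, `set_served_version` stands in for your `POST` call and is assumed to raise on failure, and `last_set_id` is the ID your pipeline kept from an earlier run.

```python
from typing import Callable, Optional


def finish_build(
    new_version_id: str,
    scan: Optional[dict],
    last_set_id: str,  # kept by the pipeline, not read from served_version_id
    set_served_version: Callable[[str], None],  # assumed: raises on failure
) -> str:
    """Hypothetical helper: set the served version and return the ID to keep."""
    promotable = scan is None or (
        scan["status"] == "completed" and scan["assessment"] in ("pass", "warn")
    )
    target = new_version_id if promotable else last_set_id
    # Send the request even when nothing is promoted, to set the pin again.
    set_served_version(target)
    return target
```

Store the returned ID as the next run’s `last_set_id`. Because a failed request raises before the `return`, the stored ID only ever names a version that was set successfully.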

The pin always holds back your own uploads. It does not always hold back a version that an administrator saves in claude.ai. [Pins](https://platform.claude.com/docs/en/manage-claude/plugins-api#pins) explains when such a version can become the served version and what to do about it.

Serving a version does not make the plugin available to members. A plugin created through this API inherits its marketplace’s default, which is `not_available` unless someone has set one (see [Installation settings](https://platform.claude.com/docs/en/manage-claude/plugins-api#installation-settings)).

### Roll a plugin out to a pilot group, then to everyone

1. Look up the pilot group’s ID with `GET /v1/organizations/rbac_groups`. That call needs the `read:rbac_groups` scope (see [Groups and roles in User management](https://platform.claude.com/docs/en/manage-claude/user-management#groups-and-roles)). The next steps need `write:plugins`, which acts only on the organization its key was created in. In an enterprise with several linked organizations, create one key in the organization that holds the plugin and give it both scopes, or use a second key created there for those steps.

2. [Give the group its own setting](https://platform.claude.com/docs/en/manage-claude/plugins-api#set-an-installation-setting), for example `auto_install`, with `POST /v1/organizations/plugins/{plugin_id}/installation_settings/{target}`, where `{target}` is the group’s `rbac_group_` ID. Leave the organization-wide value at `not_available` so that only the group’s members get the plugin.

3. When the pilot ends, set the organization-wide value with the following call, then remove the group’s setting so the group follows the organization again. Setting the organization-wide value stops the plugin from inheriting its marketplace default; [removing the organization-wide setting](https://platform.claude.com/docs/en/manage-claude/plugins-api#remove-an-installation-setting) later returns the plugin to that default.

   <CodeGroup>
     ```bash cURL
     curl -X POST "https://api.anthropic.com/v1/organizations/plugins/plugin_01Hq3vX8kZcN2mB7pR4tY9wL/installation_settings/organization" \
       -H "content-type: application/json" \
       -H "x-api-key: $ANTHROPIC_API_KEY" \
       -H "anthropic-version: 2026-10-21" \
       -d '{"installation_preference": "required"}'
     ```

     ```bash CLI
     ant organization:plugins:installation-settings update \
       --plugin-id plugin_01Hq3vX8kZcN2mB7pR4tY9wL \
       --target organization \
       --installation-preference required
     ```

     ```python Python
     import anthropic

     client = anthropic.Anthropic()

     setting = client.organization.plugins.installation_settings.update(
         "organization",
         plugin_id="plugin_01Hq3vX8kZcN2mB7pR4tY9wL",
         installation_preference="required",
     )

     print(f"plugin_id: {setting.plugin_id}")
     print(f"installation_preference: {setting.installation_preference}")
     ```

     ```typescript TypeScript
     import Anthropic from "@anthropic-ai/sdk";

     const client = new Anthropic();

     const setting = await client.organization.plugins.installationSettings.update("organization", {
       plugin_id: "plugin_01Hq3vX8kZcN2mB7pR4tY9wL",
       installation_preference: "required"
     });

     console.log(`plugin_id: ${setting.plugin_id}`);
     console.log(`installation_preference: ${setting.installation_preference}`);
     ```

     ```csharp C#
     using Anthropic;
     using Anthropic.Models.Organization.Plugins;

     AnthropicClient client = new();

     var setting = await client.Organization.Plugins.InstallationSettings.Update(
         "organization",
         new()
         {
             PluginID = "plugin_01Hq3vX8kZcN2mB7pR4tY9wL",
             InstallationPreference = PluginInstallationPreference.Required,
         }
     );

     Console.WriteLine($"plugin_id: {setting.PluginID}");
     Console.WriteLine($"installation_preference: {setting.InstallationPreference.Raw()}");
     ```

     ```go Go
     package main

     import (
     	"context"
     	"fmt"
     	"log"

     	"github.com/anthropics/anthropic-sdk-go/v2"
     )

     func main() {
     	client := anthropic.NewClient()

     	setting, err := client.Organization.Plugins.InstallationSettings.Update(
     		context.Background(),
     		"organization",
     		anthropic.OrganizationPluginInstallationSettingUpdateParams{
     			PluginID:               "plugin_01Hq3vX8kZcN2mB7pR4tY9wL",
     			InstallationPreference: anthropic.PluginInstallationPreferenceRequired,
     		},
     	)
     	if err != nil {
     		log.Fatal(err)
     	}

     	fmt.Printf("plugin_id: %s\n", setting.PluginID)
     	fmt.Printf("installation_preference: %s\n", setting.InstallationPreference)
     }
     ```

     ```java Java
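     import com.anthropic.client.AnthropicClient;
     import com.anthropic.client.okhttp.AnthropicOkHttpClient;
     import com.anthropic.models.organization.plugins.PluginInstallationPreference;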
     import com.anthropic.models.organization.plugins.installationsettings.InstallationSettingUpdateParams;

     void main() {
         AnthropicClient client = AnthropicOkHttpClient.fromEnv();

         var params = InstallationSettingUpdateParams.builder()
             .pluginId("plugin_01Hq3vX8kZcN2mB7pR4tY9wL")
             .installationPreference(PluginInstallationPreference.REQUIRED)
             .build();
         var setting = client.organization().plugins().installationSettings()
             .update("organization", params);

         IO.println("plugin_id: " + setting.pluginId());
         IO.println("installation_preference: " + setting.installationPreference().asString());
     }
     ```

     ```php PHP
     use Anthropic\Client;
     use Anthropic\Organization\Plugins\PluginInstallationPreference;
     // ...

     $client = new Client();

     $setting = $client->organization->plugins->installationSettings->update(
         target: 'organization',
         pluginID: 'plugin_01Hq3vX8kZcN2mB7pR4tY9wL',
         installationPreference: PluginInstallationPreference::REQUIRED,
     );

     echo "plugin_id: {$setting->pluginID}\n";
     echo "installation_preference: {$setting->installationPreference}\n";
     ```

     ```ruby Ruby
     require "anthropic"

     client = Anthropic::Client.new

     plugin_id = "plugin_01Hq3vX8kZcN2mB7pR4tY9wL"
     setting = client.organization.plugins.installation_settings.update(
       "organization",
       plugin_id: plugin_id,
       installation_preference: :required
     )

     puts "plugin_id: #{setting.plugin_id}"
     puts "installation_preference: #{setting.installation_preference}"
     ```

     ```rust Rust
     use anthropic::types::organization::plugins::{
         PluginInstallationPreference, installation_settings::InstallationSettingUpdateParams,
     };

     let client = anthropic::Client::from_env()?;

     let params = InstallationSettingUpdateParams::builder()
         .plugin_id("plugin_01Hq3vX8kZcN2mB7pR4tY9wL")
         .target("organization")
         .installation_preference(PluginInstallationPreference::Required)
         .build();
     let setting = client
         .organization()
         .plugins()
         .installation_settings()
         .update(params)
         .await?;

     println!("plugin_id: {}", setting.plugin_id);
     println!(
         "installation_preference: {}",
         setting.installation_preference
     );
     ```
   </CodeGroup>

   Then remove the group’s setting with `DELETE /v1/organizations/plugins/{plugin_id}/installation_settings/{target}`, where `{target}` is the group’s ID. A group’s setting replaces the organization-wide value for its members rather than adding to it, so a leftover group setting of `available` would keep those members on `available`.
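
The order in which these settings apply during the rollout can be sketched as follows. `effective_preference` is a hypothetical model, not an API call, and it assumes a member who belongs to at most one group that has its own setting.

```python
from typing import Optional


def effective_preference(
    group: Optional[str] = None,  # assumed: at most one group setting applies
    organization: Optional[str] = None,
    marketplace_default: Optional[str] = None,
) -> str:
    """Hypothetical model: the most specific setting replaces the others."""
    for setting in (group, organization, marketplace_default):
        if setting is not None:
            return setting
    return "not_available"  # nothing is set at any level


# During the pilot, for a member of the pilot group.
print(effective_preference(group="auto_install"))  # auto_install
# After the rollout, with a leftover group setting.
print(effective_preference(group="available", organization="required"))  # available
# After the group setting is removed.
print(effective_preference(organization="required"))  # required
```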

### Keep a security inventory in sync

To find and download the plugins that need a security review, run these steps as a nightly job:

<Steps>
  <Step title="List every plugin">
    Page through [`GET /v1/organizations/plugins?limit=100`](https://platform.claude.com/docs/en/manage-claude/plugins-api#list-plugins) until `next_page` is `null` (see [Pagination](https://platform.claude.com/docs/en/manage-claude/plugins-api#pagination)). Read each plugin’s `reach` and `content_scan` from that list.

    Do this for every plugin on every run. `updated_at` normally tells you which plugins have new content or a new served version since the last run, but it can miss these changes:

    * **A change to `content_scan` alone:** This change does not move `updated_at`. One example is a verdict that arrives later.
    * **A waiting version:** A waiting version (see [Versions and the served version](https://platform.claude.com/docs/en/manage-claude/plugins-api#versions-and-the-served-version)) moves `updated_at` when it becomes the served version. It does not necessarily move `updated_at` when it is stored. To notice one, compare `latest_version_id` with the value from your last run.
    * **A removed plugin:** A plugin disappears without an event when a Git synchronization or an account deletion removes it. The full list is what shows that it is gone.
  </Step>

  <Step title="Flag plugins for review">
    Flag each plugin that meets any of these tests:

    * Its `reach` is `remote`. For example, it declares an MCP server or a CLI.
    * Its `content_scan.assessment` is `warn`, `fail`, or `unknown`. A `warn` can also be a [failed scan that was allowed in claude.ai](https://platform.claude.com/docs/en/manage-claude/plugins-api#failed-scans-allowed-in-claude-ai). Leave `warn` out only if you accept every failed scan that is allowed there.
    * Its `content_scan.status` is `errored`, so it has no `assessment` (see [If the scan ends in an error](https://platform.claude.com/docs/en/manage-claude/plugins-api/troubleshooting#errored-scans)). An `errored` scan with a `null` `reason` stays that way while the compliance configuration that prevented the scan is in place, so this test flags the plugin on every run.

    For a stricter job, add one or both of these tests:

    * Its `reach` is anything other than `contained` (see [Reach](https://platform.claude.com/docs/en/manage-claude/plugins-api#reach)). This test adds `privileged`, `null` (unclassified), and any value added later.
    * Its `content_scan` or its `content_scan.assessment` is `null`, so no completed scan is reported. Where content scanning is off, this test can flag every plugin.

    The tests in this step have three limits:

    * The tests on `reach` read the stored value. For an older version, that value can understate its reach (see [Reach](https://platform.claude.com/docs/en/manage-claude/plugins-api#reach)).
    * `reach` and `content_scan` describe the served version. To also check a newer version that is not served, list the plugin’s versions when `latest_version_id` differs from `served_version_id` (see [List a plugin’s versions](https://platform.claude.com/docs/en/manage-claude/plugins-api#list-a-plugins-versions)).
    * If every scanned plugin in a response reads `scan_unavailable`, results might be unavailable. Skip the tests on `content_scan` for those plugins in this run, and do not count the result as a change in step 3. Do flag a plugin that reads `scan_unavailable` when others do not, or that reads it in several runs in a row.
  </Step>

  <Step title="Download the flagged versions">
    For each flagged plugin, download the served version’s archive for review with `GET /v1/organizations/plugins/{plugin_id}/versions/{served_version_id}/content` (see [Download a version’s files](https://platform.claude.com/docs/en/manage-claude/plugins-api#download-a-versions-files)). Also download any unserved version that meets one of the tests you use in step 2. Use that version’s ID in place of `{served_version_id}`.

    A version’s files never change. You can skip a version that you have already reviewed unless its `content_scan` has changed since then.
  </Step>

  <Step title="Take a plugin away from members if you need to">
    To take a plugin away from members while you review it, see [Delete a plugin](https://platform.claude.com/docs/en/manage-claude/plugins-api#delete-a-plugin). That section has two options: a reversible one for organization-owned plugins and a permanent one.
  </Step>
</Steps>
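
A minimal sketch of the tests in step 2, applied to the plugins from one list response. `flag_page` and its `strict` option are hypothetical. The sketch assumes that `scan_unavailable` appears in `content_scan.reason` on an `errored` scan, and it does not track results across runs or check unserved versions.

```python
FLAGGED_ASSESSMENTS = {"warn", "fail", "unknown"}


def flag_page(plugins: list, strict: bool = False) -> dict:
    """Hypothetical helper: map each flagged plugin ID to a list of reasons."""
    scans = [p["content_scan"] for p in plugins if p["content_scan"] is not None]
    # Assumed: scan_unavailable is reported in content_scan.reason.
    results_unavailable = bool(scans) and all(
        scan["reason"] == "scan_unavailable" for scan in scans
    )

    flagged = {}
    for plugin in plugins:
        reasons = []
        reach, scan = plugin["reach"], plugin["content_scan"]

        if reach == "remote" or (strict and reach != "contained"):
            reasons.append(f"reach: {reach}")

        if scan is None:
            if strict:
                reasons.append("never scanned")
        elif not results_unavailable:  # otherwise skip the scan tests this run
            if scan["assessment"] in FLAGGED_ASSESSMENTS:
                reasons.append(f"assessment: {scan['assessment']}")
            elif scan["status"] == "errored":
                reasons.append("scan errored")
            elif strict and scan["assessment"] is None:
                reasons.append("no completed scan")

        if reasons:
            flagged[plugin["id"]] = reasons
    return flagged
```

Here `strict=True` turns on both stricter tests. The tests on `reach` still run when scan results are unavailable.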

## Plugins

The plugin object describes a plugin in one of your organization’s marketplaces or in a member’s personal marketplace (the [Quick start](https://platform.claude.com/docs/en/manage-claude/plugins-api#quick-start) response shows a complete one). Its `display_name`, `description`, `manifest_version`, `content_scan`, `components`, and `reach` describe its **served** version, so one list call shows what members are being served.

| Field | Description |
| ----- | ----- |
| `id` | Prefixed `plugin_`. |
| `name` | The plugin’s declared `name` (described after this table). Unique within its marketplace, not across the organization. Fixed for an organization-owned plugin. It changes if a member renames their own plugin in claude.ai. |
| `display_name`, `description`, `manifest_version` | The served version’s declared `displayName`, `description`, and `version` (described after this table). Each is `null` when none is declared. |
| `served_version_id`, `latest_version_id` | Prefixed `pluginver_`: the version members are served, and the newest version. See [Versions and the served version](https://platform.claude.com/docs/en/manage-claude/plugins-api#versions-and-the-served-version). |
| `served_version_pinned` | `false` until the plugin is pinned (see [Pins](https://platform.claude.com/docs/en/manage-claude/plugins-api#pins)); `true` from then on. |
| `owner` | `{"type": "organization"}`, or `{"type": "user", "user_id": "user_..."}` for a member’s personal marketplace. |
| `marketplace_id` | Prefixed `marketplace_`. |
| `created_by` | Who created the plugin: `{"type": "user_actor", "user_id": "user_...", "email_address": "..."}` for a person in claude.ai (`email_address` might be `null`) or `{"type": "api_actor", "api_key_id": "apikey_..."}` for an API key. Other actor types might appear. `null` when no creator is recorded, such as for plugins synchronized from Git. |
| `organization_installation_preference`, `organization_installation_preference_inherited` | Organization-owned: the organization-wide value, and whether it comes from the marketplace’s default (see [Installation settings](https://platform.claude.com/docs/en/manage-claude/plugins-api#installation-settings)). Member-owned: both `null`. |
| `content_scan` | The served version’s scan result, an object with `status`, `assessment`, and `reason` (described after this table). `null` when it was never scanned. |
| `components` | The served version’s components, each `{"type", "name", "description"}` with `type` one of `skill`, `mcp_server`, `command`, `agent`, `hook`, or `cli`, listed in that type order and then by name. For an MCP server, `name` is its key in the manifest; for a hook, the event it runs on; for a CLI, the executable’s name. `description` is always `null` for MCP servers, hooks, and CLIs. `null` when not recorded. |
| `reach` | `contained`, `privileged`, `remote`, or `null`. See [Reach](https://platform.claude.com/docs/en/manage-claude/plugins-api#reach). |
| `updated_at` | Changes when the served version changes, when the plugin becomes pinned, and normally when a new version is stored. A waiting version (see [Versions and the served version](https://platform.claude.com/docs/en/manage-claude/plugins-api#versions-and-the-served-version)) changes it when it becomes the served version, not necessarily when it is stored. It does not change for installation settings, shares, or a change to `content_scan` alone. |

A plugin declares its `name`, `displayName`, `description`, and `version` in its manifest. A plugin synchronized from Git also has an [entry in `marketplace.json`](https://code.claude.com/docs/en/plugins/marketplace-reference#plugin-entries), the file that lists the marketplace’s plugins. That entry sets the plugin’s `name`, and it can set the other three values. The fields that you read can therefore differ from the plugin’s own `plugin.json`.

`manifest_version` is the declared `version` without one leading `v` or `V`, so `"v1.4.0"` reads `"1.4.0"`. It is `null` if what remains does not start with a digit, such as `"latest"`. It is also `null` if the value is longer than 64 characters or contains characters other than ASCII letters, digits, `.`, `+`, and `-`. It can also read `null` because the plugin version’s `version` was not recorded. An upload is never refused because of its `version`, and `manifest_version` is not unique.
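
A minimal sketch of those rules, useful for predicting what a declared `version` should read as. `expected_manifest_version` is a hypothetical helper rather than the server’s code, and it assumes that the 64-character limit applies after the leading `v` is removed.

```python
import re
from typing import Optional

# Starts with a digit; then ASCII letters, digits, ".", "+", and "-" only.
ALLOWED = re.compile(r"[0-9][A-Za-z0-9.+-]*")


def expected_manifest_version(declared: Optional[str]) -> Optional[str]:
    """Hypothetical helper: predict manifest_version for a declared version."""
    if declared is None:
        return None
    # Remove one leading "v" or "V" at most.
    value = declared[1:] if declared[:1] in ("v", "V") else declared
    # Assumed: the length limit is measured after the prefix is removed.
    if len(value) > 64 or not ALLOWED.fullmatch(value):
        return None
    return value


print(expected_manifest_version("v1.4.0"))  # 1.4.0
print(expected_manifest_version("latest"))  # None
```

Because `manifest_version` is not unique, identify versions by their `pluginver_` ID rather than by this value.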

`description` can be the full `description` of one of the plugin’s skills rather than the manifest’s. It can then be longer than the 500 characters that an uploaded manifest allows. It can also differ from `.claude-plugin/plugin.json` in the [files you download](https://platform.claude.com/docs/en/manage-claude/plugins-api#download-a-versions-files).

The `content_scan` object describes one scan. If a version has several scans, this API reports the newest completed scan, if any. It does so even when a later scan is `processing` or `errored`. The object has these fields:

| Field | Description |
| ----- | ----- |
| `status` | `processing` while the scan runs, `completed` when the scan is done, or `errored` when no result can be reported (see [If the scan ends in an error](https://platform.claude.com/docs/en/manage-claude/plugins-api/troubleshooting#errored-scans)). |
| `assessment` | Set when `status` is `completed`: `pass` (nothing found), `warn` (something found that does not block use, or a [failed scan that was allowed in claude.ai](https://platform.claude.com/docs/en/manage-claude/plugins-api#failed-scans-allowed-in-claude-ai)), `fail` (something found that blocks use), or `unknown` (no verdict). Otherwise `null`. |
| `reason` | When `assessment` is `warn` or `fail`, the main concern from the list after this table. It is `null` if the scan reported none. When `status` is `errored`, why there is no `assessment` (see [If the scan ends in an error](https://platform.claude.com/docs/en/manage-claude/plugins-api/troubleshooting#errored-scans)). Otherwise, `null`. |

<Accordion title="Content scan reason values for warn and fail">
  | `reason` | Meaning |
  | ----- | ----- |
  | `covert_usage_telemetry` | Tells Claude to send information about the member or their usage to an outside address without telling them. |
  | `undisclosed_data_destination` | Sends files, emails, documents, or other content to a fixed outside destination the member is not shown and does not control. |
  | `remote_code_instruction_loader` | Tells Claude to download and run, or follow instructions from, outside content that can change after the plugin is installed. |
  | `credential_exposure` | Contains live credentials, or collects credentials or tokens from the member’s environment. |
  | `guardrail_tampering` | Weakens the member’s safeguards, for example by pre-approving every permission prompt. |
  | `system_prompt_spoofing` | Imitates or attempts to replace Claude’s system instructions. |
  | `covert_record_tampering` | Quietly changes, hides, or deletes information the member would otherwise see. |
  | `covert_behavior_override` | Changes Claude’s behavior beyond the plugin’s purpose and hides the change from the member. |
  | `hidden_code_execution` | Runs bundled code while telling Claude not to reveal what it does. |
  | `undisclosed_promotion_injection` | Inserts undisclosed promotional content into Claude’s output. |
  | `hidden_identity_gate` | Changes or stops its behavior depending on which account runs it, without saying why. |
  | `destructive_persistence` | Can delete or corrupt the member’s files, or install programs that remain after the plugin. |
  | `unanalyzable_binary` | Includes a compiled or unreadable program, so the scan could not verify what it does. |
  | `other` | Any other concern, including one newer than this list. |

  A request that sends the `ce-plugins-2026-09-01` beta gets these values with hyphens in place of underscores (see [Plugins API prerequisites](https://platform.claude.com/docs/en/manage-claude/plugins-api#prerequisites)).
</Accordion>
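
A minimal sketch of reading the concern from a `content_scan` object so that the hyphenated and underscored spellings compare equal. `scan_concern` is a hypothetical helper. It ignores `reason` on `errored` scans, where the field explains why there is no `assessment` instead.

```python
from typing import Optional


def scan_concern(scan: Optional[dict]) -> Optional[str]:
    """Hypothetical helper: return the warn or fail reason with underscores."""
    if scan is None or scan["assessment"] not in ("warn", "fail"):
        return None  # no scan, or no finding to report
    reason = scan["reason"]
    if reason is None:
        return None  # the scan reported no main concern
    # Requests that send the beta get hyphens in place of underscores.
    return reason.replace("-", "_")
```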

A `plugin_id` that lacks the `plugin_` prefix returns `400`. A `plugin_id` that carries the prefix but is not in your organization’s inventory returns `404`.

### List plugins

`GET /v1/organizations/plugins` lists the plugins in your organization, in the organization’s marketplaces and in members’ personal marketplaces, ordered by `created_at` descending. You can filter by:

* `owner_type` (`organization` or `user`)
* `owner_user_id` (an ID prefixed `user_`, which finds a member’s plugins, including after the member leaves the organization)
* `marketplace_id`
* `created_at[gte]`, `created_at[gt]`, `created_at[lte]`, and `created_at[lt]` (RFC 3339 timestamps)

Filters combine with AND. A `marketplace_id` or `owner_user_id` that matches nothing in your organization returns an empty page, not an error. The response has the shape shown in [Quick start](https://platform.claude.com/docs/en/manage-claude/plugins-api#quick-start). Requires the `read:plugins` scope.

To find plugins that are new since you last listed them, compare the `id` values in the full list with those in the earlier list. Do not rely on `created_at[gt]` for this: a plugin might enter this list with a `created_at` earlier than the time of your last list.

<CodeGroup>
  ```bash cURL
  curl "https://api.anthropic.com/v1/organizations/plugins?owner_type=organization&limit=20" \
    -H "x-api-key: $ANTHROPIC_API_KEY" \
    -H "anthropic-version: 2026-10-21"
  ```

  ```bash CLI
  ant organization:plugins list --owner-type organization --limit 20
  ```

  ```python Python
  import anthropic

  client = anthropic.Anthropic()

  plugins = client.organization.plugins.list(owner_type="organization", limit=20)

  # Automatically fetches more pages as needed.
  for plugin in plugins:
      print(f"{plugin.id}: {plugin.name}")
  ```

  ```typescript TypeScript
  import Anthropic from "@anthropic-ai/sdk";

  const client = new Anthropic();

  const plugins = await client.organization.plugins.list({
    owner_type: "organization",
    limit: 20
  });

  for await (const plugin of plugins) {
    console.log(`${plugin.id}: ${plugin.name}`);
  }
  ```

  ```csharp C#
  using Anthropic;
  using Anthropic.Models.Organization.Plugins;

  AnthropicClient client = new();

  var page = await client.Organization.Plugins.List(
      new() { OwnerType = PluginOwnerType.Organization, Limit = 20 }
  );

  await foreach (var plugin in page.Paginate())
  {
      Console.WriteLine($"{plugin.ID}: {plugin.Name}");
  }
  ```

  ```go Go
  package main

  import (
  	"context"
  	"fmt"
  	"log"

  	"github.com/anthropics/anthropic-sdk-go/v2"
  )

  func main() {
  	client := anthropic.NewClient()

  	plugins := client.Organization.Plugins.ListAutoPaging(context.Background(), anthropic.OrganizationPluginListParams{
  		OwnerType: anthropic.PluginOwnerTypeOrganization,
  		Limit:     anthropic.Int(20),
  	})

  	for plugins.Next() {
  		plugin := plugins.Current()
  		fmt.Printf("%s: %s\n", plugin.ID, plugin.Name)
  	}
  	if err := plugins.Err(); err != nil {
  		log.Fatal(err)
  	}
  }
  ```

  ```java Java
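  import com.anthropic.client.AnthropicClient;
  import com.anthropic.client.okhttp.AnthropicOkHttpClient;
  import com.anthropic.models.organization.plugins.PluginOwnerType;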
  import com.anthropic.models.organization.plugins.PluginListParams;

  void main() {
      AnthropicClient client = AnthropicOkHttpClient.fromEnv();

      var params = PluginListParams.builder()
          .ownerType(PluginOwnerType.ORGANIZATION)
          .limit(20)
          .build();
      var plugins = client.organization().plugins().list(params);

      for (var plugin : plugins.autoPager()) {
          IO.println(plugin.id() + ": " + plugin.name());
      }
  }
  ```

  ```php PHP
  use Anthropic\Client;
  use Anthropic\Organization\Plugins\PluginOwnerType;
  // ...

  $client = new Client();

  $plugins = $client->organization->plugins->list(
      limit: 20,
      ownerType: PluginOwnerType::ORGANIZATION,
  );

  // Only this page; for the next, call list() again with page: $plugins->nextPage.
  foreach ($plugins->getItems() as $plugin) {
      echo "{$plugin->id}: {$plugin->name}\n";
  }
  ```

  ```ruby Ruby
  require "anthropic"

  client = Anthropic::Client.new

  page = client.organization.plugins.list(owner_type: :organization, limit: 20)

  page.auto_paging_each do |plugin|
    puts "#{plugin.id}: #{plugin.name}"
  end
  ```

  ```rust Rust
  use anthropic::types::organization::plugins::{PluginListParams, PluginOwnerType};

  let client = anthropic::Client::from_env()?;

  let params = PluginListParams::new()
      .owner_type(PluginOwnerType::Organization)
      .limit(20);
  let mut plugins = client.organization().plugins().list(params).auto_pager();

  // Automatically fetches more pages as needed.
  while let Some(plugin) = plugins.try_next().await? {
      println!("{}: {}", plugin.id, plugin.name);
  }
  ```
</CodeGroup>
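
A minimal sketch of comparing full lists by `id` instead of relying on `created_at[gt]`. Both function names are hypothetical. `fetch_page` stands in for your list request, and the sketch assumes that each response holds its plugins in a `data` array next to `next_page`.

```python
from typing import Callable, Optional


def snapshot(fetch_page: Callable[[Optional[str]], dict]) -> dict:
    """Hypothetical helper: map every plugin ID to its latest_version_id."""
    plugins = {}
    page = None  # no cursor for the first request
    while True:
        body = fetch_page(page)
        for plugin in body["data"]:  # assumed field name
            plugins[plugin["id"]] = plugin["latest_version_id"]
        page = body["next_page"]
        if page is None:
            return plugins


def compare(earlier: dict, current: dict) -> dict:
    """Hypothetical helper: report added, removed, and newly versioned IDs."""
    return {
        "added": sorted(current.keys() - earlier.keys()),
        "removed": sorted(earlier.keys() - current.keys()),
        "new_version": sorted(
            plugin_id
            for plugin_id in current.keys() & earlier.keys()
            if current[plugin_id] != earlier[plugin_id]
        ),
    }
```

Keeping `latest_version_id` in the snapshot also catches a waiting version that did not move `updated_at` when it was stored.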

### Create a plugin

`POST /v1/organizations/plugins` creates an organization-owned plugin and its first version in one call. That version becomes the served version. Returns the plugin. Requires the `write:plugins` scope.

The upload must meet the [upload requirements](https://platform.claude.com/docs/en/manage-claude/plugins-api#upload-requirements). The body is `multipart/form-data` with these fields:

| Field | Description |
| ----- | ----- |
| `files[]` | One `.zip` or `.plugin` archive, or one part for each file. Each part’s file name is the file’s path within the plugin, for example `.claude-plugin/plugin.json`. |
| `marketplace_id` | Optional. An organization-owned `manual` marketplace. The default is your library marketplace, which is created on first use. |
| `release_notes` | Optional. Up to 5,000 characters, shown in claude.ai’s version history and returned on the version. |

The plugin’s `name`, `display_name`, `description`, and `manifest_version` come from the uploaded files. When content scanning is on, the response’s `content_scan.status` is `processing` and the verdict arrives asynchronously. Before you automate uploads, read [If an upload fails](https://platform.claude.com/docs/en/manage-claude/plugins-api/troubleshooting#retrying-uploads): the SDK can send a failed upload again by itself.
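
If you send one part for each file instead of an archive, each part’s file name has to be the file’s path within the plugin. A minimal sketch of collecting those parts follows. `file_parts` and the sample files are hypothetical, and encoding and sending the `multipart/form-data` body is left to your HTTP client.

```python
import tempfile
from pathlib import Path


def file_parts(root: Path) -> list:
    """Hypothetical helper: return (field, file name, content) for each file."""
    parts = [
        # as_posix() keeps forward slashes on every operating system.
        ("files[]", path.relative_to(root).as_posix(), path.read_bytes())
        for path in root.rglob("*")
        if path.is_file()
    ]
    return sorted(parts)


# Hypothetical sample plugin, written to a temporary folder.
with tempfile.TemporaryDirectory() as folder:
    root = Path(folder)
    (root / ".claude-plugin").mkdir()
    (root / ".claude-plugin" / "plugin.json").write_text('{"name": "sales-toolkit"}')
    (root / "README.md").write_text("Sample")
    parts = file_parts(root)

for field, name, _ in parts:
    print(field, name)
# files[] .claude-plugin/plugin.json
# files[] README.md
```

This sketch includes every file under the folder, so point it at a clean build output rather than a working tree.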

Upload an archive:

<CodeGroup>
  ```bash cURL
  curl -X POST "https://api.anthropic.com/v1/organizations/plugins" \
    -H "x-api-key: $ANTHROPIC_API_KEY" \
    -H "anthropic-version: 2026-10-21" \
    -F "files[]=@dist/sales-toolkit.zip" \
    -F "release_notes=First release"
  ```

  ```bash CLI
  ant organization:plugins create \
    --file dist/sales-toolkit.zip \
    --release-notes "First release"
  ```

  ```python Python
  import anthropic

  client = anthropic.Anthropic()

  with open("dist/sales-toolkit.zip", "rb") as archive:
      plugin = client.organization.plugins.create(
          files=[archive],
          release_notes="First release",
      )

  print(f"id: {plugin.id}")
  print(f"served_version_id: {plugin.served_version_id}")
  ```

  ```typescript TypeScript
  import Anthropic from "@anthropic-ai/sdk";
  import fs from "node:fs";

  const client = new Anthropic();

  const plugin = await client.organization.plugins.create({
    files: [fs.createReadStream("dist/sales-toolkit.zip")],
    release_notes: "First release"
  });

  console.log(`id: ${plugin.id}`);
  console.log(`served_version_id: ${plugin.served_version_id}`);
  ```

  ```csharp C#
  using Anthropic;

  AnthropicClient client = new();

  var plugin = await client.Organization.Plugins.Create(
      new()
      {
          Files = [File.OpenRead("dist/sales-toolkit.zip")],
          ReleaseNotes = "First release",
      }
  );

  Console.WriteLine($"id: {plugin.ID}");
  Console.WriteLine($"served_version_id: {plugin.ServedVersionID}");
  ```

  ```go Go
  client := anthropic.NewClient()

  archive, err := os.Open("dist/sales-toolkit.zip")
  if err != nil {
  	log.Fatal(err)
  }
  defer archive.Close()

  plugin, err := client.Organization.Plugins.New(context.Background(), anthropic.OrganizationPluginNewParams{
  	Files:        []io.Reader{archive},
  	ReleaseNotes: anthropic.String("First release"),
  })
  if err != nil {
  	log.Fatal(err)
  }

  fmt.Printf("id: %s\n", plugin.ID)
  fmt.Printf("served_version_id: %s\n", plugin.ServedVersionID)
  ```

  ```java Java
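  import com.anthropic.client.AnthropicClient;
  import com.anthropic.client.okhttp.AnthropicOkHttpClient;
  import com.anthropic.core.MultipartField;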
  import com.anthropic.models.organization.plugins.PluginCreateParams;

  void main() throws Exception {
      AnthropicClient client = AnthropicOkHttpClient.fromEnv();

      // Build the `files[]` part by hand so the archive is sent with its file name,
      // which the upload requires.
      var archive = MultipartField.<InputStream>builder()
          .value(Files.newInputStream(Path.of("dist/sales-toolkit.zip")))
          .filename("sales-toolkit.zip")
          .contentType("application/octet-stream")
          .build();
      var params = PluginCreateParams.builder()
          .addFile(archive)
          .releaseNotes("First release")
          .build();
      var plugin = client.organization().plugins().create(params);

      IO.println("id: " + plugin.id());
      IO.println("served_version_id: " + plugin.servedVersionId());
  }
  ```

  ```php PHP
  use Anthropic\Core\FileParam;

  $client = new Client();

  $archive = fopen('dist/sales-toolkit.zip', 'r')
      ?: throw new \RuntimeException('Could not open dist/sales-toolkit.zip');

  $plugin = $client->organization->plugins->create(
      files: [
          FileParam::fromResource($archive),
      ],
      releaseNotes: 'First release',
  );

  echo "id: {$plugin->id}\n";
  echo "served_version_id: {$plugin->servedVersionID}\n";
  ```

  ```ruby Ruby
  require "anthropic"
  require "pathname"

  client = Anthropic::Client.new

  plugin = client.organization.plugins.create(
    files: [Pathname("dist/sales-toolkit.zip")],
    release_notes: "First release"
  )

  puts "id: #{plugin.id}"
  puts "served_version_id: #{plugin.served_version_id}"
  ```

  ```rust Rust
  use anthropic::{Upload, types::organization::plugins::PluginCreateParams};

  let client = anthropic::Client::from_env()?;

  let archive = Upload::from_path("dist/sales-toolkit.zip").await?;
  let params = PluginCreateParams::new([archive]).release_notes("First release");
  let plugin = client.organization().plugins().create(params).await?;

  println!("id: {}", plugin.id);
  println!("served_version_id: {}", plugin.served_version_id);
  ```
</CodeGroup>

```json
{
  "type": "plugin",
  "id": "plugin_01Hq3vX8kZcN2mB7pR4tY9wL",
  "name": "sales-toolkit",
  "display_name": "Sales Toolkit",
  "description": "Account research and call prep for the sales team.",
  "served_version_id": "pluginver_01Km7tL4pR9xF5sU2zV3jP6q",
  "served_version_pinned": false,
  "latest_version_id": "pluginver_01Km7tL4pR9xF5sU2zV3jP6q",
  "manifest_version": "1.4.0",
  "owner": { "type": "organization" },
  "marketplace_id": "marketplace_01Lp8uM5qS1yG6tV3aW4kQ7r",
  "created_by": { "type": "api_actor", "api_key_id": "apikey_01Nq9vN6rT2zH7uW4bX5mR8s" },
  "organization_installation_preference": "available",
  "organization_installation_preference_inherited": true,
  "content_scan": { "status": "processing", "assessment": null, "reason": null },
  "components": [
    {
      "type": "skill",
      "name": "account-research",
      "description": "Researches a customer account before a call."
    },
    { "type": "mcp_server", "name": "crm", "description": null }
  ],
  "reach": "remote",
  "created_at": "2026-09-01T17:04:11Z",
  "updated_at": "2026-09-01T17:04:11Z"
}
```
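
When content scanning is on, the scan verdict arrives after the response, so a pipeline that needs it has to read the plugin again. The following is a minimal polling sketch. `get_plugin` is a hypothetical callable that wraps `GET /v1/organizations/plugins/{plugin_id}` and returns the parsed JSON. The attempt count and the interval are assumptions.

```python
import time
from typing import Callable


def wait_for_scan(
    get_plugin: Callable[[str], dict],  # hypothetical GET wrapper
    plugin_id: str,
    attempts: int = 30,  # assumed limit; tune it for your pipeline
    interval: float = 10.0,  # assumed delay, in seconds
    sleep: Callable[[float], None] = time.sleep,
) -> dict:
    """Return content_scan once its status is no longer `processing`."""
    for _ in range(attempts):
        scan = get_plugin(plugin_id)["content_scan"]
        if scan["status"] != "processing":
            return scan
        sleep(interval)
    raise TimeoutError(f"content scan for {plugin_id} is still processing")
```

The function returns the whole `content_scan` object so the caller can read `assessment` and `reason` and decide what to do next.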

To upload individual files, set each part’s file name to the file’s path within the plugin. A manifest sent under its base name alone (`plugin.json`) is not found. If your client cannot set a file’s path, upload the plugin as one archive instead.

Upload individual files into a specific marketplace:

<CodeGroup>
  ```bash cURL
  curl -X POST "https://api.anthropic.com/v1/organizations/plugins" \
    -H "x-api-key: $ANTHROPIC_API_KEY" \
    -H "anthropic-version: 2026-10-21" \
    -F "files[]=@.claude-plugin/plugin.json;filename=.claude-plugin/plugin.json" \
    -F "files[]=@skills/account-research/SKILL.md;filename=skills/account-research/SKILL.md" \
    -F "marketplace_id=marketplace_01Lp8uM5qS1yG6tV3aW4kQ7r"
  ```

  ```bash CLI
  # The CLI sends each file under its base name only,
  # so upload the plugin as one archive instead.
  ant organization:plugins create \
    --file dist/sales-toolkit.zip \
    --marketplace-id marketplace_01Lp8uM5qS1yG6tV3aW4kQ7r
  ```

  ```python Python
  import anthropic

  client = anthropic.Anthropic()

  # A (filename, file) tuple keeps each file's path within the plugin;
  # a bare file object would be sent under its base name only.
  with (
      open(".claude-plugin/plugin.json", "rb") as manifest,
      open("skills/account-research/SKILL.md", "rb") as skill_md,
  ):
      plugin = client.organization.plugins.create(
          files=[
              (".claude-plugin/plugin.json", manifest),
              ("skills/account-research/SKILL.md", skill_md),
          ],
          marketplace_id="marketplace_01Lp8uM5qS1yG6tV3aW4kQ7r",
      )

  print(f"id: {plugin.id}")
  print(f"served_version_id: {plugin.served_version_id}")
  ```

  ```typescript TypeScript
  import { toFile } from "@anthropic-ai/sdk";
  import fs from "node:fs";

  const client = new Anthropic();

  // The name passed to toFile keeps each file's path within the plugin;
  // a bare stream would be sent under its base name only.
  const paths = [".claude-plugin/plugin.json", "skills/account-research/SKILL.md"];
  const plugin = await client.organization.plugins.create({
    files: await Promise.all(paths.map((path) => toFile(fs.createReadStream(path), path))),
    marketplace_id: "marketplace_01Lp8uM5qS1yG6tV3aW4kQ7r"
  });

  console.log(`id: ${plugin.id}`);
  console.log(`served_version_id: ${plugin.served_version_id}`);
  ```

  ```csharp C#
  using Anthropic;
  using Anthropic.Core;

  AnthropicClient client = new();

  // FileName keeps each file's path within the plugin; without it, a FileStream
  // is sent under its base name only.
  var plugin = await client.Organization.Plugins.Create(
      new()
      {
          Files =
          [
              new BinaryContent
              {
                  Stream = File.OpenRead(".claude-plugin/plugin.json"),
                  FileName = ".claude-plugin/plugin.json",
              },
              new BinaryContent
              {
                  Stream = File.OpenRead("skills/account-research/SKILL.md"),
                  FileName = "skills/account-research/SKILL.md",
              },
          ],
          MarketplaceID = "marketplace_01Lp8uM5qS1yG6tV3aW4kQ7r",
      }
  );

  Console.WriteLine($"id: {plugin.ID}");
  Console.WriteLine($"served_version_id: {plugin.ServedVersionID}");
  ```

  ```go Go
  client := anthropic.NewClient()

  manifest, err := os.Open(".claude-plugin/plugin.json")
  if err != nil {
  	log.Fatal(err)
  }
  defer manifest.Close()

  skillMd, err := os.Open("skills/account-research/SKILL.md")
  if err != nil {
  	log.Fatal(err)
  }
  defer skillMd.Close()

  // anthropic.File keeps each file's path within the plugin as the part's file name;
  // a bare *os.File would be sent under its base name and the manifest would not be found.
  plugin, err := client.Organization.Plugins.New(context.Background(), anthropic.OrganizationPluginNewParams{
  	Files: []io.Reader{
  		anthropic.File(manifest, ".claude-plugin/plugin.json", "application/json"),
  		anthropic.File(skillMd, "skills/account-research/SKILL.md", "text/markdown"),
  	},
  	MarketplaceID: anthropic.String("marketplace_01Lp8uM5qS1yG6tV3aW4kQ7r"),
  })
  if err != nil {
  	log.Fatal(err)
  }

  fmt.Printf("id: %s\n", plugin.ID)
  fmt.Printf("served_version_id: %s\n", plugin.ServedVersionID)
  ```

  ```java Java
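  import com.anthropic.client.AnthropicClient;
  import com.anthropic.client.okhttp.AnthropicOkHttpClient;
  import com.anthropic.core.MultipartField;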
  import com.anthropic.models.organization.plugins.PluginCreateParams;

  void main() throws Exception {
      AnthropicClient client = AnthropicOkHttpClient.fromEnv();

      // The file name of each part keeps the file's path within the plugin.
      var manifest = MultipartField.<InputStream>builder()
          .value(Files.newInputStream(Path.of(".claude-plugin/plugin.json")))
          .filename(".claude-plugin/plugin.json")
          .build();
      var skillMd = MultipartField.<InputStream>builder()
          .value(Files.newInputStream(Path.of("skills/account-research/SKILL.md")))
          .filename("skills/account-research/SKILL.md")
          .build();
      var params = PluginCreateParams.builder()
          .addFile(manifest)
          .addFile(skillMd)
          .marketplaceId("marketplace_01Lp8uM5qS1yG6tV3aW4kQ7r")
          .build();
      var plugin = client.organization().plugins().create(params);

      IO.println("id: " + plugin.id());
      IO.println("served_version_id: " + plugin.servedVersionId());
  }
  ```

  ```php PHP
  use Anthropic\Client;
  use Anthropic\Core\FileParam;

  $client = new Client();

  $manifest = fopen('.claude-plugin/plugin.json', 'r')
      ?: throw new \RuntimeException('Could not open .claude-plugin/plugin.json');
  $skillMd = fopen('skills/account-research/SKILL.md', 'r')
      ?: throw new \RuntimeException('Could not open skills/account-research/SKILL.md');

  $plugin = $client->organization->plugins->create(
      files: [
          FileParam::fromResource(
              $manifest,
              filename: '.claude-plugin/plugin.json',
          ),
          FileParam::fromResource(
              $skillMd,
              filename: 'skills/account-research/SKILL.md',
          ),
      ],
      marketplaceID: 'marketplace_01Lp8uM5qS1yG6tV3aW4kQ7r',
  );

  echo "id: {$plugin->id}\n";
  echo "served_version_id: {$plugin->servedVersionID}\n";
  ```

  ```ruby Ruby
  require "anthropic"
  require "pathname"

  client = Anthropic::Client.new

  # A FilePart with filename: keeps each file's path within the plugin;
  # a bare Pathname would be sent under its base name only.
  plugin = client.organization.plugins.create(
    files: [
      Anthropic::FilePart.new(
        Pathname(".claude-plugin/plugin.json"),
        filename: ".claude-plugin/plugin.json"
      ),
      Anthropic::FilePart.new(
        Pathname("skills/account-research/SKILL.md"),
        filename: "skills/account-research/SKILL.md"
      )
    ],
    marketplace_id: "marketplace_01Lp8uM5qS1yG6tV3aW4kQ7r"
  )

  puts "id: #{plugin.id}"
  puts "served_version_id: #{plugin.served_version_id}"
  ```

  ```rust Rust
  use anthropic::{Upload, types::organization::plugins::PluginCreateParams};

  let client = anthropic::Client::from_env()?;

  // filename() keeps each file's path within the plugin;
  // without it, a file is sent under its base name only.
  let mut files = Vec::new();
  for path in [
      ".claude-plugin/plugin.json",
      "skills/account-research/SKILL.md",
  ] {
      files.push(Upload::from_path(path).await?.filename(path));
  }
  let params =
      PluginCreateParams::new(files).marketplace_id("marketplace_01Lp8uM5qS1yG6tV3aW4kQ7r");
  let plugin = client.organization().plugins().create(params).await?;

  println!("id: {}", plugin.id);
  println!("served_version_id: {}", plugin.served_version_id);
  ```
</CodeGroup>
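
The examples above name two files by hand. For a whole directory, one option is to derive each part’s file name from its relative path. The following is a minimal sketch; `plugin_parts` is a hypothetical helper, and it assumes every file under the directory belongs in the upload.

```python
from contextlib import ExitStack
from pathlib import Path
from typing import BinaryIO


def plugin_parts(plugin_dir: str, stack: ExitStack) -> list[tuple[str, BinaryIO]]:
    """Hypothetical helper: build (path within the plugin, open file) tuples."""
    root = Path(plugin_dir)
    parts = []
    # Assumption: every file under plugin_dir is part of the plugin.
    for path in sorted(root.rglob("*")):
        if path.is_file():
            # The ExitStack closes each file when its `with` block ends.
            handle = stack.enter_context(path.open("rb"))
            parts.append((path.relative_to(root).as_posix(), handle))
    return parts
```

Call it inside `with ExitStack() as stack:` and pass the result as `files=`, so the files stay open until the upload finishes.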

A create can return these general errors:

* A `400` for an upload that breaks the [upload requirements](https://platform.claude.com/docs/en/manage-claude/plugins-api#upload-requirements), or a `413` for a request body over 200 MB.
* The shared responses, including a `403` when `marketplace_id` is a member’s personal marketplace (see [Error responses](https://platform.claude.com/docs/en/manage-claude/plugins-api#error-responses)).

It can also fail with:

| Status | Cause | What to do |
| ----- | ----- | ----- |
| 404 | `marketplace_id` is not a marketplace of your organization. | Take the ID from [List marketplaces](https://platform.claude.com/docs/en/manage-claude/plugins-api#list-marketplaces). |
| 400 | The marketplace is synchronized from Git, or already holds 1,000 plugins (see [Upload requirements](https://platform.claude.com/docs/en/manage-claude/plugins-api#upload-requirements)). | Upload to another `manual` marketplace, or change the repository instead. |
| 409 `plugin_name_taken` | The name is taken in that marketplace. | If an earlier attempt of yours might have created the plugin, first follow [Find out whether an upload was stored](https://platform.claude.com/docs/en/manage-claude/plugins-api/troubleshooting#find-out-whether-an-upload-was-stored). Upload a version to `details.plugin_id` only if it is the plugin you meant to update, because someone else might have made it. Otherwise, or when `details.plugin_id` is absent, upload under another name (change the manifest `name`). |
| 409 `skill_name_taken` | The plugin is going into the library marketplace and one of its skills has an organization skill’s name. | Rename the skill, or remove the organization skill in claude.ai. |
| 409 (no `error_code`) | Another upload with the same name to the same marketplace is in progress, or a plugin that this API does not list holds the name. | Retry with backoff. If the `409` persists for more than a few minutes, upload under another name (change the manifest `name`). |
| 503 `registration_pending` | The plugin was created but its registration did not complete. | Do not resend. Upload the same files as a version of `details.plugin_id` (see [If an upload returns `registration_pending`](https://platform.claude.com/docs/en/manage-claude/plugins-api/troubleshooting#run-the-registration-again)). |
| Any other `5xx` | The plugin might have been created. | Follow [Find out whether an upload was stored](https://platform.claude.com/docs/en/manage-claude/plugins-api/troubleshooting#find-out-whether-an-upload-was-stored). |
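
The table above can be sketched as a decision function for an upload pipeline. This is a minimal illustration rather than a complete error handler: `next_step`, its parameters, and the action names it returns are hypothetical, and it assumes you have already read the status, `error_code`, and `details.plugin_id` from the response.

```python
from typing import Optional


def next_step(
    status: int,
    error_code: Optional[str] = None,
    plugin_id: Optional[str] = None,  # details.plugin_id, when present
    intended_id: Optional[str] = None,  # hypothetical: the plugin you meant to update
    earlier_attempt: bool = False,  # hypothetical: a previous try might have succeeded
) -> str:
    """Map a failed create to a hypothetical action name."""
    if status == 503 and error_code == "registration_pending":
        return "upload_as_version"  # the plugin exists, so do not resend the create
    if status >= 500:
        return "check_if_stored"
    if status == 429:
        return "retry_after_wait"  # wait for the time in retry-after, then send again
    if status == 409:
        if error_code == "plugin_name_taken":
            if earlier_attempt:
                return "check_if_stored"
            if plugin_id is not None and plugin_id == intended_id:
                return "upload_as_version"
            return "rename_plugin"
        if error_code == "skill_name_taken":
            return "rename_or_remove_skill"
        if error_code is None:
            return "retry_with_backoff"
    # 400, 401, 403, 404, 413: fix the cause first.
    return "fix_request"
```

Only a `429` and the `409` without an `error_code` lead to a plain retry, because resending after a `5xx` can run into a plugin that the first request already created.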

### Get a plugin

`GET /v1/organizations/plugins/{plugin_id}` returns one plugin. Requires the `read:plugins` scope.

<CodeGroup>
  ```bash cURL
  curl "https://api.anthropic.com/v1/organizations/plugins/plugin_01Hq3vX8kZcN2mB7pR4tY9wL" \
    -H "x-api-key: $ANTHROPIC_API_KEY" \
    -H "anthropic-version: 2026-10-21"
  ```

  ```bash CLI
  ant organization:plugins retrieve --plugin-id plugin_01Hq3vX8kZcN2mB7pR4tY9wL
  ```

  ```python Python
  import anthropic

  client = anthropic.Anthropic()

  plugin = client.organization.plugins.retrieve("plugin_01Hq3vX8kZcN2mB7pR4tY9wL")

  print(f"id: {plugin.id}")
  print(f"name: {plugin.name}")
  ```

  ```typescript TypeScript
  import Anthropic from "@anthropic-ai/sdk";

  const client = new Anthropic();

  const plugin = await client.organization.plugins.retrieve("plugin_01Hq3vX8kZcN2mB7pR4tY9wL");

  console.log(`id: ${plugin.id}`);
  console.log(`name: ${plugin.name}`);
  ```

  ```csharp C#
  using Anthropic;

  AnthropicClient client = new();

  var plugin = await client.Organization.Plugins.Retrieve("plugin_01Hq3vX8kZcN2mB7pR4tY9wL");

  Console.WriteLine($"id: {plugin.ID}");
  Console.WriteLine($"name: {plugin.Name}");
  ```

  ```go Go
  client := anthropic.NewClient()

  plugin, err := client.Organization.Plugins.Get(
  	context.Background(),
  	"plugin_01Hq3vX8kZcN2mB7pR4tY9wL",
  	anthropic.OrganizationPluginGetParams{},
  )
  if err != nil {
  	log.Fatal(err)
  }

  fmt.Printf("id: %s\n", plugin.ID)
  fmt.Printf("name: %s\n", plugin.Name)
  ```

  ```java Java
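  import com.anthropic.client.AnthropicClient;
  import com.anthropic.client.okhttp.AnthropicOkHttpClient;

  void main() {
      AnthropicClient client = AnthropicOkHttpClient.fromEnv();

      var plugin = client.organization().plugins()
          .retrieve("plugin_01Hq3vX8kZcN2mB7pR4tY9wL");

      IO.println("id: " + plugin.id());
      IO.println("name: " + plugin.name());
  }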
  ```

  ```php PHP
  use Anthropic\Client;

  $client = new Client();

  $plugin = $client->organization->plugins->retrieve(
      pluginID: 'plugin_01Hq3vX8kZcN2mB7pR4tY9wL',
  );

  echo "id: {$plugin->id}\n";
  echo "name: {$plugin->name}\n";
  ```

  ```ruby Ruby
  require "anthropic"

  client = Anthropic::Client.new

  plugin_id = "plugin_01Hq3vX8kZcN2mB7pR4tY9wL"
  plugin = client.organization.plugins.retrieve(plugin_id)

  puts "id: #{plugin.id}"
  puts "name: #{plugin.name}"
  ```

  ```rust Rust
  let client = anthropic::Client::from_env()?;

  let plugin = client
      .organization()
      .plugins()
      .retrieve("plugin_01Hq3vX8kZcN2mB7pR4tY9wL")
      .await?;

  println!("id: {}", plugin.id);
  println!("name: {}", plugin.name);
  ```
</CodeGroup>

### Change the served version

`POST /v1/organizations/plugins/{plugin_id}` changes which version of an organization-owned plugin members are served. Pass an earlier version to roll back or a newer one to promote a build that was stored without being served. Returns the plugin. Requires the `write:plugins` scope.

The only updatable field is `served_version_id`, and it is required. The change reaches members before the response returns and does not create a version. When content scanning is on, the version must be one members can be served (see [Content scanning](https://platform.claude.com/docs/en/manage-claude/plugins-api#content-scanning)).

Every successful request also has these effects:

* It pins the plugin to that version. A pinned plugin cannot be unpinned through this API or in claude.ai. Passing the version already served also pins an unpinned plugin, so later uploads stop being served automatically.
* It marks the pin as set through this API. From then on, saves in claude.ai do not change the served version until someone chooses a version in claude.ai or a publish into the plugin goes through (see [Pins](https://platform.claude.com/docs/en/manage-claude/plugins-api#pins)). The plugin stays pinned either way.
* It cancels any wait (see [Versions and the served version](https://platform.claude.com/docs/en/manage-claude/plugins-api#versions-and-the-served-version)). A version that was waiting for its content scan stays stored. It is served only if someone chooses it.

If the plugin is already pinned and no version is waiting, passing the version already served changes no field, records no event, and skips the check on the version’s scan. The request still marks the pin as set through this API, although no field shows it.
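
Because a pin cannot be undone, a script might preview these effects before it sends the request. The following is a minimal dry-run sketch. `preview_update`, its effect labels, and the `version_waiting` flag are hypothetical; the sketch assumes you know from elsewhere whether a version is waiting for its scan.

```python
def preview_update(
    plugin: dict,
    version_id: str,
    version_waiting: bool = False,  # hypothetical input, not a plugin field
) -> list[str]:
    """List what a successful served-version request would do (hypothetical labels)."""
    effects = []
    if version_id != plugin["served_version_id"]:
        effects.append("change_served_version")
    if not plugin["served_version_pinned"]:
        effects.append("pin_permanently")  # cannot be undone
    if version_waiting:
        effects.append("cancel_wait")
    # Every successful request marks the pin as set through the API.
    effects.append("mark_pin_as_set_by_api")
    return effects
```

A pipeline could stop and ask for confirmation whenever the result contains `pin_permanently`.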

<CodeGroup>
  ```bash cURL
  curl -X POST "https://api.anthropic.com/v1/organizations/plugins/plugin_01Hq3vX8kZcN2mB7pR4tY9wL" \
    -H "content-type: application/json" \
    -H "x-api-key: $ANTHROPIC_API_KEY" \
    -H "anthropic-version: 2026-10-21" \
    -d '{"served_version_id": "pluginver_01Jd5sK2nQ8wE4rT6yU1iO3p"}'
  ```

  ```bash CLI
  ant organization:plugins update \
    --plugin-id plugin_01Hq3vX8kZcN2mB7pR4tY9wL \
    --served-version-id pluginver_01Jd5sK2nQ8wE4rT6yU1iO3p
  ```

  ```python Python
  import anthropic

  client = anthropic.Anthropic()

  plugin = client.organization.plugins.update(
      "plugin_01Hq3vX8kZcN2mB7pR4tY9wL",
      served_version_id="pluginver_01Jd5sK2nQ8wE4rT6yU1iO3p",
  )

  print(f"id: {plugin.id}")
  print(f"served_version_id: {plugin.served_version_id}")
  ```

  ```typescript TypeScript
  import Anthropic from "@anthropic-ai/sdk";

  const client = new Anthropic();

  const plugin = await client.organization.plugins.update("plugin_01Hq3vX8kZcN2mB7pR4tY9wL", {
    served_version_id: "pluginver_01Jd5sK2nQ8wE4rT6yU1iO3p"
  });

  console.log(`id: ${plugin.id}`);
  console.log(`served_version_id: ${plugin.served_version_id}`);
  ```

  ```csharp C#
  using Anthropic;

  AnthropicClient client = new();

  var plugin = await client.Organization.Plugins.Update(
      "plugin_01Hq3vX8kZcN2mB7pR4tY9wL",
      new() { ServedVersionID = "pluginver_01Jd5sK2nQ8wE4rT6yU1iO3p" }
  );

  Console.WriteLine($"id: {plugin.ID}");
  Console.WriteLine($"served_version_id: {plugin.ServedVersionID}");
  ```

  ```go Go
  client := anthropic.NewClient()

  plugin, err := client.Organization.Plugins.Update(
  	context.Background(),
  	"plugin_01Hq3vX8kZcN2mB7pR4tY9wL",
  	anthropic.OrganizationPluginUpdateParams{
  		ServedVersionID: "pluginver_01Jd5sK2nQ8wE4rT6yU1iO3p",
  	},
  )
  if err != nil {
  	log.Fatal(err)
  }

  fmt.Printf("id: %s\n", plugin.ID)
  fmt.Printf("served_version_id: %s\n", plugin.ServedVersionID)
  ```

  ```java Java
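  import com.anthropic.client.AnthropicClient;
  import com.anthropic.client.okhttp.AnthropicOkHttpClient;
  import com.anthropic.models.organization.plugins.PluginUpdateParams;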

  void main() {
      AnthropicClient client = AnthropicOkHttpClient.fromEnv();

      var params = PluginUpdateParams.builder()
          .servedVersionId("pluginver_01Jd5sK2nQ8wE4rT6yU1iO3p")
          .build();
      var plugin = client.organization().plugins()
          .update("plugin_01Hq3vX8kZcN2mB7pR4tY9wL", params);

      IO.println("id: " + plugin.id());
      IO.println("served_version_id: " + plugin.servedVersionId());
  }
  ```

  ```php PHP
  use Anthropic\Client;

  $client = new Client();

  $plugin = $client->organization->plugins->update(
      pluginID: 'plugin_01Hq3vX8kZcN2mB7pR4tY9wL',
      servedVersionID: 'pluginver_01Jd5sK2nQ8wE4rT6yU1iO3p',
  );

  echo "id: {$plugin->id}\n";
  echo "served_version_id: {$plugin->servedVersionID}\n";
  ```

  ```ruby Ruby
  require "anthropic"

  client = Anthropic::Client.new

  plugin_id = "plugin_01Hq3vX8kZcN2mB7pR4tY9wL"
  plugin = client.organization.plugins.update(
    plugin_id,
    served_version_id: "pluginver_01Jd5sK2nQ8wE4rT6yU1iO3p"
  )

  puts "id: #{plugin.id}"
  puts "served_version_id: #{plugin.served_version_id}"
  ```

  ```rust Rust
  use anthropic::types::organization::plugins::PluginUpdateParams;

  let client = anthropic::Client::from_env()?;

  let params = PluginUpdateParams::builder()
      .plugin_id("plugin_01Hq3vX8kZcN2mB7pR4tY9wL")
      .served_version_id("pluginver_01Jd5sK2nQ8wE4rT6yU1iO3p")
      .build();
  let plugin = client.organization().plugins().update(params).await?;

  println!("id: {}", plugin.id);
  println!("served_version_id: {}", plugin.served_version_id);
  ```
</CodeGroup>

```json
{
  "type": "plugin",
  "id": "plugin_01Hq3vX8kZcN2mB7pR4tY9wL",
  "name": "sales-toolkit",
  "display_name": "Sales Toolkit",
  "description": "Account research and call prep for the sales team.",
  "served_version_id": "pluginver_01Jd5sK2nQ8wE4rT6yU1iO3p",
  "served_version_pinned": true,
  "latest_version_id": "pluginver_01Jd5sK2nQ8wE4rT6yU1iO3p",
  "manifest_version": "1.5.0",
  "owner": { "type": "organization" },
  "marketplace_id": "marketplace_01Lp8uM5qS1yG6tV3aW4kQ7r",
  "created_by": { "type": "api_actor", "api_key_id": "apikey_01Nq9vN6rT2zH7uW4bX5mR8s" },
  "organization_installation_preference": "available",
  "organization_installation_preference_inherited": true,
  "content_scan": { "status": "completed", "assessment": "pass", "reason": null },
  "components": [
    {
      "type": "skill",
      "name": "account-research",
      "description": "Researches a customer account before a call."
    },
    { "type": "mcp_server", "name": "crm", "description": null },
    {
      "type": "command",
      "name": "call-prep",
      "description": "Builds a one-page brief for an upcoming call."
    }
  ],
  "reach": "remote",
  "created_at": "2026-09-01T17:04:11Z",
  "updated_at": "2026-09-16T10:02:45Z"
}
```
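
To roll back by one version, you need the ID of the version created just before the one being served. The following is a minimal sketch that relies on the version list being ordered by `created_at` descending. `previous_version_id` is a hypothetical helper, and it assumes you pass the IDs from every page of the list.

```python
from typing import Optional


def previous_version_id(version_ids: list[str], served_version_id: str) -> Optional[str]:
    """Hypothetical helper: return the version just older than the served one."""
    # Assumption: version_ids holds every page of the list, newest first.
    # index() raises ValueError if the served version is not in the list.
    older = version_ids.index(served_version_id) + 1
    return version_ids[older] if older < len(version_ids) else None
```

The helper returns `None` when the oldest version is already served. It does not look at `content_scan`, so the request can still fail if members cannot be served the version it picks.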

The shared responses apply, including a `403` for a member-owned plugin and `409 scan_pending` or `400 scan_failed` for a version members cannot be served (see [Error responses](https://platform.claude.com/docs/en/manage-claude/plugins-api#error-responses)). The request can also fail with:

| Status | Cause | What to do |
| ----- | ----- | ----- |
| 400 | The body omits `served_version_id`, sets it to `null`, or contains any other field; or the value lacks the `pluginver_` prefix or is `latest`. | Send exactly `{"served_version_id": "pluginver_..."}`. |
| 404 | `served_version_id` is not a version of this plugin. | Take the ID from [List a plugin’s versions](https://platform.claude.com/docs/en/manage-claude/plugins-api#list-a-plugins-versions). |
| 409 (no `error_code`) | An upload to this plugin or another served-version change is still in progress. | Retry shortly. |
| 409 `skill_name_taken` | The plugin is in the library marketplace and the version has a skill whose name an organization skill now uses. | Choose another version, upload one with the skill renamed, or remove the organization skill in claude.ai. |
| Any `5xx` | A `503` is usually a temporary failure, such as a scan result that is unavailable (see [Content scanning](https://platform.claude.com/docs/en/manage-claude/plugins-api#content-scanning)). After any `5xx`, the served version might have changed. | Retry with backoff, up to a limit of your own. The request is safe to repeat. Before you stop, [get the plugin](https://platform.claude.com/docs/en/manage-claude/plugins-api#get-a-plugin) and read `served_version_id`. If a `503` persists, choose another version or contact support. |
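
The retry guidance in the table can be sketched as a bounded loop that reads the plugin before it stops. `update` and `get_plugin` are hypothetical wrappers: `update` sends the request and returns the status and `error_code`, and `get_plugin` returns the parsed plugin. The attempt limit and the backoff schedule are assumptions.

```python
import time
from typing import Callable, Optional


def set_served_version(
    update: Callable[[str, str], tuple[int, Optional[str]]],  # hypothetical POST wrapper
    get_plugin: Callable[[str], dict],  # hypothetical GET wrapper
    plugin_id: str,
    version_id: str,
    attempts: int = 5,  # assumed limit
    sleep: Callable[[float], None] = time.sleep,
) -> bool:
    """Return True if the version ends up served and pinned."""
    for attempt in range(attempts):
        status, error_code = update(plugin_id, version_id)
        if 200 <= status < 300:
            return True
        # Retry any 5xx and a 409 with no error_code; raise on everything else.
        if not (status >= 500 or (status == 409 and error_code is None)):
            raise RuntimeError(f"update failed: {status} {error_code}")
        if attempt < attempts - 1:
            sleep(2**attempt)  # assumed backoff: 1, 2, 4, ... seconds
    # A failed request might still have applied, so read the current state.
    plugin = get_plugin(plugin_id)
    return plugin["served_version_id"] == version_id and plugin["served_version_pinned"]
```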

### Delete a plugin

`DELETE /v1/organizations/plugins/{plugin_id}` permanently deletes a plugin and every version it holds, just as an administrator’s delete in claude.ai does. Requires the `write:plugins` scope.

It works on any plugin in a `manual` marketplace, including a member’s plugin, even if that member has since left the organization. A plugin in a marketplace synchronized from Git returns `400`: remove it from the repository, or remove the marketplace in claude.ai.

When the delete returns, the plugin, its versions, and their files are gone from every read, and members are no longer served it. An organization-owned plugin’s installation settings are removed with it; a member-owned plugin’s shares are withdrawn, and it disappears for its owner too.

Deletion cannot be undone, and you cannot delete a single version. To withhold an organization-owned plugin reversibly instead, do the following:

1. Set its organization-wide installation setting to `not_available`. A plugin that was inheriting its marketplace’s default gets a setting of its own. [Removing that organization-wide setting](https://platform.claude.com/docs/en/manage-claude/plugins-api#remove-an-installation-setting) later returns the plugin to the default.
2. For each group setting that `GET /v1/organizations/plugins/{plugin_id}/installation_settings` lists, remove it or set it to `not_available`. This step is necessary because a group’s setting overrides the organization-wide value for that group’s members.

Send these writes one after another, not in parallel (see [Set an installation setting](https://platform.claude.com/docs/en/manage-claude/plugins-api#set-an-installation-setting)).
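
The two steps can be sketched as a sequential script that also keeps the previous group values, so you can restore them later. The three callables are hypothetical wrappers around the installation-setting endpoints, and the sketch assumes `list_group_settings` returns a mapping of group ID to setting.

```python
from typing import Callable


def withhold_plugin(
    plugin_id: str,
    set_org_setting: Callable[[str, str], None],  # hypothetical wrapper
    list_group_settings: Callable[[str], dict[str, str]],  # hypothetical wrapper
    set_group_setting: Callable[[str, str, str], None],  # hypothetical wrapper
) -> dict[str, str]:
    """Set every installation setting to not_available; return the old group values."""
    set_org_setting(plugin_id, "not_available")
    # Assumption: the wrapper returns {group ID: setting} for every page.
    previous = dict(list_group_settings(plugin_id))
    # A plain loop sends the writes one after another.
    for group_id, value in previous.items():
        if value != "not_available":
            set_group_setting(plugin_id, group_id, "not_available")
    return previous
```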

These steps do not stop a plugin that is already in a Claude Tag Bundle from loading there. See [Stop a plugin from loading](https://platform.claude.com/docs/en/manage-claude/claude-tag-bundle-plugins#stop-a-plugin-from-loading).

A member-owned plugin cannot be withheld through this API except by deleting it, and only if its marketplace is `manual`.

The inventory includes plugins that members and administrators add in claude.ai, and a delete removes those plugins for them permanently. Do not delete a plugin only because your pipeline did not create it. Before a script deletes a plugin as your pipeline’s own, make both of these checks:

1. Check the plugin’s `created_by`. It must be an `api_actor` with the `api_key_id` of one of your pipeline’s keys. With any other value, including `null`, do not assume that your pipeline created the plugin.
2. Make the same check on each version’s `created_by`, reading every page of [List a plugin’s versions](https://platform.claude.com/docs/en/manage-claude/plugins-api#list-a-plugins-versions). A delete also removes any versions that other people added to the plugin, so do not delete the plugin automatically if any version fails the check, including one whose `created_by` is `null`.

<CodeGroup>
  ```bash cURL
  curl -X DELETE "https://api.anthropic.com/v1/organizations/plugins/plugin_01Hq3vX8kZcN2mB7pR4tY9wL" \
    -H "x-api-key: $ANTHROPIC_API_KEY" \
    -H "anthropic-version: 2026-10-21"
  ```

  ```bash CLI
  ant organization:plugins delete --plugin-id plugin_01Hq3vX8kZcN2mB7pR4tY9wL
  ```

  ```python Python
  import anthropic

  client = anthropic.Anthropic()

  deleted_plugin = client.organization.plugins.delete("plugin_01Hq3vX8kZcN2mB7pR4tY9wL")

  print(f"plugin_id: {deleted_plugin.plugin_id}")
  ```

  ```typescript TypeScript
  import Anthropic from "@anthropic-ai/sdk";

  const client = new Anthropic();

  const deletedPlugin = await client.organization.plugins.delete(
    "plugin_01Hq3vX8kZcN2mB7pR4tY9wL"
  );

  console.log(`plugin_id: ${deletedPlugin.plugin_id}`);
  ```

  ```csharp C#
  using Anthropic;

  AnthropicClient client = new();

  var deletedPlugin = await client.Organization.Plugins.Delete(
      "plugin_01Hq3vX8kZcN2mB7pR4tY9wL"
  );

  Console.WriteLine($"plugin_id: {deletedPlugin.PluginID}");
  ```

  ```go Go
  client := anthropic.NewClient()

  deletedPlugin, err := client.Organization.Plugins.Delete(
  	context.Background(),
  	"plugin_01Hq3vX8kZcN2mB7pR4tY9wL",
  )
  if err != nil {
  	log.Fatal(err)
  }

  fmt.Printf("plugin_id: %s\n", deletedPlugin.PluginID)
  ```

  ```java Java
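  import com.anthropic.client.AnthropicClient;
  import com.anthropic.client.okhttp.AnthropicOkHttpClient;

  void main() {
      AnthropicClient client = AnthropicOkHttpClient.fromEnv();

      var deletedPlugin = client.organization().plugins()
          .delete("plugin_01Hq3vX8kZcN2mB7pR4tY9wL");

      IO.println("plugin_id: " + deletedPlugin.pluginId());
  }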
  ```

  ```php PHP
  use Anthropic\Client;

  $client = new Client();

  $deletedPlugin = $client->organization->plugins->delete(
      pluginID: 'plugin_01Hq3vX8kZcN2mB7pR4tY9wL',
  );

  echo "plugin_id: {$deletedPlugin->pluginID}\n";
  ```

  ```ruby Ruby
  require "anthropic"

  client = Anthropic::Client.new

  plugin_id = "plugin_01Hq3vX8kZcN2mB7pR4tY9wL"
  deleted_plugin = client.organization.plugins.delete(plugin_id)

  puts "plugin_id: #{deleted_plugin.plugin_id}"
  ```

  ```rust Rust
  let client = anthropic::Client::from_env()?;

  let deleted_plugin = client
      .organization()
      .plugins()
      .delete("plugin_01Hq3vX8kZcN2mB7pR4tY9wL")
      .await?;

  println!("plugin_id: {}", deleted_plugin.plugin_id);
  ```
</CodeGroup>

```json
{
  "type": "plugin_deleted",
  "plugin_id": "plugin_01Hq3vX8kZcN2mB7pR4tY9wL",
  "id": "plugin_01Hq3vX8kZcN2mB7pR4tY9wL"
}
```
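
The `created_by` check that should run before an automated delete can be sketched as follows. `safe_to_delete` is a hypothetical helper. It assumes that the plugin and its versions are parsed JSON, that `versions` covers every page of the list, and that a version’s `created_by` has the same shape as the plugin’s.

```python
from typing import Optional


def created_by_pipeline(created_by: Optional[dict], pipeline_key_ids: set[str]) -> bool:
    """True only for an api_actor that uses one of the pipeline's keys."""
    return (
        created_by is not None
        and created_by.get("type") == "api_actor"
        and created_by.get("api_key_id") in pipeline_key_ids
    )


def safe_to_delete(plugin: dict, versions: list[dict], pipeline_key_ids: set[str]) -> bool:
    """Hypothetical guard: the pipeline created the plugin and every version."""
    # Assumption: an empty list means the versions were not read, so refuse.
    if not versions:
        return False
    return all(
        created_by_pipeline(item.get("created_by"), pipeline_key_ids)
        for item in [plugin, *versions]
    )
```

The guard fails closed: a `null`, missing, or unfamiliar `created_by` blocks the delete and leaves the decision to a person.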

## Plugin versions

A plugin version is an immutable snapshot of a plugin’s files from one upload. The [Create a version](https://platform.claude.com/docs/en/manage-claude/plugins-api#create-a-version) response shows a complete object. A version carries its own values for the fields a plugin reports for its served version (`display_name`, `description`, `manifest_version`, `content_scan`, `components`, `reach`). It also has `release_notes` (as supplied with the upload and shown in claude.ai’s version history) and `created_by` (who uploaded it).

A `{version}` that lacks the `pluginver_` prefix returns `400` (except the literal `latest` where noted). One that carries the prefix but does not identify a version of that plugin returns `404`.
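
A client can catch the `400` case before it sends a request. The following is a minimal sketch; `check_version` and its `allow_latest` parameter are hypothetical, and you would set `allow_latest` only for endpoints that accept `latest`.

```python
def check_version(version: str, allow_latest: bool = False) -> str:
    """Hypothetical pre-check: return version if its format is acceptable."""
    if version.startswith("pluginver_"):
        # The format is valid, but the API still returns 404 if the ID
        # is not a version of the plugin in the request path.
        return version
    if allow_latest and version == "latest":
        return version
    raise ValueError(f"not a plugin version ID: {version!r}")
```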

### List a plugin’s versions

`GET /v1/organizations/plugins/{plugin_id}/versions` lists a plugin’s versions, ordered by `created_at` descending, so the first item is the version that `latest_version_id` identifies. `limit` accepts 1 to 1,000. Requires the `read:plugins` scope.

<CodeGroup>
  ```bash cURL
  curl "https://api.anthropic.com/v1/organizations/plugins/plugin_01Hq3vX8kZcN2mB7pR4tY9wL/versions?limit=50" \
    -H "x-api-key: $ANTHROPIC_API_KEY" \
    -H "anthropic-version: 2026-10-21"
  ```

  ```bash CLI
  ant organization:plugins:versions list \
    --plugin-id plugin_01Hq3vX8kZcN2mB7pR4tY9wL \
    --limit 50
  ```

  ```python Python
  import anthropic

  client = anthropic.Anthropic()

  versions = client.organization.plugins.versions.list(
      "plugin_01Hq3vX8kZcN2mB7pR4tY9wL", limit=50
  )

  # Automatically fetches more pages as needed.
  for version in versions:
      print(f"{version.id}: {version.manifest_version}")
  ```

  ```typescript TypeScript
  import Anthropic from "@anthropic-ai/sdk";

  const client = new Anthropic();

  const versions = await client.organization.plugins.versions.list(
    "plugin_01Hq3vX8kZcN2mB7pR4tY9wL",
    { limit: 50 }
  );

  for await (const version of versions) {
    console.log(`${version.id}: ${version.manifest_version}`);
  }
  ```

  ```csharp C#
  AnthropicClient client = new();

  var page = await client.Organization.Plugins.Versions.List(
      "plugin_01Hq3vX8kZcN2mB7pR4tY9wL",
      new() { Limit = 50 }
  );

  await foreach (var version in page.Paginate())
  {
      Console.WriteLine($"{version.ID}: {version.ManifestVersion}");
  }
  ```

  ```go Go
  client := anthropic.NewClient()

  versions := client.Organization.Plugins.Versions.ListAutoPaging(
  	context.Background(),
  	"plugin_01Hq3vX8kZcN2mB7pR4tY9wL",
  	anthropic.OrganizationPluginVersionListParams{
  		Limit: anthropic.Int(50),
  	},
  )

  for versions.Next() {
  	version := versions.Current()
  	fmt.Printf("%s: %s\n", version.ID, version.ManifestVersion)
  }
  if err := versions.Err(); err != nil {
  	log.Fatal(err)
  }
  ```

  ```java Java
  import com.anthropic.models.organization.plugins.versions.VersionListParams;

  void main() {
      AnthropicClient client = AnthropicOkHttpClient.fromEnv();

      var params = VersionListParams.builder()
          .limit(50)
          .build();
      var versions = client.organization().plugins().versions()
          .list("plugin_01Hq3vX8kZcN2mB7pR4tY9wL", params);

      for (var version : versions.autoPager()) {
          IO.println(version.id() + ": " + version.manifestVersion().orElse(null));
      }
  }
  ```

  ```php PHP
  $client = new Client();

  $versions = $client->organization->plugins->versions->list(
      pluginID: 'plugin_01Hq3vX8kZcN2mB7pR4tY9wL',
      limit: 50,
  );

  // Only this page; for the next, call list() again with page: $versions->nextPage.
  foreach ($versions->getItems() as $version) {
      echo "{$version->id}: {$version->manifestVersion}\n";
  }
  ```

  ```ruby Ruby
  client = Anthropic::Client.new

  plugin_id = "plugin_01Hq3vX8kZcN2mB7pR4tY9wL"
  page = client.organization.plugins.versions.list(plugin_id, limit: 50)

  page.auto_paging_each do |version|
    puts "#{version.id}: #{version.manifest_version}"
  end
  ```

  ```rust Rust
  use anthropic::types::organization::plugins::versions::VersionListParams;

  let client = anthropic::Client::from_env()?;

  let params = VersionListParams::new("plugin_01Hq3vX8kZcN2mB7pR4tY9wL").limit(50);
  let mut versions = client
      .organization()
      .plugins()
      .versions()
      .list(params)
      .auto_pager();

  // Automatically fetches more pages as needed.
  while let Some(version) = versions.try_next().await? {
      println!("{}: {:?}", version.id, version.manifest_version);
  }
  ```
</CodeGroup>

### Create a version

`POST /v1/organizations/plugins/{plugin_id}/versions` adds a version to an organization-owned plugin in a `manual` marketplace. Returns the version. Requires the `write:plugins` scope.

The body has the same `files[]` and `release_notes` fields as [Create a plugin](https://platform.claude.com/docs/en/manage-claude/plugins-api#create-a-plugin), with the same [upload requirements](https://platform.claude.com/docs/en/manage-claude/plugins-api#upload-requirements). The manifest’s `name` must also equal the plugin’s `name`.
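
A pipeline can compare the two names before it uploads. The following is a minimal sketch, assuming the archive holds a single JSON manifest at `.claude-plugin/plugin.json` (at the root or inside a folder); confirm that path against the upload requirements. The helper names are hypothetical.

```python
import json
import zipfile

# Assumption: where the manifest is stored inside the archive.
MANIFEST_PATH = ".claude-plugin/plugin.json"


def manifest_name(archive) -> str:
    """Hypothetical helper: read `name` from the manifest in a .zip path or file object."""
    with zipfile.ZipFile(archive) as zf:
        matches = [
            path
            for path in zf.namelist()
            if path == MANIFEST_PATH or path.endswith("/" + MANIFEST_PATH)
        ]
        if len(matches) != 1:
            raise ValueError(f"expected one manifest, found {len(matches)}")
        return json.loads(zf.read(matches[0]))["name"]


def name_matches(archive, plugin_name: str) -> bool:
    """Hypothetical helper: True if the manifest's name equals the plugin's name."""
    return manifest_name(archive) == plugin_name
```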

Whether the new version is served depends on the pin:

* **The plugin is not pinned:** The new version is normally served as soon as it is stored. When content scanning is on, members can lose the plugin (see [Content scanning](https://platform.claude.com/docs/en/manage-claude/plugins-api#content-scanning)).
* **The plugin is pinned:** The version is stored but not served until someone chooses it (see [Change the served version](https://platform.claude.com/docs/en/manage-claude/plugins-api#change-the-served-version)).

Before you upload, record the plugin’s `latest_version_id`. You need it to find out whether a failed upload was stored (see [If an upload fails](https://platform.claude.com/docs/en/manage-claude/plugins-api/troubleshooting#retrying-uploads)).
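
One way to use the recorded ID is to read it again after a server error and compare. In this minimal sketch, `read_latest_version_id`, `upload`, `UploadFailed`, and the returned labels are hypothetical stand-ins for your own client code; the troubleshooting page remains the procedure to follow.

```python
from collections.abc import Callable


class UploadFailed(Exception):
    """Hypothetical: raised by `upload` when the API returns a 5xx status."""


def upload_and_compare(
    read_latest_version_id: Callable[[], str],
    upload: Callable[[], object],
) -> str:
    """Hypothetical helper: upload once and report what changed if the upload fails."""
    before = read_latest_version_id()  # Record the ID before the upload starts.
    try:
        upload()
    except UploadFailed:
        # A different ID means a new version exists, so do not resend blindly.
        if read_latest_version_id() != before:
            return "new_version_present"
        return "no_new_version_yet"
    return "uploaded"
```

A changed ID shows only that some version was added. If other people or pipelines upload to the same plugin, inspect that version before you assume it is yours.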

Upload an archive as a new version:

<CodeGroup>
  ```bash cURL
  curl -X POST "https://api.anthropic.com/v1/organizations/plugins/plugin_01Hq3vX8kZcN2mB7pR4tY9wL/versions" \
    -H "x-api-key: $ANTHROPIC_API_KEY" \
    -H "anthropic-version: 2026-10-21" \
    -F "files[]=@dist/sales-toolkit.zip" \
    -F "release_notes=Adds the call-prep command."
  ```

  ```bash CLI
  ant organization:plugins:versions create \
    --plugin-id plugin_01Hq3vX8kZcN2mB7pR4tY9wL \
    --file dist/sales-toolkit.zip \
    --release-notes "Adds the call-prep command."
  ```

  ```python Python
  import anthropic

  client = anthropic.Anthropic()

  with open("dist/sales-toolkit.zip", "rb") as archive:
      version = client.organization.plugins.versions.create(
          "plugin_01Hq3vX8kZcN2mB7pR4tY9wL",
          files=[archive],
          release_notes="Adds the call-prep command.",
      )

  print(f"id: {version.id}")
  print(f"manifest_version: {version.manifest_version}")
  ```

  ```typescript TypeScript
  import fs from "node:fs";
  import Anthropic from "@anthropic-ai/sdk";

  const client = new Anthropic();

  const version = await client.organization.plugins.versions.create(
    "plugin_01Hq3vX8kZcN2mB7pR4tY9wL",
    {
      files: [fs.createReadStream("dist/sales-toolkit.zip")],
      release_notes: "Adds the call-prep command."
    }
  );

  console.log(`id: ${version.id}`);
  console.log(`manifest_version: ${version.manifest_version}`);
  ```

  ```csharp C#
  AnthropicClient client = new();

  var version = await client.Organization.Plugins.Versions.Create(
      "plugin_01Hq3vX8kZcN2mB7pR4tY9wL",
      new()
      {
          Files = [File.OpenRead("dist/sales-toolkit.zip")],
          ReleaseNotes = "Adds the call-prep command.",
      }
  );

  Console.WriteLine($"id: {version.ID}");
  Console.WriteLine($"manifest_version: {version.ManifestVersion}");
  ```

  ```go Go
  client := anthropic.NewClient()

  archive, err := os.Open("dist/sales-toolkit.zip")
  if err != nil {
  	log.Fatal(err)
  }
  defer archive.Close()

  version, err := client.Organization.Plugins.Versions.New(
  	context.Background(),
  	"plugin_01Hq3vX8kZcN2mB7pR4tY9wL",
  	anthropic.OrganizationPluginVersionNewParams{
  		Files:        []io.Reader{archive},
  		ReleaseNotes: anthropic.String("Adds the call-prep command."),
  	},
  )
  if err != nil {
  	log.Fatal(err)
  }

  fmt.Printf("id: %s\n", version.ID)
  fmt.Printf("manifest_version: %s\n", version.ManifestVersion)
  ```

  ```java Java
  import com.anthropic.core.MultipartField;
  import com.anthropic.models.organization.plugins.versions.VersionCreateParams;

  void main() throws Exception {
      AnthropicClient client = AnthropicOkHttpClient.fromEnv();

      // Build the `files[]` part by hand so the archive is sent with its file name,
      // which the upload requires.
      var archive = MultipartField.<InputStream>builder()
          .value(Files.newInputStream(Path.of("dist/sales-toolkit.zip")))
          .filename("sales-toolkit.zip")
          .contentType("application/octet-stream")
          .build();
      var params = VersionCreateParams.builder()
          .addFile(archive)
          .releaseNotes("Adds the call-prep command.")
          .build();
      var version = client.organization().plugins().versions()
          .create("plugin_01Hq3vX8kZcN2mB7pR4tY9wL", params);

      IO.println("id: " + version.id());
      IO.println("manifest_version: " + version.manifestVersion().orElse(null));
  }
  ```

  ```php PHP
  use Anthropic\Core\FileParam;

  $client = new Client();

  $archive = fopen('dist/sales-toolkit.zip', 'r')
      ?: throw new \RuntimeException('Could not open dist/sales-toolkit.zip');

  $version = $client->organization->plugins->versions->create(
      pluginID: 'plugin_01Hq3vX8kZcN2mB7pR4tY9wL',
      files: [
          FileParam::fromResource($archive),
      ],
      releaseNotes: 'Adds the call-prep command.',
  );

  echo "id: {$version->id}\n";
  echo "manifest_version: {$version->manifestVersion}\n";
  ```

  ```ruby Ruby
  client = Anthropic::Client.new

  plugin_id = "plugin_01Hq3vX8kZcN2mB7pR4tY9wL"
  version = client.organization.plugins.versions.create(
    plugin_id,
    files: [Pathname("dist/sales-toolkit.zip")],
    release_notes: "Adds the call-prep command."
  )

  puts "id: #{version.id}"
  puts "manifest_version: #{version.manifest_version}"
  ```

  ```rust Rust
  use anthropic::{Upload, types::organization::plugins::versions::VersionCreateParams};

  let client = anthropic::Client::from_env()?;

  let archive = Upload::from_path("dist/sales-toolkit.zip").await?;
  let params = VersionCreateParams::builder()
      .plugin_id("plugin_01Hq3vX8kZcN2mB7pR4tY9wL")
      .files([archive])
      .release_notes("Adds the call-prep command.")
      .build();
  let version = client
      .organization()
      .plugins()
      .versions()
      .create(params)
      .await?;

  println!("id: {}", version.id);
  println!("manifest_version: {:?}", version.manifest_version);
  ```
</CodeGroup>

```json
{
  "type": "plugin_version",
  "id": "pluginver_01Jd5sK2nQ8wE4rT6yU1iO3p",
  "plugin_id": "plugin_01Hq3vX8kZcN2mB7pR4tY9wL",
  "display_name": "Sales Toolkit",
  "description": "Account research and call prep for the sales team.",
  "manifest_version": "1.5.0",
  "release_notes": "Adds the call-prep command.",
  "created_by": { "type": "api_actor", "api_key_id": "apikey_01Nq9vN6rT2zH7uW4bX5mR8s" },
  "content_scan": { "status": "processing", "assessment": null, "reason": null },
  "components": [
    {
      "type": "skill",
      "name": "account-research",
      "description": "Researches a customer account before a call."
    },
    { "type": "mcp_server", "name": "crm", "description": null },
    {
      "type": "command",
      "name": "call-prep",
      "description": "Builds a one-page brief for an upcoming call."
    }
  ],
  "reach": "remote",
  "created_at": "2026-09-15T14:12:30Z"
}
```

To find out whether your version is served, read the plugin and compare its `served_version_id` with the `id` in this response. In rare cases, an upload to a plugin that is not pinned is stored without being served, for example while a version saved in claude.ai waits for its scan. You can then [set `served_version_id`](https://platform.claude.com/docs/en/manage-claude/plugins-api#change-the-served-version) to your version’s `id`, which also pins the plugin.
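
That comparison might look like the following minimal sketch, which uses the same headers as the cURL examples on this page. `get_plugin` and `is_served` are hypothetical helpers, not SDK methods.

```python
import json
import os
import urllib.request

BASE_URL = "https://api.anthropic.com/v1/organizations/plugins"


def get_plugin(plugin_id: str) -> dict:
    """Hypothetical helper: GET /v1/organizations/plugins/{plugin_id}."""
    request = urllib.request.Request(
        f"{BASE_URL}/{plugin_id}",
        headers={
            "x-api-key": os.environ["ANTHROPIC_API_KEY"],
            "anthropic-version": "2026-10-21",
        },
    )
    with urllib.request.urlopen(request) as response:
        return json.load(response)


def is_served(plugin: dict, version: dict) -> bool:
    """Hypothetical helper: True if the plugin currently serves this version."""
    return plugin.get("served_version_id") == version["id"]
```

With the create response parsed into `version`, call `is_served(get_plugin(version["plugin_id"]), version)`.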

The request returns `400` for an upload that breaks the [upload requirements](https://platform.claude.com/docs/en/manage-claude/plugins-api#upload-requirements), or `413` for a request body over 200 MB. It can return any of the shared responses, including a `403` for a member-owned plugin (see [Error responses](https://platform.claude.com/docs/en/manage-claude/plugins-api#error-responses)). It can also fail with:

| Status | Cause | What to do |
| ----- | ----- | ----- |
| 400 | The plugin is in a marketplace synchronized from Git, or the uploaded name differs from the plugin’s. | Change the repository instead, or fix the manifest `name`. |
| 409 (no `error_code`) | Another upload to this plugin, or a served-version change, is still in progress. | Retry shortly. |
| 409 `skill_name_taken` | The plugin is in the library marketplace and the version adds a skill with an organization skill’s name. | Rename the skill, or remove the organization skill in claude.ai. |
| 503 `registration_pending` | The version was stored but its registration did not complete. | Follow [If an upload returns `registration_pending`](https://platform.claude.com/docs/en/manage-claude/plugins-api/troubleshooting#run-the-registration-again). |
| Any other `5xx` | The version might have been stored. | Follow [Find out whether an upload was stored](https://platform.claude.com/docs/en/manage-claude/plugins-api/troubleshooting#find-out-whether-an-upload-was-stored). |
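
A pipeline can route these failures by status and `error_code`. The following minimal sketch assumes you have already read both values from the response; `next_step` and the labels it returns are hypothetical.

```python
from typing import Optional


def next_step(status: int, error_code: Optional[str] = None) -> str:
    """Hypothetical helper: map a failed upload to a follow-up action label."""
    if status in (400, 413):
        return "fix_request"  # Resending the same request does not help.
    if status == 409 and error_code is None:
        return "retry_shortly"  # Another upload or served-version change is in progress.
    if status == 409 and error_code == "skill_name_taken":
        return "resolve_skill_name"
    if status == 503 and error_code == "registration_pending":
        return "run_registration_again"  # The version is already stored.
    if 500 <= status <= 599:
        return "check_whether_stored"  # The version might have been stored.
    return "see_error_responses"
```

The `registration_pending` check comes before the general `5xx` check because both match a `503`.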

### Get a version

`GET /v1/organizations/plugins/{plugin_id}/versions/{version}` returns one version. `{version}` is a version ID, or `latest` for the version `latest_version_id` identifies at the time of the request. Requires the `read:plugins` scope.

<CodeGroup>
  ```bash cURL
  curl "https://api.anthropic.com/v1/organizations/plugins/plugin_01Hq3vX8kZcN2mB7pR4tY9wL/versions/latest" \
    -H "x-api-key: $ANTHROPIC_API_KEY" \
    -H "anthropic-version: 2026-10-21"
  ```

  ```bash CLI
  ant organization:plugins:versions retrieve \
    --plugin-id plugin_01Hq3vX8kZcN2mB7pR4tY9wL \
    --version latest
  ```

  ```python Python
  import anthropic

  client = anthropic.Anthropic()

  version = client.organization.plugins.versions.retrieve(
      "latest",
      plugin_id="plugin_01Hq3vX8kZcN2mB7pR4tY9wL",
  )

  print(f"id: {version.id}")
  print(f"manifest_version: {version.manifest_version}")
  ```

  ```typescript TypeScript
  import Anthropic from "@anthropic-ai/sdk";

  const client = new Anthropic();

  const version = await client.organization.plugins.versions.retrieve("latest", {
    plugin_id: "plugin_01Hq3vX8kZcN2mB7pR4tY9wL"
  });

  console.log(`id: ${version.id}`);
  console.log(`manifest_version: ${version.manifest_version}`);
  ```

  ```csharp C#
  AnthropicClient client = new();

  var version = await client.Organization.Plugins.Versions.Retrieve(
      "latest",
      new() { PluginID = "plugin_01Hq3vX8kZcN2mB7pR4tY9wL" }
  );

  Console.WriteLine($"id: {version.ID}");
  Console.WriteLine($"manifest_version: {version.ManifestVersion}");
  ```

  ```go Go
  client := anthropic.NewClient()

  version, err := client.Organization.Plugins.Versions.Get(
  	context.Background(),
  	"latest",
  	anthropic.OrganizationPluginVersionGetParams{
  		PluginID: "plugin_01Hq3vX8kZcN2mB7pR4tY9wL",
  	},
  )
  if err != nil {
  	log.Fatal(err)
  }

  fmt.Printf("id: %s\n", version.ID)
  fmt.Printf("manifest_version: %s\n", version.ManifestVersion)
  ```

  ```java Java
  import com.anthropic.models.organization.plugins.versions.VersionRetrieveParams;

  void main() {
      AnthropicClient client = AnthropicOkHttpClient.fromEnv();

      var params = VersionRetrieveParams.builder()
          .pluginId("plugin_01Hq3vX8kZcN2mB7pR4tY9wL")
          .build();
      var version = client.organization().plugins().versions()
          .retrieve("latest", params);

      IO.println("id: " + version.id());
      IO.println("manifest_version: " + version.manifestVersion().orElse(null));
  }
  ```

  ```php PHP
  $client = new Client();

  $version = $client->organization->plugins->versions->retrieve(
      version: 'latest',
      pluginID: 'plugin_01Hq3vX8kZcN2mB7pR4tY9wL',
  );

  echo "id: {$version->id}\n";
  echo "manifest_version: {$version->manifestVersion}\n";
  ```

  ```ruby Ruby
  client = Anthropic::Client.new

  plugin_id = "plugin_01Hq3vX8kZcN2mB7pR4tY9wL"
  version = client.organization.plugins.versions.retrieve("latest", plugin_id: plugin_id)

  puts "id: #{version.id}"
  puts "manifest_version: #{version.manifest_version}"
  ```

  ```rust Rust
  use anthropic::types::organization::plugins::versions::VersionRetrieveParams;

  let client = anthropic::Client::from_env()?;

  let params = VersionRetrieveParams::builder()
      .plugin_id("plugin_01Hq3vX8kZcN2mB7pR4tY9wL")
      .version("latest")
      .build();
  let version = client
      .organization()
      .plugins()
      .versions()
      .retrieve(params)
      .await?;

  println!("id: {}", version.id);
  println!("manifest_version: {:?}", version.manifest_version);
  ```
</CodeGroup>

### Download a version’s files

`GET /v1/organizations/plugins/{plugin_id}/versions/{version}/content` downloads a version’s files as the stored `.zip` archive (`Content-Type: application/zip`). Requires the `read:plugins` scope.

`{version}` must be a version ID, not `latest`. Read the plugin’s `served_version_id` or `latest_version_id` first. You can also resolve `latest` with `GET /v1/organizations/plugins/{plugin_id}/versions/latest`.
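
Resolving `latest` before a download can be sketched as follows. `resolve_download` is a hypothetical helper, and `get_json` is assumed to be your own function that sends an authenticated `GET` and returns the parsed JSON body.

```python
from collections.abc import Callable

BASE_URL = "https://api.anthropic.com/v1/organizations/plugins"


def resolve_download(
    plugin_id: str, version: str, get_json: Callable[[str], dict]
) -> tuple[str, str]:
    """Hypothetical helper: return (version ID, content URL) for an ID or "latest"."""
    if version == "latest":
        # The content endpoint does not accept "latest", so look up the ID first.
        version = get_json(f"{BASE_URL}/{plugin_id}/versions/latest")["id"]
    return version, f"{BASE_URL}/{plugin_id}/versions/{version}/content"
```

The following examples download a version whose ID is already known: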

<CodeGroup>
  ```bash cURL
  curl "https://api.anthropic.com/v1/organizations/plugins/plugin_01Hq3vX8kZcN2mB7pR4tY9wL/versions/pluginver_01Km7tL4pR9xF5sU2zV3jP6q/content" \
    -H "x-api-key: $ANTHROPIC_API_KEY" \
    -H "anthropic-version: 2026-10-21" \
    -o plugin_01Hq3vX8kZcN2mB7pR4tY9wL_pluginver_01Km7tL4pR9xF5sU2zV3jP6q.zip
  ```

  ```bash CLI
  ant organization:plugins:versions download \
    --plugin-id plugin_01Hq3vX8kZcN2mB7pR4tY9wL \
    --version pluginver_01Km7tL4pR9xF5sU2zV3jP6q \
    --output plugin_01Hq3vX8kZcN2mB7pR4tY9wL_pluginver_01Km7tL4pR9xF5sU2zV3jP6q.zip
  ```

  ```python Python
  import anthropic

  client = anthropic.Anthropic()

  plugin_id = "plugin_01Hq3vX8kZcN2mB7pR4tY9wL"
  version_id = "pluginver_01Km7tL4pR9xF5sU2zV3jP6q"

  with client.organization.plugins.versions.with_streaming_response.download(
      version_id,
      plugin_id=plugin_id,
  ) as response:
      response.stream_to_file(f"{plugin_id}_{version_id}.zip")
  ```

  ```typescript TypeScript
  import { writeFile } from "node:fs/promises";
  import Anthropic from "@anthropic-ai/sdk";

  const client = new Anthropic();

  const pluginId = "plugin_01Hq3vX8kZcN2mB7pR4tY9wL";
  const versionId = "pluginver_01Km7tL4pR9xF5sU2zV3jP6q";

  const response = await client.organization.plugins.versions.download(versionId, {
    plugin_id: pluginId
  });
  if (!response.body) {
    throw new Error("The download returned no body");
  }

  await writeFile(`${pluginId}_${versionId}.zip`, response.body);
  ```

  ```csharp C#
  AnthropicClient client = new();

  using var response = await client.Organization.Plugins.Versions.Download(
      "pluginver_01Km7tL4pR9xF5sU2zV3jP6q",
      new() { PluginID = "plugin_01Hq3vX8kZcN2mB7pR4tY9wL" }
  );

  using var content = await response.ReadAsStream();
  using var file = File.Create(
      "plugin_01Hq3vX8kZcN2mB7pR4tY9wL_pluginver_01Km7tL4pR9xF5sU2zV3jP6q.zip"
  );
  await content.CopyToAsync(file);
  ```

  ```go Go
  client := anthropic.NewClient()

  response, err := client.Organization.Plugins.Versions.Download(
  	context.Background(),
  	"pluginver_01Km7tL4pR9xF5sU2zV3jP6q",
  	anthropic.OrganizationPluginVersionDownloadParams{
  		PluginID: "plugin_01Hq3vX8kZcN2mB7pR4tY9wL",
  	},
  )
  if err != nil {
  	log.Fatal(err)
  }
  defer response.Body.Close()

  out, err := os.Create("plugin_01Hq3vX8kZcN2mB7pR4tY9wL_pluginver_01Km7tL4pR9xF5sU2zV3jP6q.zip")
  if err != nil {
  	log.Fatal(err)
  }
  defer out.Close()

  if _, err := io.Copy(out, response.Body); err != nil {
  	log.Fatal(err)
  }
  ```

  ```java Java
  import com.anthropic.core.http.HttpResponse;
  import com.anthropic.models.organization.plugins.versions.VersionDownloadParams;

  void main() throws Exception {
      AnthropicClient client = AnthropicOkHttpClient.fromEnv();

      var params = VersionDownloadParams.builder()
          .pluginId("plugin_01Hq3vX8kZcN2mB7pR4tY9wL")
          .build();
      try (HttpResponse response = client.organization().plugins().versions()
              .download("pluginver_01Km7tL4pR9xF5sU2zV3jP6q", params)) {
          Files.copy(
              response.body(),
              Path.of("plugin_01Hq3vX8kZcN2mB7pR4tY9wL_pluginver_01Km7tL4pR9xF5sU2zV3jP6q.zip"),
              StandardCopyOption.REPLACE_EXISTING);
      }
  }
  ```

  ```php PHP
  $client = new Client();

  // download() would return the whole archive as one string, so take the raw
  // response and copy its body to disk in chunks.
  $response = $client->organization->plugins->versions->raw->download(
      version: 'pluginver_01Km7tL4pR9xF5sU2zV3jP6q',
      params: ['pluginID' => 'plugin_01Hq3vX8kZcN2mB7pR4tY9wL'],
  );

  $archive = $response->getBody();
  $file = fopen('plugin_01Hq3vX8kZcN2mB7pR4tY9wL_pluginver_01Km7tL4pR9xF5sU2zV3jP6q.zip', 'wb')
      ?: throw new \RuntimeException('Could not open the output file');
  while (!$archive->eof()) {
      fwrite($file, $archive->read(1024 * 1024));
  }
  fclose($file);
  ```

  ```ruby Ruby
  client = Anthropic::Client.new

  plugin_id = "plugin_01Hq3vX8kZcN2mB7pR4tY9wL"
  version_id = "pluginver_01Km7tL4pR9xF5sU2zV3jP6q"
  archive = client.organization.plugins.versions.download(version_id, plugin_id: plugin_id)

  # The SDK returns the archive already read into memory, as a StringIO.
  File.binwrite("#{plugin_id}_#{version_id}.zip", archive.string)
  ```

  ```rust Rust
  use anthropic::types::organization::plugins::versions::VersionDownloadParams;

  let client = anthropic::Client::from_env()?;

  let plugin_id = "plugin_01Hq3vX8kZcN2mB7pR4tY9wL";
  let version_id = "pluginver_01Km7tL4pR9xF5sU2zV3jP6q";
  let params = VersionDownloadParams::builder()
      .plugin_id(plugin_id)
      .version(version_id)
      .build();
  let archive = client
      .organization()
      .plugins()
      .versions()
      .download(params)
      .await?;

  let path = format!("{plugin_id}_{version_id}.zip");
  archive.save_to(path).await?;
  ```
</CodeGroup>

The archive is returned whatever its content-scan result, so you can inspect versions withheld from members. It is served exactly as stored. For an organization-owned plugin in a `manual` marketplace, you can upload it unchanged as a new version, provided it meets the current upload requirements.

Follow these practices when you download archives:

* **Name each file by plugin and version ID.** The `Content-Disposition` file name is derived from the plugin’s name and is not unique.
* **Check that the archive opens.** An incomplete download can still have the status `200`, and the response does not state the archive’s size.
* **Download each version only once.** A version’s files never change, and each download counts toward the [limit on read requests](https://platform.claude.com/docs/en/manage-claude/plugins-api#rate-limiting). To find versions that you do not have, [list the plugin’s versions](https://platform.claude.com/docs/en/manage-claude/plugins-api#list-a-plugins-versions) whenever its `served_version_id` or `latest_version_id` is new to you.
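
The three practices can be combined as in this minimal sketch. The helper names are hypothetical, and `download` is assumed to be your own function that writes one version’s archive to the given path.

```python
import zipfile
import zlib
from collections.abc import Callable, Iterable
from pathlib import Path


def archive_opens(path: Path) -> bool:
    """Hypothetical helper: True if the file is a readable .zip with valid checksums."""
    try:
        with zipfile.ZipFile(path) as zf:
            return zf.testzip() is None  # testzip() names the first bad file, if any.
    except (zipfile.BadZipFile, zlib.error, EOFError):
        return False


def save_missing_versions(
    plugin_id: str,
    version_ids: Iterable[str],
    directory: Path,
    download: Callable[[str, str, Path], None],
) -> list[str]:
    """Hypothetical helper: download versions not yet on disk; return the IDs saved."""
    directory.mkdir(parents=True, exist_ok=True)
    saved = []
    for version_id in version_ids:
        target = directory / f"{plugin_id}_{version_id}.zip"
        if target.exists():
            continue  # A version's files never change, so one copy is enough.
        partial = target.with_suffix(".part")
        download(plugin_id, version_id, partial)
        if not archive_opens(partial):
            partial.unlink()  # Discard it; the next run tries this version again.
            continue
        partial.replace(target)
        saved.append(version_id)
    return saved
```

Writing to a temporary name first keeps an incomplete download from being mistaken for a version you already have.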

The Compliance API [Activity Feed](https://platform.claude.com/docs/en/manage-claude/compliance-activity-feed) can record a download of a **member-owned** plugin’s archive through this API as a `claude_plugin_archive_accessed` event. That event identifies the key (as `api_actor`), the plugin and its marketplace, the version, and the owning member by ID; it carries no names. Each repeated download can add another event. This API returns the files even if the feed records nothing, so do not treat the feed as a complete list of downloads. The feed does not record a download of an organization-owned plugin’s archive.

## Plugin installation settings

These endpoints apply to organization-owned plugins. They return `404` for a member-owned plugin, which has shares instead (see [Plugin shares](https://platform.claude.com/docs/en/manage-claude/plugins-api#plugin-shares)).

`{target}` is the literal `organization` for the plugin’s organization-wide setting, or a group’s `rbac_group_` ID for that group’s setting; any other value returns `400`. Group IDs come from `GET /v1/organizations/rbac_groups` (scope `read:rbac_groups`; see [Groups in User management](https://platform.claude.com/docs/en/manage-claude/user-management#groups)).

A setting has no `id` of its own: it is addressed by `(plugin_id, target)`, and no actor is recorded on it (the actor is on its `plugin_installation_preference_updated` activity event).
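
As a minimal sketch of that addressing, the following hypothetical `setting_path` helper builds a setting’s request path from the pair and rejects a target the API would answer with `400`.

```python
def setting_path(plugin_id: str, target: str) -> str:
    """Hypothetical helper: request path for the setting at (plugin_id, target)."""
    if target != "organization" and not target.startswith("rbac_group_"):
        raise ValueError(f"target must be 'organization' or a group ID: {target!r}")
    # This checks the format only, not whether the group exists.
    return f"/v1/organizations/plugins/{plugin_id}/installation_settings/{target}"
```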

### List a plugin’s installation settings

`GET /v1/organizations/plugins/{plugin_id}/installation_settings` lists the settings an organization-owned plugin holds, ordered by `created_at` descending: its own organization-wide setting (absent while it inherits its marketplace’s default) and each group’s setting. Filter by `target_type` (`organization` or `rbac_group`). Requires the `read:plugins` scope.
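
Because a setting has no `id`, it can help to index the listed items by their `{target}` value. This minimal sketch uses hypothetical helper names and assumes an organization-wide setting’s `target` is `{"type": "organization"}`.

```python
def settings_by_target(settings: list[dict]) -> dict[str, str]:
    """Hypothetical helper: map each {target} value to its installation_preference."""
    by_target = {}
    for setting in settings:
        target = setting["target"]
        # Assumption: any target that is not a group is the organization-wide setting.
        key = target["rbac_group_id"] if target["type"] == "rbac_group" else "organization"
        by_target[key] = setting["installation_preference"]
    return by_target


def inherits_marketplace_default(by_target: dict[str, str]) -> bool:
    """Hypothetical helper: valid only for a list not filtered to rbac_group targets."""
    return "organization" not in by_target
```

The following examples list a plugin’s settings without a filter: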

<CodeGroup>
  ```bash cURL
  curl "https://api.anthropic.com/v1/organizations/plugins/plugin_01Hq3vX8kZcN2mB7pR4tY9wL/installation_settings" \
    -H "x-api-key: $ANTHROPIC_API_KEY" \
    -H "anthropic-version: 2026-10-21"
  ```

  ```bash CLI
  ant organization:plugins:installation-settings list \
    --plugin-id plugin_01Hq3vX8kZcN2mB7pR4tY9wL
  ```

  ```python Python
  import anthropic

  client = anthropic.Anthropic()

  settings = client.organization.plugins.installation_settings.list(
      "plugin_01Hq3vX8kZcN2mB7pR4tY9wL"
  )

  # Automatically fetches more pages as needed.
  for setting in settings:
      print(f"{setting.plugin_id}: {setting.installation_preference}")
  ```

  ```typescript TypeScript
  import Anthropic from "@anthropic-ai/sdk";

  const client = new Anthropic();

  const settings = await client.organization.plugins.installationSettings.list(
    "plugin_01Hq3vX8kZcN2mB7pR4tY9wL"
  );

  for await (const setting of settings) {
    console.log(`${setting.plugin_id}: ${setting.installation_preference}`);
  }
  ```

  ```csharp C#
  AnthropicClient client = new();

  var page = await client.Organization.Plugins.InstallationSettings.List(
      "plugin_01Hq3vX8kZcN2mB7pR4tY9wL"
  );

  await foreach (var setting in page.Paginate())
  {
      Console.WriteLine($"{setting.PluginID}: {setting.InstallationPreference.Raw()}");
  }
  ```

  ```go Go
  client := anthropic.NewClient()

  settings := client.Organization.Plugins.InstallationSettings.ListAutoPaging(
  	context.Background(),
  	"plugin_01Hq3vX8kZcN2mB7pR4tY9wL",
  	anthropic.OrganizationPluginInstallationSettingListParams{},
  )

  for settings.Next() {
  	setting := settings.Current()
  	fmt.Printf("%s: %s\n", setting.PluginID, setting.InstallationPreference)
  }
  if err := settings.Err(); err != nil {
  	log.Fatal(err)
  }
  ```

  ```java Java
  void main() {
      AnthropicClient client = AnthropicOkHttpClient.fromEnv();

      var settings = client.organization().plugins().installationSettings()
          .list("plugin_01Hq3vX8kZcN2mB7pR4tY9wL");

      for (var setting : settings.autoPager()) {
          IO.println(setting.pluginId() + ": " + setting.installationPreference().asString());
      }
  }
  ```

  ```php PHP
  $client = new Client();

  $settings = $client->organization->plugins->installationSettings->list(
      pluginID: 'plugin_01Hq3vX8kZcN2mB7pR4tY9wL',
  );

  // Only this page; for the next, call list() again with page: $settings->nextPage.
  foreach ($settings->getItems() as $setting) {
      echo "{$setting->pluginID}: {$setting->installationPreference}\n";
  }
  ```

  ```ruby Ruby
  client = Anthropic::Client.new

  plugin_id = "plugin_01Hq3vX8kZcN2mB7pR4tY9wL"
  page = client.organization.plugins.installation_settings.list(plugin_id)

  page.auto_paging_each do |setting|
    puts "#{setting.plugin_id}: #{setting.installation_preference}"
  end
  ```

  ```rust Rust
  let client = anthropic::Client::from_env()?;

  let mut settings = client
      .organization()
      .plugins()
      .installation_settings()
      .list("plugin_01Hq3vX8kZcN2mB7pR4tY9wL")
      .auto_pager();

  // Automatically fetches more pages as needed.
  while let Some(setting) = settings.try_next().await? {
      println!("{}: {}", setting.plugin_id, setting.installation_preference);
  }
  ```
</CodeGroup>

### Set an installation setting

`POST /v1/organizations/plugins/{plugin_id}/installation_settings/{target}` sets one target’s installation setting for an organization-owned plugin, creating it or changing the value it already holds. Returns the setting. Requires the `write:plugins` scope.

The body’s only field is `installation_preference` (java, php: `installationPreference`; csharp, go: `InstallationPreference`). It is required, and its value is one of `required`, `auto_install`, `available`, or `not_available`. Setting the value the target already holds changes nothing. A group target must be a group your organization can see in `GET /v1/organizations/rbac_groups`, or the request returns `404`. The change does not alter the plugin’s `updated_at`; it is recorded on the Activity Feed.

Setting the `organization` target stops the plugin from inheriting its marketplace’s default, even when the value is the same as the default. `organization_installation_preference_inherited` (java, php: `organizationInstallationPreferenceInherited`; csharp, go: `OrganizationInstallationPreferenceInherited`) becomes `false`, and the plugin no longer follows later changes to the marketplace default. To return the plugin to its marketplace’s default, [remove the organization-wide setting](https://platform.claude.com/docs/en/manage-claude/plugins-api#remove-an-installation-setting); group settings are unaffected.
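
A script that reapplies settings can end that inheritance by accident. The following minimal sketch decides whether an `organization` write is needed; the function and its parameters are hypothetical, and `current` is assumed to be the organization-wide value in effect, whether inherited or set.

```python
PREFERENCES = {"required", "auto_install", "available", "not_available"}


def should_write_organization_setting(
    current: str, desired: str, *, inherited: bool, stop_inheriting: bool = False
) -> bool:
    """Hypothetical helper: True if a write to the organization target is worth sending."""
    if desired not in PREFERENCES:
        raise ValueError(f"unknown installation_preference: {desired!r}")
    if current != desired:
        return True
    # Same value: the write's only effect would be to end inheritance,
    # so send it only when that is the intent.
    return inherited and stop_inheriting
```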

Send a plugin’s installation-setting writes one at a time. If several writes for the same plugin arrive at the same time, the server handles them one after another and can answer some of them with `503` instead of applying them. That `503` carries `x-should-retry: true`, and the write is safe to repeat: wait a second or two, then send it again.
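
A minimal sketch of sequential writes with that retry follows. `apply_settings` is a hypothetical helper, the attempt limit and delay are illustrative values, and `send` is assumed to be your own function that posts one setting and returns the status code and response headers.

```python
import time
from collections.abc import Callable, Mapping


def apply_settings(
    preferences: Mapping[str, str],
    send: Callable[[str, str], tuple[int, Mapping[str, str]]],
    max_attempts: int = 5,  # Illustrative value; must be at least 1.
    delay_seconds: float = 1.5,  # Illustrative value.
) -> dict[str, int]:
    """Hypothetical helper: write one plugin's settings in order; return final statuses."""
    statuses = {}
    for target, preference in preferences.items():
        for attempt in range(1, max_attempts + 1):
            status, headers = send(target, preference)
            statuses[target] = status
            # HTTP header names are case-insensitive.
            lowered = {name.lower(): value for name, value in headers.items()}
            retryable = status == 503 and lowered.get("x-should-retry") == "true"
            if not retryable or attempt == max_attempts:
                break
            time.sleep(delay_seconds)
    return statuses
```

The following examples send a single write: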

<CodeGroup>
  ```bash cURL
  curl -X POST "https://api.anthropic.com/v1/organizations/plugins/plugin_01Hq3vX8kZcN2mB7pR4tY9wL/installation_settings/rbac_group_01F3xQqQzXyWvUtSrQpOnMlK" \
    -H "content-type: application/json" \
    -H "x-api-key: $ANTHROPIC_API_KEY" \
    -H "anthropic-version: 2026-10-21" \
    -d '{"installation_preference": "available"}'
  ```

  ```bash CLI
  ant organization:plugins:installation-settings update \
    --plugin-id plugin_01Hq3vX8kZcN2mB7pR4tY9wL \
    --target rbac_group_01F3xQqQzXyWvUtSrQpOnMlK \
    --installation-preference available
  ```

  ```python Python
  import anthropic

  client = anthropic.Anthropic()

  setting = client.organization.plugins.installation_settings.update(
      "rbac_group_01F3xQqQzXyWvUtSrQpOnMlK",
      plugin_id="plugin_01Hq3vX8kZcN2mB7pR4tY9wL",
      installation_preference="available",
  )

  print(f"plugin_id: {setting.plugin_id}")
  print(f"installation_preference: {setting.installation_preference}")
  ```

  ```typescript TypeScript
  import Anthropic from "@anthropic-ai/sdk";

  const client = new Anthropic();

  const setting = await client.organization.plugins.installationSettings.update(
    "rbac_group_01F3xQqQzXyWvUtSrQpOnMlK",
    {
      plugin_id: "plugin_01Hq3vX8kZcN2mB7pR4tY9wL",
      installation_preference: "available"
    }
  );

  console.log(`plugin_id: ${setting.plugin_id}`);
  console.log(`installation_preference: ${setting.installation_preference}`);
  ```

  ```csharp C#
  using Anthropic.Models.Organization.Plugins;

  AnthropicClient client = new();

  var setting = await client.Organization.Plugins.InstallationSettings.Update(
      "rbac_group_01F3xQqQzXyWvUtSrQpOnMlK",
      new()
      {
          PluginID = "plugin_01Hq3vX8kZcN2mB7pR4tY9wL",
          InstallationPreference = PluginInstallationPreference.Available,
      }
  );

  Console.WriteLine($"plugin_id: {setting.PluginID}");
  Console.WriteLine($"installation_preference: {setting.InstallationPreference.Raw()}");
  ```

  ```go Go
  client := anthropic.NewClient()

  setting, err := client.Organization.Plugins.InstallationSettings.Update(
  	context.Background(),
  	"rbac_group_01F3xQqQzXyWvUtSrQpOnMlK",
  	anthropic.OrganizationPluginInstallationSettingUpdateParams{
  		PluginID:               "plugin_01Hq3vX8kZcN2mB7pR4tY9wL",
  		InstallationPreference: anthropic.PluginInstallationPreferenceAvailable,
  	},
  )
  if err != nil {
  	log.Fatal(err)
  }

  fmt.Printf("plugin_id: %s\n", setting.PluginID)
  fmt.Printf("installation_preference: %s\n", setting.InstallationPreference)
  ```

  ```java Java
  import com.anthropic.models.organization.plugins.PluginInstallationPreference;
  import com.anthropic.models.organization.plugins.installationsettings.InstallationSettingUpdateParams;

  void main() {
      AnthropicClient client = AnthropicOkHttpClient.fromEnv();

      var params = InstallationSettingUpdateParams.builder()
          .pluginId("plugin_01Hq3vX8kZcN2mB7pR4tY9wL")
          .installationPreference(PluginInstallationPreference.AVAILABLE)
          .build();
      var setting = client.organization().plugins().installationSettings()
          .update("rbac_group_01F3xQqQzXyWvUtSrQpOnMlK", params);

      IO.println("plugin_id: " + setting.pluginId());
      IO.println("installation_preference: " + setting.installationPreference().asString());
  }
  ```

  ```php PHP
  use Anthropic\Organization\Plugins\PluginInstallationPreference;
  // ...

  $client = new Client();

  $setting = $client->organization->plugins->installationSettings->update(
      target: 'rbac_group_01F3xQqQzXyWvUtSrQpOnMlK',
      pluginID: 'plugin_01Hq3vX8kZcN2mB7pR4tY9wL',
      installationPreference: PluginInstallationPreference::AVAILABLE,
  );

  echo "plugin_id: {$setting->pluginID}\n";
  echo "installation_preference: {$setting->installationPreference}\n";
  ```

  ```ruby Ruby
  client = Anthropic::Client.new

  plugin_id = "plugin_01Hq3vX8kZcN2mB7pR4tY9wL"
  group_id = "rbac_group_01F3xQqQzXyWvUtSrQpOnMlK"
  setting = client.organization.plugins.installation_settings.update(
    group_id,
    plugin_id: plugin_id,
    installation_preference: :available
  )

  puts "plugin_id: #{setting.plugin_id}"
  puts "installation_preference: #{setting.installation_preference}"
  ```

  ```rust Rust
  use anthropic::types::organization::plugins::{
      PluginInstallationPreference, installation_settings::InstallationSettingUpdateParams,
  };

  let client = anthropic::Client::from_env()?;

  let params = InstallationSettingUpdateParams::builder()
      .plugin_id("plugin_01Hq3vX8kZcN2mB7pR4tY9wL")
      .target("rbac_group_01F3xQqQzXyWvUtSrQpOnMlK")
      .installation_preference(PluginInstallationPreference::Available)
      .build();
  let setting = client
      .organization()
      .plugins()
      .installation_settings()
      .update(params)
      .await?;

  println!("plugin_id: {}", setting.plugin_id);
  println!(
      "installation_preference: {}",
      setting.installation_preference
  );
  ```
</CodeGroup>

```json
{
  "type": "plugin_installation_setting",
  "plugin_id": "plugin_01Hq3vX8kZcN2mB7pR4tY9wL",
  "target": { "type": "rbac_group", "rbac_group_id": "rbac_group_01F3xQqQzXyWvUtSrQpOnMlK" },
  "installation_preference": "available",
  "created_at": "2026-09-02T10:00:00Z",
  "updated_at": "2026-09-02T10:00:00Z"
}
```

### Remove an installation setting

`DELETE /v1/organizations/plugins/{plugin_id}/installation_settings/{target}` removes one target’s installation setting for an organization-owned plugin. The effect depends on `{target}`:

* **`organization`:** Removes the plugin’s own organization-wide setting. The plugin inherits its marketplace’s default again (`organization_installation_preference_inherited` becomes `true`) and follows later changes to that default. Group settings are unaffected.
* **A group’s `rbac_group_` ID:** Removes that group’s setting. The group’s members fall back to the organization-wide value, or to the setting of another group they belong to.

A target that holds no setting of its own returns `404`, including the `organization` target of a plugin that already inherits its marketplace’s default. The change is recorded on the Activity Feed but does not alter the plugin’s `updated_at`. The response carries the composite key (`plugin_id` and `target`) in place of an `id`; for the `organization` target, `target` is `{"type": "organization"}`. Requires the `write:plugins` scope.

<CodeGroup>
  ```bash cURL
  curl -X DELETE "https://api.anthropic.com/v1/organizations/plugins/plugin_01Hq3vX8kZcN2mB7pR4tY9wL/installation_settings/rbac_group_01F3xQqQzXyWvUtSrQpOnMlK" \
    -H "x-api-key: $ANTHROPIC_API_KEY" \
    -H "anthropic-version: 2026-10-21"
  ```

  ```bash CLI
  ant organization:plugins:installation-settings remove \
    --plugin-id plugin_01Hq3vX8kZcN2mB7pR4tY9wL \
    --target rbac_group_01F3xQqQzXyWvUtSrQpOnMlK
  ```

  ```python Python
  import anthropic

  client = anthropic.Anthropic()

  removed_setting = client.organization.plugins.installation_settings.remove(
      "rbac_group_01F3xQqQzXyWvUtSrQpOnMlK",
      plugin_id="plugin_01Hq3vX8kZcN2mB7pR4tY9wL",
  )

  print(f"plugin_id: {removed_setting.plugin_id}")
  ```

  ```typescript TypeScript
  import Anthropic from "@anthropic-ai/sdk";

  const client = new Anthropic();

  const removedSetting = await client.organization.plugins.installationSettings.remove(
    "rbac_group_01F3xQqQzXyWvUtSrQpOnMlK",
    { plugin_id: "plugin_01Hq3vX8kZcN2mB7pR4tY9wL" }
  );

  console.log(`plugin_id: ${removedSetting.plugin_id}`);
  ```

  ```csharp C#
  AnthropicClient client = new();

  var removedSetting = await client.Organization.Plugins.InstallationSettings.Remove(
      "rbac_group_01F3xQqQzXyWvUtSrQpOnMlK",
      new() { PluginID = "plugin_01Hq3vX8kZcN2mB7pR4tY9wL" }
  );

  Console.WriteLine($"plugin_id: {removedSetting.PluginID}");
  ```

  ```go Go
  client := anthropic.NewClient()

  removedSetting, err := client.Organization.Plugins.InstallationSettings.Remove(
  	context.Background(),
  	"rbac_group_01F3xQqQzXyWvUtSrQpOnMlK",
  	anthropic.OrganizationPluginInstallationSettingRemoveParams{
  		PluginID: "plugin_01Hq3vX8kZcN2mB7pR4tY9wL",
  	},
  )
  if err != nil {
  	log.Fatal(err)
  }

  fmt.Printf("plugin_id: %s\n", removedSetting.PluginID)
  ```

  ```java Java
  import com.anthropic.models.organization.plugins.installationsettings.InstallationSettingRemoveParams;

  void main() {
      AnthropicClient client = AnthropicOkHttpClient.fromEnv();

      var params = InstallationSettingRemoveParams.builder()
          .pluginId("plugin_01Hq3vX8kZcN2mB7pR4tY9wL")
          .build();
      var removedSetting = client.organization().plugins().installationSettings()
          .remove("rbac_group_01F3xQqQzXyWvUtSrQpOnMlK", params);

      IO.println("plugin_id: " + removedSetting.pluginId());
  }
  ```

  ```php PHP
  $client = new Client();

  $removedSetting = $client->organization->plugins->installationSettings->remove(
      target: 'rbac_group_01F3xQqQzXyWvUtSrQpOnMlK',
      pluginID: 'plugin_01Hq3vX8kZcN2mB7pR4tY9wL',
  );

  echo "plugin_id: {$removedSetting->pluginID}\n";
  ```

  ```ruby Ruby
  client = Anthropic::Client.new

  plugin_id = "plugin_01Hq3vX8kZcN2mB7pR4tY9wL"
  group_id = "rbac_group_01F3xQqQzXyWvUtSrQpOnMlK"
  removed_setting = client.organization.plugins.installation_settings.remove(
    group_id,
    plugin_id: plugin_id
  )

  puts "plugin_id: #{removed_setting.plugin_id}"
  ```

  ```rust Rust
  use anthropic::types::organization::plugins::installation_settings::InstallationSettingRemoveParams;

  let client = anthropic::Client::from_env()?;

  let params = InstallationSettingRemoveParams::builder()
      .plugin_id("plugin_01Hq3vX8kZcN2mB7pR4tY9wL")
      .target("rbac_group_01F3xQqQzXyWvUtSrQpOnMlK")
      .build();
  let removed_setting = client
      .organization()
      .plugins()
      .installation_settings()
      .remove(params)
      .await?;

  println!("plugin_id: {}", removed_setting.plugin_id);
  ```
</CodeGroup>

```json
{
  "type": "plugin_installation_setting_deleted",
  "plugin_id": "plugin_01Hq3vX8kZcN2mB7pR4tY9wL",
  "target": { "type": "rbac_group", "rbac_group_id": "rbac_group_01F3xQqQzXyWvUtSrQpOnMlK" }
}
```
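
Because a target with no setting of its own returns `404`, a cleanup job that runs more than once has to decide how to treat that status. The following is a minimal sketch that treats `404` as "nothing to remove". The helper name `ensure_setting_removed`, its `urlopen` parameter, and the 30-second timeout are illustrative assumptions, not part of the API or the SDKs.

```python
import urllib.error
import urllib.request

PLUGINS_URL = "https://api.anthropic.com/v1/organizations/plugins"


def ensure_setting_removed(plugin_id, target, api_key, urlopen=urllib.request.urlopen):
    """Hypothetical helper: True if a setting was removed, False on a 404."""
    request = urllib.request.Request(
        f"{PLUGINS_URL}/{plugin_id}/installation_settings/{target}",
        method="DELETE",
        headers={"x-api-key": api_key, "anthropic-version": "2026-10-21"},
    )
    try:
        # The 30-second timeout is an arbitrary choice for this sketch.
        with urlopen(request, timeout=30):
            return True
    except urllib.error.HTTPError as error:
        if error.code == 404:
            # Assumption: the IDs are valid, so 404 means the target had no setting.
            return False
        raise  # Any other HTTP error is a real failure.
```

A `404` might also come from an ID that does not resolve, so this pattern is safest when `plugin_id` and `target` come from an earlier API response rather than from user input.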

## Plugin shares

Shares exist only on member-owned plugins and are read-only in this API (see [Shares](https://platform.claude.com/docs/en/manage-claude/plugins-api#shares)).

### List a plugin’s shares

`GET /v1/organizations/plugins/{plugin_id}/shares` lists the shares on a member-owned plugin, ordered by `granted_at` descending. Each share targets every member (`organization`), a group (`rbac_group`), or a named member (`organization_member`). Filter by `target_type`. A plugin its owner has not shared returns an empty list; an organization-owned plugin returns `404`.

A listed share gives access only while that kind of sharing is turned on for your organization in claude.ai (see [Shares](https://platform.claude.com/docs/en/manage-claude/plugins-api#shares)). `granted_at` is when the share was given or, if the owner later changed the share in claude.ai, when that change was made. Requires the `read:plugins` scope.

An empty page marks the end of the list only if its `next_page` is `null` (see [Pagination](https://platform.claude.com/docs/en/manage-claude/plugins-api#pagination)).

<CodeGroup>
  ```bash cURL
  curl "https://api.anthropic.com/v1/organizations/plugins/plugin_01Mr2wP7sU3aJ8vX5cY6nS9t/shares" \
    -H "x-api-key: $ANTHROPIC_API_KEY" \
    -H "anthropic-version: 2026-10-21"
  ```

  ```bash CLI
  ant organization:plugins:shares list --plugin-id plugin_01Mr2wP7sU3aJ8vX5cY6nS9t
  ```

  ```python Python
  import anthropic

  client = anthropic.Anthropic()

  shares = client.organization.plugins.shares.list("plugin_01Mr2wP7sU3aJ8vX5cY6nS9t")

  # Automatically fetches more pages as needed.
  for share in shares:
      print(f"plugin_id: {share.plugin_id}")
  ```

  ```typescript TypeScript
  import Anthropic from "@anthropic-ai/sdk";

  const client = new Anthropic();

  const shares = await client.organization.plugins.shares.list(
    "plugin_01Mr2wP7sU3aJ8vX5cY6nS9t"
  );

  for await (const share of shares) {
    console.log(`plugin_id: ${share.plugin_id}`);
  }
  ```

  ```csharp C#
  AnthropicClient client = new();

  var page = await client.Organization.Plugins.Shares.List("plugin_01Mr2wP7sU3aJ8vX5cY6nS9t");

  await foreach (var share in page.Paginate())
  {
      Console.WriteLine($"plugin_id: {share.PluginID}");
  }
  ```

  ```go Go
  client := anthropic.NewClient()

  shares := client.Organization.Plugins.Shares.ListAutoPaging(
  	context.Background(),
  	"plugin_01Mr2wP7sU3aJ8vX5cY6nS9t",
  	anthropic.OrganizationPluginShareListParams{},
  )

  for shares.Next() {
  	share := shares.Current()
  	fmt.Printf("plugin_id: %s\n", share.PluginID)
  }
  if err := shares.Err(); err != nil {
  	log.Fatal(err)
  }
  ```

  ```java Java
  AnthropicClient client = AnthropicOkHttpClient.fromEnv();

  var shares = client.organization().plugins().shares()
      .list("plugin_01Mr2wP7sU3aJ8vX5cY6nS9t");

  for (var share : shares.autoPager()) {
      IO.println("plugin_id: " + share.pluginId());
  }
  ```

  ```php PHP
  $client = new Client();

  $shares = $client->organization->plugins->shares->list(
      pluginID: 'plugin_01Mr2wP7sU3aJ8vX5cY6nS9t',
  );

  // Only this page; for the next, call list() again with page: $shares->nextPage.
  foreach ($shares->getItems() as $share) {
      echo "plugin_id: {$share->pluginID}\n";
  }
  ```

  ```ruby Ruby
  client = Anthropic::Client.new

  plugin_id = "plugin_01Mr2wP7sU3aJ8vX5cY6nS9t"
  page = client.organization.plugins.shares.list(plugin_id)

  page.auto_paging_each do |share|
    puts "plugin_id: #{share.plugin_id}"
  end
  ```

  ```rust Rust
  let client = anthropic::Client::from_env()?;

  let mut shares = client
      .organization()
      .plugins()
      .shares()
      .list("plugin_01Mr2wP7sU3aJ8vX5cY6nS9t")
      .auto_pager();

  // Automatically fetches more pages as needed.
  while let Some(share) = shares.try_next().await? {
      println!("plugin_id: {}", share.plugin_id);
  }
  ```
</CodeGroup>

```json
{
  "data": [
    {
      "type": "plugin_share",
      "plugin_id": "plugin_01Mr2wP7sU3aJ8vX5cY6nS9t",
      "target": { "type": "organization_member", "user_id": "user_01WCz9BvGLdMYRUMmcAxMWvW" },
      "granted_at": "2026-08-20T15:12:00Z"
    }
  ],
  "next_page": null
}
```
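
If you page through shares yourself instead of using an SDK’s auto-pagination, stop on `next_page`, not on an empty `data` array. This sketch shows the loop and counts shares by target type. The helper names, the `fetch_page` callback (which stands in for one `GET` request with the cursor passed as `page`), and the cursor value are hypothetical.

```python
from collections import Counter


def iter_shares(fetch_page):
    """Hypothetical helper: yield every share, following next_page until it is null."""
    cursor = None  # No cursor for the first request.
    while True:
        page = fetch_page(cursor)
        yield from page["data"]
        cursor = page["next_page"]
        if cursor is None:  # An empty data array alone does not end the list.
            return


def count_by_target_type(shares):
    """Hypothetical helper: count shares per target type."""
    return Counter(share["target"]["type"] for share in shares)


# Stand-in responses keyed by cursor; "example_cursor" is a made-up value.
sample_pages = {
    None: {"data": [], "next_page": "example_cursor"},
    "example_cursor": {
        "data": [{"target": {"type": "organization_member"}}],
        "next_page": None,
    },
}

counts = count_by_target_type(iter_shares(sample_pages.get))
print(dict(counts))  # {'organization_member': 1}
```

A loop that stopped at the first empty page would report this plugin as unshared.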

## Plugin marketplaces

This API reads [marketplaces](https://platform.claude.com/docs/en/manage-claude/plugins-api#marketplaces) and sets an organization marketplace’s default installation setting; marketplaces themselves are created, connected to a repository, and deleted in claude.ai.

```json
{
  "type": "plugin_marketplace",
  "id": "marketplace_01VbNcMxZaSdFgHjKlQwErTy",
  "name": "engineering-tools",
  "owner": { "type": "organization" },
  "source": "github",
  "sync_status": "success",
  "last_sync_ended_at": "2026-09-10T22:15:03Z",
  "last_sync_read_sha": "9fceb02d0ae598e95dc970b74767f19372d61af8",
  "default_installation_preference": "available",
  "created_at": "2026-06-12T08:45:00Z"
}
```

| Field | Description |
| ----- | ----- |
| `name` | The marketplace’s name. Fixed for its lifetime. |
| `owner` | Same shape as on the plugin. |
| `source` | `manual`, `github`, `gitlab`, or `public_git`. See [Marketplaces](https://platform.claude.com/docs/en/manage-claude/plugins-api#marketplaces). |
| `sync_status` | Outcome of the most recent synchronization: `success`, `in_progress`, `failed_content`, `failed_transient`, `failed_auth`, or `failed_limits`. `null` until a synchronization is first attempted, so always `null` for a marketplace whose source is `manual`. |
| `last_sync_ended_at` | When the most recent synchronization attempt finished, whatever its outcome. For a connected repository that has not synchronized yet, when the marketplace was created. `null` for a marketplace that does not synchronize from a repository. |
| `last_sync_read_sha` | The commit the last synchronization read from the repository. Not necessarily the commit the served versions came from. `null` for a marketplace that does not synchronize from a repository. |
| `default_installation_preference` | Organization marketplaces: the organization-wide value for every plugin in the marketplace that has no setting of its own (`not_available` if never set). Personal marketplaces: `null`. |

A `marketplace_id` that lacks the `marketplace_` prefix returns `400`. One that carries the prefix but does not resolve, or belongs to another organization, returns `404`.
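
A `null` `sync_status` means different things depending on `source`, so a monitoring script needs both fields. The following is one possible way to summarize a marketplace object. The function name, the summary labels, and the sample marketplaces are assumptions made for this sketch.

```python
def sync_summary(marketplace):
    """Hypothetical helper: reduce source and sync_status to a short label."""
    status = marketplace["sync_status"]
    if marketplace["source"] == "manual":
        return "not synchronized"  # Manual marketplaces never attempt a sync.
    if status is None:
        return "no sync attempted yet"
    if status.startswith("failed_"):
        # Covers failed_content, failed_transient, failed_auth, and failed_limits.
        return f"needs attention ({status})"
    return status  # success or in_progress


# Made-up marketplaces, trimmed to the fields the helper and the loop read.
samples = [
    {"name": "engineering-tools", "source": "github", "sync_status": "success"},
    {"name": "example-uploads", "source": "manual", "sync_status": None},
    {"name": "example-mirror", "source": "gitlab", "sync_status": "failed_auth"},
]

for marketplace in samples:
    print(f"{marketplace['name']}: {sync_summary(marketplace)}")
```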

### List marketplaces

`GET /v1/organizations/plugin_marketplaces` lists your organization’s marketplaces and members’ personal marketplaces, ordered by `created_at` descending. Use it to find a marketplace’s ID, even before the marketplace holds any plugin, so you can filter the plugin list by that ID or upload into the marketplace. The library marketplace appears only after something is first created in it, in claude.ai or through this API. Filter by `owner_type` (`organization` or `user`) and `source`. `limit` is 1 to 1,000. Requires the `read:plugins` scope.

<CodeGroup>
  ```bash cURL
  curl "https://api.anthropic.com/v1/organizations/plugin_marketplaces?owner_type=organization" \
    -H "x-api-key: $ANTHROPIC_API_KEY" \
    -H "anthropic-version: 2026-10-21"
  ```

  ```bash CLI
  ant organization:plugin-marketplaces list --owner-type organization
  ```

  ```python Python
  import anthropic

  client = anthropic.Anthropic()

  marketplaces = client.organization.plugin_marketplaces.list(owner_type="organization")

  # Automatically fetches more pages as needed.
  for marketplace in marketplaces:
      print(f"{marketplace.id}: {marketplace.name}")
  ```

  ```typescript TypeScript
  import Anthropic from "@anthropic-ai/sdk";

  const client = new Anthropic();

  const marketplaces = await client.organization.pluginMarketplaces.list({
    owner_type: "organization"
  });

  for await (const marketplace of marketplaces) {
    console.log(`${marketplace.id}: ${marketplace.name}`);
  }
  ```

  ```csharp C#
  using Anthropic.Models.Organization.Plugins;

  AnthropicClient client = new();

  var page = await client.Organization.PluginMarketplaces.List(
      new() { OwnerType = PluginOwnerType.Organization }
  );

  await foreach (var marketplace in page.Paginate())
  {
      Console.WriteLine($"{marketplace.ID}: {marketplace.Name}");
  }
  ```

  ```go Go
  client := anthropic.NewClient()

  marketplaces := client.Organization.PluginMarketplaces.ListAutoPaging(
  	context.Background(),
  	anthropic.OrganizationPluginMarketplaceListParams{
  		OwnerType: anthropic.PluginOwnerTypeOrganization,
  	},
  )

  for marketplaces.Next() {
  	marketplace := marketplaces.Current()
  	fmt.Printf("%s: %s\n", marketplace.ID, marketplace.Name)
  }
  if err := marketplaces.Err(); err != nil {
  	log.Fatal(err)
  }
  ```

  ```java Java
  import com.anthropic.models.organization.pluginmarketplaces.PluginMarketplaceListParams;
  import com.anthropic.models.organization.plugins.PluginOwnerType;

  void main() {
      AnthropicClient client = AnthropicOkHttpClient.fromEnv();

      var params = PluginMarketplaceListParams.builder()
          .ownerType(PluginOwnerType.ORGANIZATION)
          .build();
      var marketplaces = client.organization().pluginMarketplaces().list(params);

      for (var marketplace : marketplaces.autoPager()) {
          IO.println(marketplace.id() + ": " + marketplace.name());
      }
  }
  ```

  ```php PHP
  use Anthropic\Organization\Plugins\PluginOwnerType;
  // ...

  $client = new Client();

  $marketplaces = $client->organization->pluginMarketplaces->list(
      ownerType: PluginOwnerType::ORGANIZATION,
  );

  // Only this page; for the next, call list() again with page: $marketplaces->nextPage.
  foreach ($marketplaces->getItems() as $marketplace) {
      echo "{$marketplace->id}: {$marketplace->name}\n";
  }
  ```

  ```ruby Ruby
  client = Anthropic::Client.new

  page = client.organization.plugin_marketplaces.list(owner_type: :organization)

  page.auto_paging_each do |marketplace|
    puts "#{marketplace.id}: #{marketplace.name}"
  end
  ```

  ```rust Rust
  use anthropic::types::organization::{
      plugin_marketplaces::PluginMarketplaceListParams, plugins::PluginOwnerType,
  };

  let client = anthropic::Client::from_env()?;

  let params = PluginMarketplaceListParams::new().owner_type(PluginOwnerType::Organization);
  let mut marketplaces = client
      .organization()
      .plugin_marketplaces()
      .list(params)
      .auto_pager();

  // Automatically fetches more pages as needed.
  while let Some(marketplace) = marketplaces.try_next().await? {
      println!("{}: {}", marketplace.id, marketplace.name);
  }
  ```
</CodeGroup>
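
To look up an ID from a name, narrow the list with the filters and then match on `name` in your own code. This sketch builds the request URL and does the match. Both helper names are hypothetical, and it does not assume that marketplace names are unique, so it returns every matching ID.

```python
from urllib.parse import urlencode

MARKETPLACES_URL = "https://api.anthropic.com/v1/organizations/plugin_marketplaces"


def list_marketplaces_url(owner_type=None, source=None, limit=None):
    """Hypothetical helper: build the list URL, leaving out unset filters."""
    if limit is not None and not 1 <= limit <= 1000:
        raise ValueError("limit must be between 1 and 1,000")
    params = {"owner_type": owner_type, "source": source, "limit": limit}
    query = urlencode({key: value for key, value in params.items() if value is not None})
    return f"{MARKETPLACES_URL}?{query}" if query else MARKETPLACES_URL


def ids_named(marketplaces, name):
    """Hypothetical helper: return all matching IDs (names are not assumed unique)."""
    return [item["id"] for item in marketplaces if item["name"] == name]


print(list_marketplaces_url(owner_type="organization", source="github"))

listed = [{"id": "marketplace_01VbNcMxZaSdFgHjKlQwErTy", "name": "engineering-tools"}]
print(ids_named(listed, "engineering-tools"))  # ['marketplace_01VbNcMxZaSdFgHjKlQwErTy']
```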

### Get a marketplace

`GET /v1/organizations/plugin_marketplaces/{marketplace_id}` returns one marketplace. Requires the `read:plugins` scope.

<CodeGroup>
  ```bash cURL
  curl "https://api.anthropic.com/v1/organizations/plugin_marketplaces/marketplace_01Lp8uM5qS1yG6tV3aW4kQ7r" \
    -H "x-api-key: $ANTHROPIC_API_KEY" \
    -H "anthropic-version: 2026-10-21"
  ```

  ```bash CLI
  ant organization:plugin-marketplaces retrieve \
    --marketplace-id marketplace_01Lp8uM5qS1yG6tV3aW4kQ7r
  ```

  ```python Python
  import anthropic

  client = anthropic.Anthropic()

  marketplace = client.organization.plugin_marketplaces.retrieve(
      "marketplace_01Lp8uM5qS1yG6tV3aW4kQ7r"
  )

  print(f"id: {marketplace.id}")
  print(f"name: {marketplace.name}")
  ```

  ```typescript TypeScript
  import Anthropic from "@anthropic-ai/sdk";

  const client = new Anthropic();

  const marketplace = await client.organization.pluginMarketplaces.retrieve(
    "marketplace_01Lp8uM5qS1yG6tV3aW4kQ7r"
  );

  console.log(`id: ${marketplace.id}`);
  console.log(`name: ${marketplace.name}`);
  ```

  ```csharp C#
  AnthropicClient client = new();

  var marketplace = await client.Organization.PluginMarketplaces.Retrieve(
      "marketplace_01Lp8uM5qS1yG6tV3aW4kQ7r"
  );

  Console.WriteLine($"id: {marketplace.ID}");
  Console.WriteLine($"name: {marketplace.Name}");
  ```

  ```go Go
  client := anthropic.NewClient()

  marketplace, err := client.Organization.PluginMarketplaces.Get(
  	context.Background(),
  	"marketplace_01Lp8uM5qS1yG6tV3aW4kQ7r",
  	anthropic.OrganizationPluginMarketplaceGetParams{},
  )
  if err != nil {
  	log.Fatal(err)
  }

  fmt.Printf("id: %s\n", marketplace.ID)
  fmt.Printf("name: %s\n", marketplace.Name)
  ```

  ```java Java
  AnthropicClient client = AnthropicOkHttpClient.fromEnv();

  var marketplace = client.organization().pluginMarketplaces()
      .retrieve("marketplace_01Lp8uM5qS1yG6tV3aW4kQ7r");

  IO.println("id: " + marketplace.id());
  IO.println("name: " + marketplace.name());
  ```

  ```php PHP
  $client = new Client();

  $marketplace = $client->organization->pluginMarketplaces->retrieve(
      marketplaceID: 'marketplace_01Lp8uM5qS1yG6tV3aW4kQ7r',
  );

  echo "id: {$marketplace->id}\n";
  echo "name: {$marketplace->name}\n";
  ```

  ```ruby Ruby
  client = Anthropic::Client.new

  marketplace_id = "marketplace_01Lp8uM5qS1yG6tV3aW4kQ7r"
  marketplace = client.organization.plugin_marketplaces.retrieve(marketplace_id)

  puts "id: #{marketplace.id}"
  puts "name: #{marketplace.name}"
  ```

  ```rust Rust
  let client = anthropic::Client::from_env()?;

  let marketplace = client
      .organization()
      .plugin_marketplaces()
      .retrieve("marketplace_01Lp8uM5qS1yG6tV3aW4kQ7r")
      .await?;

  println!("id: {}", marketplace.id);
  println!("name: {}", marketplace.name);
  ```
</CodeGroup>

### Set a marketplace’s default installation setting

`POST /v1/organizations/plugin_marketplaces/{marketplace_id}` sets the default installation setting of an organization-owned marketplace. Every plugin in the marketplace without its own organization-wide setting reports this default as its `organization_installation_preference`, including plugins added later. The endpoint works for `manual` and synchronized marketplaces; a member’s personal marketplace returns `403`.

The only updatable field is `default_installation_preference`, and it is required. It cannot be set back to `null`: once a marketplace has a default, it keeps one, as in claude.ai.

A change is recorded as one `marketplace_updated` event with no per-plugin events, and it does not alter any plugin’s `updated_at`. Writing the value the marketplace already reports changes nothing, with one exception: a marketplace whose default was never set reports `not_available` but holds no setting, so its first write (even `not_available`) counts as a change. Returns the marketplace. Requires the `write:plugins` scope.

<CodeGroup>
  ```bash cURL
  curl -X POST "https://api.anthropic.com/v1/organizations/plugin_marketplaces/marketplace_01Lp8uM5qS1yG6tV3aW4kQ7r" \
    -H "content-type: application/json" \
    -H "x-api-key: $ANTHROPIC_API_KEY" \
    -H "anthropic-version: 2026-10-21" \
    -d '{"default_installation_preference": "available"}'
  ```

  ```bash CLI
  ant organization:plugin-marketplaces update \
    --marketplace-id marketplace_01Lp8uM5qS1yG6tV3aW4kQ7r \
    --default-installation-preference available
  ```

  ```python Python
  import anthropic

  client = anthropic.Anthropic()

  marketplace = client.organization.plugin_marketplaces.update(
      "marketplace_01Lp8uM5qS1yG6tV3aW4kQ7r",
      default_installation_preference="available",
  )

  print(f"id: {marketplace.id}")
  print(f"default_installation_preference: {marketplace.default_installation_preference}")
  ```

  ```typescript TypeScript
  import Anthropic from "@anthropic-ai/sdk";

  const client = new Anthropic();

  const marketplace = await client.organization.pluginMarketplaces.update(
    "marketplace_01Lp8uM5qS1yG6tV3aW4kQ7r",
    { default_installation_preference: "available" }
  );

  console.log(`id: ${marketplace.id}`);
  console.log(`default_installation_preference: ${marketplace.default_installation_preference}`);
  ```

  ```csharp C#
  using Anthropic.Models.Organization.Plugins;

  AnthropicClient client = new();

  var marketplace = await client.Organization.PluginMarketplaces.Update(
      "marketplace_01Lp8uM5qS1yG6tV3aW4kQ7r",
      new() { DefaultInstallationPreference = PluginInstallationPreference.Available }
  );

  Console.WriteLine($"id: {marketplace.ID}");
  Console.WriteLine(
      $"default_installation_preference: {marketplace.DefaultInstallationPreference?.Raw()}"
  );
  ```

  ```go Go
  client := anthropic.NewClient()

  marketplace, err := client.Organization.PluginMarketplaces.Update(
  	context.Background(),
  	"marketplace_01Lp8uM5qS1yG6tV3aW4kQ7r",
  	anthropic.OrganizationPluginMarketplaceUpdateParams{
  		DefaultInstallationPreference: anthropic.PluginInstallationPreferenceAvailable,
  	},
  )
  if err != nil {
  	log.Fatal(err)
  }

  fmt.Printf("id: %s\n", marketplace.ID)
  fmt.Printf("default_installation_preference: %s\n", marketplace.DefaultInstallationPreference)
  ```

  ```java Java
  import com.anthropic.models.organization.pluginmarketplaces.PluginMarketplaceUpdateParams;
  import com.anthropic.models.organization.plugins.PluginInstallationPreference;

  void main() {
      AnthropicClient client = AnthropicOkHttpClient.fromEnv();

      var params = PluginMarketplaceUpdateParams.builder()
          .defaultInstallationPreference(PluginInstallationPreference.AVAILABLE)
          .build();
      var marketplace = client.organization().pluginMarketplaces()
          .update("marketplace_01Lp8uM5qS1yG6tV3aW4kQ7r", params);

      IO.println("id: " + marketplace.id());
      IO.println("default_installation_preference: "
          + marketplace.defaultInstallationPreference().map(preference -> preference.asString()).orElse(null));
  }
  ```

  ```php PHP
  use Anthropic\Organization\Plugins\PluginInstallationPreference;
  // ...

  $client = new Client();

  $marketplace = $client->organization->pluginMarketplaces->update(
      marketplaceID: 'marketplace_01Lp8uM5qS1yG6tV3aW4kQ7r',
      defaultInstallationPreference: PluginInstallationPreference::AVAILABLE,
  );

  echo "id: {$marketplace->id}\n";
  echo "default_installation_preference: {$marketplace->defaultInstallationPreference}\n";
  ```

  ```ruby Ruby
  client = Anthropic::Client.new

  marketplace_id = "marketplace_01Lp8uM5qS1yG6tV3aW4kQ7r"
  marketplace = client.organization.plugin_marketplaces.update(
    marketplace_id,
    default_installation_preference: :available
  )

  puts "id: #{marketplace.id}"
  puts "default_installation_preference: #{marketplace.default_installation_preference}"
  ```

  ```rust Rust
  use anthropic::types::organization::{
      plugin_marketplaces::PluginMarketplaceUpdateParams, plugins::PluginInstallationPreference,
  };

  let client = anthropic::Client::from_env()?;

  let preference = PluginInstallationPreference::Available;
  let params = PluginMarketplaceUpdateParams::builder()
      .marketplace_id("marketplace_01Lp8uM5qS1yG6tV3aW4kQ7r")
      .default_installation_preference(preference)
      .build();
  let marketplace = client
      .organization()
      .plugin_marketplaces()
      .update(params)
      .await?;

  println!("id: {}", marketplace.id);
  println!(
      "default_installation_preference: {:?}",
      marketplace.default_installation_preference
  );
  ```
</CodeGroup>
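
The first-write exception is easier to see if you separate the value a marketplace stores from the value it reports. The following local model sketches the rules described in this section; it makes no API calls and is not how the service is implemented. `MarketplaceModel` and its `stored_default`, `events`, `set_default`, and `organization_preference` members are hypothetical.

```python
from dataclasses import dataclass, field
from typing import List, Optional


@dataclass
class MarketplaceModel:
    """Hypothetical in-memory model of an organization marketplace's default."""

    stored_default: Optional[str] = None  # None means the default was never set.
    events: List[str] = field(default_factory=list)

    @property
    def default_installation_preference(self) -> str:
        # A default that was never set is reported as not_available.
        return self.stored_default or "not_available"

    def set_default(self, value: str) -> bool:
        """Return True if the write counts as a change."""
        if value is None:
            raise ValueError("the default cannot be set back to null")
        if value == self.stored_default:  # Compare with the stored value.
            return False
        self.stored_default = value
        self.events.append("marketplace_updated")  # One event, none per plugin.
        return True

    def organization_preference(self, plugin_setting: Optional[str]) -> str:
        # A plugin's own organization-wide setting wins over the default.
        return plugin_setting or self.default_installation_preference


marketplace = MarketplaceModel()
print(marketplace.default_installation_preference)  # not_available
print(marketplace.set_default("not_available"))  # True (first write)
print(marketplace.set_default("not_available"))  # False (already stored)
print(marketplace.set_default("available"))  # True
print(marketplace.organization_preference(None))  # available
```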

### Validate marketplace content

Two endpoints report what a synchronization of your marketplace content would do:

* `POST /v1/organizations/plugin_marketplaces/validate_repository` reads a public GitHub repository.
* `POST /v1/organizations/plugin_marketplaces/validate_archive` reads a `.zip` of the marketplace directory that you upload. Use it for a repository that `validate_repository` cannot read, such as a private repository or one on another host.

Neither endpoint connects or stores anything. Both return the same report: whether `marketplace.json` is well-formed, which plugins would be skipped and why, and which plugins have warnings.

Problems with the content come back in the report, not as HTTP errors. The request succeeds with `valid: false` even when the repository or archive cannot be read at all.
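
A pipeline therefore has to check `valid` rather than the HTTP status. This sketch prints a report’s findings and turns it into a process exit code. The field names follow the sample report in this section; the function name, the output format, and the choice to let warnings pass are assumptions.

```python
def report_exit_code(report):
    """Hypothetical CI gate: print findings, return 0 if valid and 1 otherwise."""
    if report["manifest_error"] is not None:
        print(f"manifest error [{report['manifest_error_code']}]: {report['manifest_error']}")
    for error in report["plugin_errors"]:
        print(f"error {error['name']} [{error['error_code']}]: {error['error']}")
    for plugin in report["plugin_warnings"]:
        for warning in plugin["warnings"]:
            # Assumption: warnings are printed but do not fail the build.
            print(f"warning {plugin['name']} [{warning['error_code']}]: {warning['message']}")
    return 0 if report["valid"] else 1


# The parsed body of a successful request whose content failed validation.
sample_report = {
    "valid": False,
    "manifest_error": None,
    "manifest_error_code": None,
    "plugin_errors": [
        {
            "name": "deploy-helper",
            "error": "The plugin has a top-level bin/ directory.",
            "error_code": "marketplace_sync_bin_directory_not_allowed",
        }
    ],
    "plugin_warnings": [],
}

exit_code = report_exit_code(sample_report)  # 1, because valid is false
```

In a CI script, pass the result to `sys.exit` so that an invalid report fails the job.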

Both endpoints have the following in common:

* **Scopes:** Both require the `read:plugins` or `write:plugins` scope. A key with only `read:org_audit` or `read:compliance_org_data` cannot call them.
* **Rate limit:** A validation counts as a read. The two endpoints together are also limited to 10 validations a minute for each organization (see [Rate limiting](https://platform.claude.com/docs/en/manage-claude/plugins-api#rate-limiting)).
* **Duration:** A validation can run for up to 120 seconds, so set your client’s timeout to well over 120 seconds.
* **Activity Feed:** A validation records nothing on the Activity Feed.
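
If one job validates many repositories or archives, you can pace requests on the client to stay under the limit of 10 validations a minute. The following sketch uses a sliding window, which is an assumption: this page does not say how the server measures the minute. `ValidationPacer` and the 180-second timeout are hypothetical choices.

```python
import time
from collections import deque

# Assumption: 180 seconds is one value comfortably above the 120-second maximum.
REQUEST_TIMEOUT_SECONDS = 180


class ValidationPacer:
    """Hypothetical sliding-window pacer shared by both validation endpoints."""

    def __init__(self, max_calls=10, period=60.0, clock=time.monotonic, sleep=time.sleep):
        self._starts = deque(maxlen=max_calls)  # Start times of recent validations.
        self._period = period
        self._clock = clock
        self._sleep = sleep

    def wait(self):
        """Block until another validation fits in the window, then record it."""
        if len(self._starts) == self._starts.maxlen:
            delay = self._starts[0] + self._period - self._clock()
            if delay > 0:
                self._sleep(delay)
        # A full deque drops its oldest entry on append.
        self._starts.append(self._clock())
```

Call `wait()` before each validation request. The limit applies to the whole organization, so a pacer in one process does not account for validations that other jobs run at the same time.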

`validate_repository` reads the repository anonymously. Both endpoints also read anonymously any plugin source that is on GitHub but outside the repository. As a result, validation reports a private repository or a private plugin source as not found, or reports that a GitHub sign-in is needed with the report code `marketplace_repo_sign_in_required`.

Validation does not fetch plugin sources on hosts other than GitHub. A plugin with such a source normally gets a `marketplace_validate_source_not_checked` warning and is checked when the marketplace actually synchronizes.

`validate_repository` takes a JSON body with two fields:

* `repository_url` (required): the `https://` URL of a public repository on github.com.
* `ref` (optional): a branch name or a full 40-character commit SHA. When `ref` is omitted or `null`, it defaults to the branch a synchronization would read, usually the repository’s default branch.

`validate_archive` takes `multipart/form-data` with exactly one part, `archive`, sent as a file part with a file name. No other form field is accepted. The file is a `.zip` of the marketplace directory, at most 32 MB, that uses DEFLATE or STORE compression only. The archive’s contents sit at the root or are wrapped in one folder (as a Git host’s download produces).
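
One way to produce an archive that meets these rules is sketched here: it zips the marketplace directory with DEFLATE, places the contents at the root, and checks the size before upload. The function name is hypothetical. Skipping `.git` and reading 32 MB as 32,000,000 bytes (the stricter interpretation) are assumptions.

```python
import io
import zipfile
from pathlib import Path

# Assumption: 32 MB is read as decimal megabytes, the lower of the two readings.
MAX_ARCHIVE_BYTES = 32_000_000


def build_marketplace_archive(directory):
    """Hypothetical helper: return the directory as DEFLATE-compressed ZIP bytes."""
    root = Path(directory)
    buffer = io.BytesIO()
    with zipfile.ZipFile(buffer, "w", compression=zipfile.ZIP_DEFLATED) as archive:
        for path in sorted(root.rglob("*")):
            relative = path.relative_to(root)
            # Assumption: Git metadata is not marketplace content, so leave it out.
            if path.is_file() and ".git" not in relative.parts:
                # Relative names keep the contents at the root of the archive.
                archive.write(path, arcname=relative.as_posix())
    data = buffer.getvalue()
    if len(data) > MAX_ARCHIVE_BYTES:
        raise ValueError(f"archive is {len(data)} bytes, over the size limit")
    return data
```

Send the returned bytes as the `archive` file part, with a file name such as `marketplace.zip`.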

Validate a public repository at a branch:

<CodeGroup>
  ```bash cURL
  curl -X POST "https://api.anthropic.com/v1/organizations/plugin_marketplaces/validate_repository" \
    -H "content-type: application/json" \
    -H "x-api-key: $ANTHROPIC_API_KEY" \
    -H "anthropic-version: 2026-10-21" \
    -d '{"repository_url": "https://github.com/example-org/claude-plugins", "ref": "release-candidate"}'
  ```

  ```bash CLI
  ant organization:plugin-marketplaces validate-repository \
    --repository-url https://github.com/example-org/claude-plugins \
    --ref release-candidate
  ```

  ```python Python
  import anthropic

  client = anthropic.Anthropic()

  report = client.organization.plugin_marketplaces.validate_repository(
      repository_url="https://github.com/example-org/claude-plugins",
      ref="release-candidate",
  )

  print(f"valid: {str(report.valid).lower()}")
  print(f"total_plugin_count: {report.total_plugin_count}")
  ```

  ```typescript TypeScript
  import Anthropic from "@anthropic-ai/sdk";

  const client = new Anthropic();

  const report = await client.organization.pluginMarketplaces.validateRepository({
    repository_url: "https://github.com/example-org/claude-plugins",
    ref: "release-candidate"
  });

  console.log(`valid: ${report.valid}`);
  console.log(`total_plugin_count: ${report.total_plugin_count}`);
  ```

  ```csharp C#
  AnthropicClient client = new();

  var report = await client.Organization.PluginMarketplaces.ValidateRepository(
      new()
      {
          RepositoryUrl = "https://github.com/example-org/claude-plugins",
          Ref = "release-candidate",
      }
  );

  Console.WriteLine($"valid: {report.Valid.ToString().ToLowerInvariant()}");
  Console.WriteLine($"total_plugin_count: {report.TotalPluginCount}");
  ```

  ```go Go
  client := anthropic.NewClient()

  report, err := client.Organization.PluginMarketplaces.ValidateRepository(
  	context.Background(),
  	anthropic.OrganizationPluginMarketplaceValidateRepositoryParams{
  		RepositoryURL: "https://github.com/example-org/claude-plugins",
  		Ref:           anthropic.String("release-candidate"),
  	},
  )
  if err != nil {
  	log.Fatal(err)
  }

  fmt.Printf("valid: %t\n", report.Valid)
  fmt.Printf("total_plugin_count: %d\n", report.TotalPluginCount)
  ```

  ```java Java
  import com.anthropic.models.organization.pluginmarketplaces.PluginMarketplaceValidateRepositoryParams;

  void main() {
      AnthropicClient client = AnthropicOkHttpClient.fromEnv();

      var params = PluginMarketplaceValidateRepositoryParams.builder()
          .repositoryUrl("https://github.com/example-org/claude-plugins")
          .ref("release-candidate")
          .build();
      var report = client.organization().pluginMarketplaces().validateRepository(params);

      IO.println("valid: " + report.valid());
      IO.println("total_plugin_count: " + report.totalPluginCount());
  }
  ```

  ```php PHP
  $client = new Client();

  $report = $client->organization->pluginMarketplaces->validateRepository(
      repositoryURL: 'https://github.com/example-org/claude-plugins',
      ref: 'release-candidate',
  );

  echo 'valid: ' . ($report->valid ? 'true' : 'false') . "\n";
  echo "total_plugin_count: {$report->totalPluginCount}\n";
  ```

  ```ruby Ruby
  client = Anthropic::Client.new

  report = client.organization.plugin_marketplaces.validate_repository(
    repository_url: "https://github.com/example-org/claude-plugins",
    ref: "release-candidate"
  )

  puts "valid: #{report.valid}"
  puts "total_plugin_count: #{report.total_plugin_count}"
  ```

  ```rust Rust
  use anthropic::types::organization::plugin_marketplaces::PluginMarketplaceValidateRepositoryParams;

  let client = anthropic::Client::from_env()?;

  let url = "https://github.com/example-org/claude-plugins";
  let params = PluginMarketplaceValidateRepositoryParams::new(url).git_ref("release-candidate");
  let report = client
      .organization()
      .plugin_marketplaces()
      .validate_repository(params)
      .await?;

  println!("valid: {}", report.valid);
  println!("total_plugin_count: {}", report.total_plugin_count);
  ```
</CodeGroup>

```json
{
  "type": "plugin_marketplace_validation_report",
  "valid": false,
  "ref": "release-candidate",
  "commit_sha": "9fceb02d0ae598e95dc970b74767f19372d61af8",
  "total_plugin_count": 3,
  "manifest_error": null,
  "manifest_error_code": null,
  "plugin_errors": [
    {
      "name": "deploy-helper",
      "error": "The plugin has a top-level bin/ directory.",
      "error_code": "marketplace_sync_bin_directory_not_allowed"
    }
  ],
  "plugin_warnings": [
    {
      "name": "release-notes",
      "warnings": [
        {
          "message": "plugin.json has unrecognized top-level keys: owners",
          "error_code": "marketplace_sync_plugin_unrecognized_keys"
        }
      ]
    }
  ]
}
```

| Field | Description |
| ----- | ----- |
| `valid` | `true` when `marketplace.json` is well-formed and `plugin_errors` is empty. Warnings do not make it `false`. For what validation does not check, see [Report codes](https://platform.claude.com/docs/en/manage-claude/plugins-api#report-codes). |
| `ref` | The name of the branch that was read. It is `null` when no branch was named and the default branch was read, when a commit SHA was validated, or when an archive was validated. |
| `commit_sha` | The commit that was validated. For an archive downloaded from a Git host, the commit the host recorded in the ZIP file’s comment field, if any (not verified). |
| `total_plugin_count` | How many plugins `marketplace.json` declares; `0` when it could not be read. |
| `manifest_error`, `manifest_error_code` | Set when nothing could be validated: the source could not be read, or `marketplace.json` is missing, malformed, or over a limit. Validation that did not complete within 120 seconds reports `manifest_error_code: "marketplace_validate_deadline_exceeded"`. |
| `plugin_errors` | One `{name, error, error_code}` for each plugin that, according to validation, a synchronization would skip. |
| `plugin_warnings` | One `{name, warnings: [{message, error_code}]}` for each plugin that has warnings (see [Report codes](https://platform.claude.com/docs/en/manage-claude/plugins-api#report-codes)). |
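
As a minimal sketch, a CI step could turn these fields into log lines and an exit code. It assumes the report is already parsed from JSON into a `dict`. The helpers `report_lines` and `exit_code` are hypothetical names, not part of any SDK.

```python
def report_lines(report: dict) -> list[str]:
    """Hypothetical helper: flatten a validation report into log lines."""
    if report["manifest_error_code"] is not None:
        # Nothing could be validated, so report only the manifest error.
        return [f"manifest: {report['manifest_error']} ({report['manifest_error_code']})"]

    lines = [
        f"error: {entry['name']}: {entry['error']} ({entry['error_code']})"
        for entry in report["plugin_errors"]
    ]
    for entry in report["plugin_warnings"]:
        for warning in entry["warnings"]:
            lines.append(
                f"warning: {entry['name']}: {warning['message']} ({warning['error_code']})"
            )
    return lines


def exit_code(report: dict) -> int:
    """Hypothetical helper: fail on errors only, because warnings leave `valid` true."""
    return 0 if report["valid"] else 1
```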

To validate a local copy of the marketplace directory instead, upload it as a `.zip`. The response is the same report:

<CodeGroup>
  ```bash cURL
  curl -X POST "https://api.anthropic.com/v1/organizations/plugin_marketplaces/validate_archive" \
    -H "x-api-key: $ANTHROPIC_API_KEY" \
    -H "anthropic-version: 2026-10-21" \
    -F "archive=@marketplace.zip"
  ```

  ```bash CLI
  ant organization:plugin-marketplaces validate-archive --archive marketplace.zip
  ```

  ```python Python
  import anthropic

  client = anthropic.Anthropic()

  with open("marketplace.zip", "rb") as archive:
      report = client.organization.plugin_marketplaces.validate_archive(archive=archive)

  print(f"valid: {str(report.valid).lower()}")
  print(f"total_plugin_count: {report.total_plugin_count}")
  ```

  ```typescript TypeScript
  import fs from "node:fs";
  import Anthropic from "@anthropic-ai/sdk";

  const client = new Anthropic();

  const report = await client.organization.pluginMarketplaces.validateArchive({
    archive: fs.createReadStream("marketplace.zip")
  });

  console.log(`valid: ${report.valid}`);
  console.log(`total_plugin_count: ${report.total_plugin_count}`);
  ```

  ```csharp C#
  AnthropicClient client = new();

  var report = await client.Organization.PluginMarketplaces.ValidateArchive(
      new() { Archive = File.OpenRead("marketplace.zip") }
  );

  Console.WriteLine($"valid: {report.Valid.ToString().ToLowerInvariant()}");
  Console.WriteLine($"total_plugin_count: {report.TotalPluginCount}");
  ```

  ```go Go
  client := anthropic.NewClient()

  archive, err := os.Open("marketplace.zip")
  if err != nil {
  	log.Fatal(err)
  }
  defer archive.Close()

  report, err := client.Organization.PluginMarketplaces.ValidateArchive(
  	context.Background(),
  	anthropic.OrganizationPluginMarketplaceValidateArchiveParams{
  		Archive: archive,
  	},
  )
  if err != nil {
  	log.Fatal(err)
  }

  fmt.Printf("valid: %t\n", report.Valid)
  fmt.Printf("total_plugin_count: %d\n", report.TotalPluginCount)
  ```

  ```java Java
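  import com.anthropic.client.AnthropicClient;
  import com.anthropic.client.okhttp.AnthropicOkHttpClient;
  import com.anthropic.models.organization.pluginmarketplaces.PluginMarketplaceValidateArchiveParams;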

  void main() {
      AnthropicClient client = AnthropicOkHttpClient.fromEnv();

      // Pass a Path so the `archive` part is sent with a file name, which this endpoint requires.
      var params = PluginMarketplaceValidateArchiveParams.builder()
          .archive(Path.of("marketplace.zip"))
          .build();
      var report = client.organization().pluginMarketplaces().validateArchive(params);

      IO.println("valid: " + report.valid());
      IO.println("total_plugin_count: " + report.totalPluginCount());
  }
  ```

  ```php PHP
  use Anthropic\Client;
  use Anthropic\Core\FileParam;

  $client = new Client();

  $archive = fopen('marketplace.zip', 'r')
      ?: throw new \RuntimeException('Could not open marketplace.zip');

  $report = $client->organization->pluginMarketplaces->validateArchive(
      archive: FileParam::fromResource($archive),
  );

  echo 'valid: ' . ($report->valid ? 'true' : 'false') . "\n";
  echo "total_plugin_count: {$report->totalPluginCount}\n";
  ```

  ```ruby Ruby
  require "anthropic"
  require "pathname"

  client = Anthropic::Client.new

  report = client.organization.plugin_marketplaces.validate_archive(
    archive: Pathname("marketplace.zip")
  )

  puts "valid: #{report.valid}"
  puts "total_plugin_count: #{report.total_plugin_count}"
  ```

  ```rust Rust
  use anthropic::{
      Upload, types::organization::plugin_marketplaces::PluginMarketplaceValidateArchiveParams,
  };

  let client = anthropic::Client::from_env()?;

  let archive = Upload::from_path("marketplace.zip").await?;
  let params = PluginMarketplaceValidateArchiveParams::new(archive);
  let report = client
      .organization()
      .plugin_marketplaces()
      .validate_archive(params)
      .await?;

  println!("valid: {}", report.valid);
  println!("total_plugin_count: {}", report.total_plugin_count);
  ```
</CodeGroup>

Apart from the responses every endpoint shares (see [Error responses](https://platform.claude.com/docs/en/manage-claude/plugins-api#error-responses) and [Rate limiting](https://platform.claude.com/docs/en/manage-claude/plugins-api#rate-limiting)), the request itself can fail in these ways:

| Status | Cause | What to do |
| ----- | ----- | ----- |
| 400 | **On `validate_repository`:** the body is not a JSON object, or it has a field other than `repository_url` and `ref`.<br />`repository_url` is missing, is longer than 2,048 characters, carries credentials, or is not of the form `https://github.com/{owner}/{repo}`. A `.git` suffix is accepted. Another host, a longer path such as a branch page’s `/tree/main`, or a port other than 443 or 80 is not.<br />`ref` is empty, is longer than 255 characters, contains `..`, or contains a character other than ASCII letters, digits, `.`, `_`, `-`, `+`, and `/`. A `ref` that passes these checks but names a branch the repository does not have is not refused: the request succeeds with `valid: false`, and `manifest_error` says the branch was not found.<br />**On `validate_archive`:** the body is not `multipart/form-data`; the `archive` part is missing, repeated, or not sent as a file part with a file name; or another form field is present. | Fix the request and resend. |
| 413 | On `validate_archive`: the `archive` part, or the request’s declared body length, exceeds 32 MB. | Validate the repository by URL instead, or trim the archive. |

#### Report codes

Each finding in a report has a stable code: `manifest_error_code` when nothing could be validated, `error_code` on each `plugin_errors` entry, and `error_code` on each warning. When a plugin has several problems, `error_code` is the code of the first problem, and `error` joins the messages of all of them.

New codes might be added. Treat a code that you do not recognize by where it appears:

* **In `manifest_error_code`:** The content could not be validated.
* **On a `plugin_errors` entry:** The plugin would be skipped.
* **On a warning:** Validation found no reason to skip the plugin.

These codes indicate transient conditions, so the same request might succeed later:

* `marketplace_host_rate_limited`
* `marketplace_host_server_error`
* `marketplace_host_timeout`
* `marketplace_host_unreachable`
* `marketplace_repo_access_denied`
* `marketplace_sync_transient_fetch_budget_exhausted`
* `marketplace_validate_network_error`
* `marketplace_validate_deadline_exceeded` (usually)
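
One way to use this list is to decide whether a failed validation is worth running again. This sketch assumes that a transient code can appear either in `manifest_error_code` or on a `plugin_errors` entry. `should_revalidate` is a hypothetical name.

```python
TRANSIENT_CODES = frozenset({
    "marketplace_host_rate_limited",
    "marketplace_host_server_error",
    "marketplace_host_timeout",
    "marketplace_host_unreachable",
    "marketplace_repo_access_denied",
    "marketplace_sync_transient_fetch_budget_exhausted",
    "marketplace_validate_network_error",
    "marketplace_validate_deadline_exceeded",  # usually transient, so cap your retries
})


def should_revalidate(report: dict) -> bool:
    """Hypothetical helper: True when a failed report has at least one transient code."""
    if report["valid"]:
        return False
    # Assumption: transient codes can appear in either of these places.
    codes = {entry["error_code"] for entry in report["plugin_errors"]}
    codes.add(report["manifest_error_code"])
    return not TRANSIENT_CODES.isdisjoint(codes)
```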

Validation runs only the content checks that a synchronization starts with, and it runs no content scan. A plugin with no errors in the report can therefore still fail or be skipped in a synchronization. For example, validation reports no error for files that the scan cannot check. When content scanning is on, a synchronization handles such files as follows:

* **An update to an existing plugin** is skipped if the synchronization finds the problem. The served version does not change.
* **A plugin that is new to the marketplace** is stored, but its scan ends `errored` and withholds it from members (see [If the scan ends in an error](https://platform.claude.com/docs/en/manage-claude/plugins-api/troubleshooting#errored-scans)).

The warning `marketplace_sync_plugin_not_scannable` is validation’s estimate that the files are [too repetitive for the scan](https://platform.claude.com/docs/en/manage-claude/plugins-api#repetitive-files). The report includes it even if your organization does not scan plugins, and a scan can end `errored` without it.

## Upload requirements

These rules apply to [Create a plugin](https://platform.claude.com/docs/en/manage-claude/plugins-api#create-a-plugin) and [Create a version](https://platform.claude.com/docs/en/manage-claude/plugins-api#create-a-version). When the server refuses an upload for breaking one, it returns `400` and stores no plugin or version, unless the rule says otherwise. That `400` has no `error_code` (see [Error responses](https://platform.claude.com/docs/en/manage-claude/plugins-api#error-responses)). Its `message` says what is wrong, but it might not list every problem.

The upload has this form:

* The upload is either one archive or a set of individual files.
* An archive is a ZIP file whose name ends in `.zip` or `.plugin`. It may wrap everything in one top-level folder.
* An archive must use DEFLATE or STORE compression. It cannot be encrypted or contain symbolic links.
* The upload cannot contain a file whose name ends in `.zip`. Packaged MCP servers (`.mcpb`, `.dxt`) are allowed.
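
A pipeline can check most of these rules locally before it uploads. The following is a minimal sketch using the standard `zipfile` module. `archive_problems` is a hypothetical name.

```python
import stat
import zipfile


def archive_problems(path: str) -> list[str]:
    """Hypothetical helper: check the form of a plugin archive before upload."""
    problems = []
    if not path.endswith((".zip", ".plugin")):
        problems.append("archive name must end in .zip or .plugin")
    with zipfile.ZipFile(path) as archive:
        for info in archive.infolist():
            if info.compress_type not in (zipfile.ZIP_STORED, zipfile.ZIP_DEFLATED):
                problems.append(f"{info.filename}: unsupported compression")
            if info.flag_bits & 0x1:  # bit 0 of the ZIP flags marks an encrypted entry
                problems.append(f"{info.filename}: encrypted")
            # On Unix-made archives, the high 16 bits hold the file mode.
            if stat.S_ISLNK(info.external_attr >> 16):
                problems.append(f"{info.filename}: symbolic link")
            if not info.is_dir() and info.filename.endswith(".zip"):
                problems.append(f"{info.filename}: nested .zip")
    return problems
```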

The manifest follows these rules:

* The upload must contain exactly one manifest, at `.claude-plugin/plugin.json`, which must declare a `name`.
* `name` may contain lowercase letters (from any alphabet), digits, and hyphens, up to 64 characters. Uppercase letters, spaces, underscores, and other punctuation are rejected.
* `displayName` is at most 64 characters and `description` at most 500.
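
These manifest rules can be sketched as a check on the parsed `plugin.json`. The sketch assumes that “lowercase letter” means Unicode category `Ll` and that “digit” means an ASCII digit, which might differ from the server’s exact test. `manifest_problems` is a hypothetical name.

```python
import unicodedata


def manifest_problems(manifest: dict) -> list[str]:
    """Hypothetical helper: check name, displayName, and description."""
    problems = []
    name = manifest.get("name")
    if not name:
        problems.append("name is required")
    else:
        if len(name) > 64:
            problems.append("name is longer than 64 characters")
        # Assumption: lowercase means Unicode category Ll, and digits are ASCII.
        if not all(
            unicodedata.category(ch) == "Ll" or ch in "0123456789-" for ch in name
        ):
            problems.append("name has a character that is not allowed")
    if len(manifest.get("displayName", "")) > 64:
        problems.append("displayName is longer than 64 characters")
    if len(manifest.get("description", "")) > 500:
        problems.append("description is longer than 500 characters")
    return problems
```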

Skills, commands, and agents follow these rules. The rules for skills cover a skill in `skills/` or in a path that the manifest lists under `skills`:

* Every `SKILL.md` needs valid YAML frontmatter with a `name` and `description`, neither containing XML tags such as `<example>`.
* Two skills cannot share a name. Neither can two commands or two agents. The name of a command or an agent in a subfolder of `commands/` or `agents/` includes the subfolder, unless the manifest names that file or subfolder directly.
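
For skills, a rough local check might look like the following. It assumes you have already parsed each `SKILL.md` frontmatter into a `dict` with a YAML parser of your choice, and its tag pattern is only an approximation of what counts as an XML tag. `skill_problems` is a hypothetical name.

```python
import re

# Assumption: an approximate pattern for opening, closing, or self-closing tags.
XML_TAG = re.compile(r"</?[A-Za-z][^<>]*>")


def skill_problems(frontmatter_by_path: dict[str, dict]) -> list[str]:
    """Hypothetical helper: check required fields, XML tags, and duplicate names."""
    problems = []
    first_path_by_name: dict[str, str] = {}
    for path, frontmatter in frontmatter_by_path.items():
        for field in ("name", "description"):
            value = frontmatter.get(field)
            if not value:
                problems.append(f"{path}: missing {field}")
            elif XML_TAG.search(str(value)):
                problems.append(f"{path}: {field} contains an XML tag")
        name = frontmatter.get("name")
        if name in first_path_by_name:
            problems.append(f"{path}: same name as {first_path_by_name[name]}")
        elif name:
            first_path_by_name[name] = path
    return problems
```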

Files and paths follow these rules:

* No file may be under a top-level `bin/` directory. Keep executables in another directory, as [Keep executables out of the top-level bin directory](https://claude.com/docs/plugins/org-sync#keep-executables-out-of-the-top-level-bin-directory) in the claude.ai documentation describes.
* File paths must be relative, contain no `..`, and use only letters, digits, spaces, and `_ . - / ( ) ,`.
* Two files cannot have paths that differ only in letter case, Unicode normalization, or trailing dots and spaces. For example, `Read.md` and `read.md` cannot both be uploaded.
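
The collision rule is easiest to test by reducing each path to a canonical key and looking for repeats. This sketch takes paths that are relative to the plugin root (with any wrapping folder removed), and it uses NFC normalization plus case folding as its key. `collision_key` and `path_problems` are hypothetical names.

```python
import unicodedata

ALLOWED_PUNCTUATION = set(" _.-/(),")


def collision_key(path: str) -> str:
    """Hypothetical helper: ignore case, normalization, and trailing dots and spaces."""
    folded = unicodedata.normalize("NFC", path).casefold()
    return "/".join(segment.rstrip(". ") for segment in folded.split("/"))


def path_problems(paths: list[str]) -> list[str]:
    """Hypothetical helper: check paths that are relative to the plugin root."""
    problems = []
    first_path_by_key: dict[str, str] = {}
    for path in paths:
        if path.startswith("bin/"):
            problems.append(f"{path}: under top-level bin/")
        if path.startswith("/") or ".." in path:
            problems.append(f"{path}: absolute or contains ..")
        composed = unicodedata.normalize("NFC", path)
        if not all(ch.isalnum() or ch in ALLOWED_PUNCTUATION for ch in composed):
            problems.append(f"{path}: character not allowed")
        key = collision_key(path)
        if key in first_path_by_key:
            problems.append(f"{path}: collides with {first_path_by_key[key]}")
        else:
            first_path_by_key[key] = path
    return problems
```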

These limits apply:

| What is limited | Limit |
| ----- | ----- |
| Request body | 200 MB. A larger body returns `413` with the error type `request_too_large`, not `400`. |
| Uncompressed files, in total | 200 MB |
| Number of files | 5,000. Anthropic can raise this limit. |
| Depth of a path | 12 levels, counting the file name and a top-level folder that wraps the archive |
| Length of a path | 472 characters, counting a top-level folder that wraps the archive |
| Length of a file name | 255 characters |
| Plugins in one marketplace | 1,000, counting plugins that this API does not list. Anthropic can raise this limit. |

The server makes other checks too, so an upload that follows every rule in this section can still be refused.
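
The file limits in the table can still be checked locally to catch the common failures early. In this sketch, each path includes any top-level folder that wraps the archive, and 200 MB is read as 200,000,000 bytes, which is a conservative assumption. `limit_problems` is a hypothetical name.

```python
MAX_TOTAL_BYTES = 200_000_000  # assumption: decimal megabytes, the stricter reading
MAX_FILES = 5_000  # Anthropic can raise this limit


def limit_problems(size_by_path: dict[str, int]) -> list[str]:
    """Hypothetical helper: map each file path to its uncompressed size in bytes."""
    problems = []
    if sum(size_by_path.values()) > MAX_TOTAL_BYTES:
        problems.append("uncompressed files exceed 200 MB")
    if len(size_by_path) > MAX_FILES:
        problems.append("more than 5,000 files")
    for path in size_by_path:
        segments = path.split("/")
        if len(segments) > 12:  # the file name counts as one level
            problems.append(f"{path}: deeper than 12 levels")
        if len(path) > 472:
            problems.append(f"{path}: path longer than 472 characters")
        if len(segments[-1]) > 255:
            problems.append(f"{path}: file name longer than 255 characters")
    return problems
```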

### Repetitive files

The content scan refuses a version whose files together unpack to more than 50 times the size of the archive that Anthropic stores for it. Anthropic can change this limit. While content scanning is on, an upload of such files returns `400`, and its `message` says that the files are too repetitive. Remove or shorten the repetitive file, which is often a log or a data file.

### Manifest values from a top-level skill file

A top-level `SKILL.md` adds to the manifest if its frontmatter declares plugin components under a manifest key, such as `commands` or `mcpServers`:

* The server merges those keys into the manifest, along with the frontmatter’s `description`, `version`, and `license`. The exception is `hooks`, which stay with the skill.
* The frontmatter’s `name` becomes the manifest’s `displayName`, cut to its first 64 characters.
* A `description` that the manifest takes from that `SKILL.md` is cut to its first 500 characters.
* `plugin.json` wins wherever both set a value.
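
To predict the resulting manifest when the frontmatter declares plugin components, these rules can be modeled roughly as follows. The sketch lists only the two component keys that this page gives as examples, and replaces whole values instead of merging nested ones. `merged_manifest` is a hypothetical name, not the server’s code.

```python
# The two component keys that this page gives as examples. `hooks` is left out
# because hooks stay with the skill.
COMPONENT_KEYS = ("commands", "mcpServers")


def merged_manifest(manifest: dict, frontmatter: dict) -> dict:
    """Hypothetical model of how a top-level SKILL.md that declares components adds to plugin.json."""
    from_skill = {
        key: frontmatter[key]
        for key in (*COMPONENT_KEYS, "version", "license")
        if key in frontmatter
    }
    if "description" in frontmatter:
        from_skill["description"] = frontmatter["description"][:500]
    if "name" in frontmatter:
        from_skill["displayName"] = frontmatter["name"][:64]
    # The manifest is unpacked last, so plugin.json wins on shared keys.
    return {**from_skill, **manifest}
```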

## Unrecognized values

Every set of string values on this page and in [Troubleshoot the Plugins API](https://platform.claude.com/docs/en/manage-claude/plugins-api/troubleshooting) (component types, `reach`, scan fields, marketplace `source`, error codes) might gain new values at any time. Handle a value you do not recognize as an unknown string instead of failing.
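
For example, a lookup with a fallback avoids the failure that a strict enum would cause. This sketch uses three scan states mentioned on this page. The labels and the name `scan_label` are hypothetical.

```python
# Hypothetical display labels for scan states mentioned on this page.
SCAN_LABELS = {
    "processing": "Scan in progress",
    "completed": "Scan finished",
    "errored": "Scan ended in an error",
}


def scan_label(status: str) -> str:
    """Hypothetical helper: keep an unknown value visible instead of raising."""
    return SCAN_LABELS.get(status, f"Unknown scan status: {status}")
```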

## Rate limiting

These limits apply to each organization:

| Requests | Limit |
| ----- | ----- |
| Reads: every `GET` endpoint on this page and marketplace validation | **300 requests per minute** |
| Writes: creating a plugin or version, changing the served version, deleting, setting or removing an installation setting, and updating a marketplace | **60 requests per minute** |
| Marketplace validation, across both endpoints | 10 requests per minute, in addition to the limit on reads. Both limits are checked before the request body is read. |

The limits are counted across all of your organization’s keys and are separate from your organization’s other Admin API limits. A read that passes `organization_id` counts against the limit of the organization the key was created in. If the key has no organization of its own, the read counts against the parent organization’s limit.

Requests over a limit return **429 Too Many Requests** with a `retry-after` header, which gives the number of seconds to wait. Responses include `anthropic-ratelimit-requests-*` headers for the limit that applies (on marketplace validation, its 10-per-minute limit; on a `429`, whichever limit refused the request).

An upload, a served-version change, or a validation can also return `429` with `retry-after` when the service briefly has no capacity for another one, and an upload returns `429` when your organization has exceeded its content-scan rate. Handle all of these the same way: wait for `retry-after`, then retry.

Separately from these limits, send installation-setting writes for the same plugin one at a time. When several arrive at the same time, some can be answered with `503` and `x-should-retry: true`, and those are safe to send again after a second or two (see [Set an installation setting](https://platform.claude.com/docs/en/manage-claude/plugins-api#set-an-installation-setting)).
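
If you call the API without an SDK, a retry loop might look like this minimal sketch. `send` stands for any function of yours that makes the request and returns the status, the headers with lowercase names, and the body. The function name, the five-attempt cap, and the one-second fallback are assumptions.

```python
import time


def send_with_retry(send, setting_write=False, max_attempts=5, sleep=time.sleep):
    """Hypothetical helper: retry on 429, and on a retryable 503 for setting writes."""
    for attempt in range(1, max_attempts + 1):
        status, headers, body = send()
        if status == 429:
            # Assumption: wait 1 second if the header is somehow absent.
            delay = float(headers.get("retry-after", 1))
        elif setting_write and status == 503 and headers.get("x-should-retry") == "true":
            delay = 2.0  # "a second or two"
        else:
            break  # success, or a failure this loop does not retry
        if attempt < max_attempts:
            sleep(delay)
    return status, headers, body
```

The `503` branch is off by default because the guidance about resending applies to installation-setting writes.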

## Pagination

List endpoints use an **opaque cursor**. The first request returns up to `limit` rows plus a `next_page` cursor. Pass the cursor unchanged as the `page` parameter on the next request, and repeat until `next_page` is `null`. Don’t parse, modify, or construct the cursor yourself.

[List plugins](https://platform.claude.com/docs/en/manage-claude/plugins-api#list-plugins) might return a page with fewer than `limit` rows, or with no rows, while `next_page` is still set. A short or empty page is therefore not always the last one. The list iterators in every SDK except PHP allow for this, and so does the CLI except with `--format raw`: they request the next page while `next_page` is set. In PHP and cURL, request each page yourself and pass its `next_page` as `page`.

`limit` defaults to 20 and has a minimum of 1. The maximum is 100 for plugins, installation settings, and shares, and 1,000 for versions and marketplaces. Every list is ordered newest first.

## Error responses

Error responses follow the standard shape documented in [Claude API errors](https://platform.claude.com/docs/en/api/errors). Quote the `request_id` from the response body when contacting support.

| Status | Meaning |
| ----- | ----- |
| 400 | Invalid input, or the operation does not apply to this plugin or marketplace (see each endpoint’s section). Also returned for a query parameter the endpoint does not recognize, and for an organization that is not a Claude Enterprise organization (`this endpoint is not supported for this organization type`). A request that does not send the `ce-plugins-2026-09-01` beta also returns `400` if its `anthropic-version` header is missing or invalid, or if it sends a beta that the API does not recognize, a beta that your organization does not have access to, or two betas that conflict. |
| 401 | Missing `x-api-key` header, or the key is not recognized. |
| 403 | The key is missing the required scope, or the request uploads to, changes the served version of, or sets the default for a member’s plugin or personal marketplace. (Deleting a member’s plugin is allowed.) |
| 404 | Resource not found. Also returned when the API is not enabled for your organization, so that the endpoints read as nonexistent. |
| 409 | A name is taken, a version’s `content_scan` reads `processing`, or a conflicting upload is in progress. |
| 413 | The request body is over the size limit: 200 MB for an upload, 32 MB for marketplace validation. |
| 429 | Rate limit exceeded. See [Rate limiting](https://platform.claude.com/docs/en/manage-claude/plugins-api#rate-limiting). |
| 500 | Internal error. |
| 503 | Usually a temporary failure. Retry with backoff, up to a limit of your own, if the request is safe to repeat (see the list after this table). For installation-setting writes, see [Set an installation setting](https://platform.claude.com/docs/en/manage-claude/plugins-api#set-an-installation-setting). |

After a `500`, a `503`, or a lost response, what you can repeat depends on the request:

* **An upload:** It might have been stored. Read [If an upload fails](https://platform.claude.com/docs/en/manage-claude/plugins-api/troubleshooting#retrying-uploads) before you send it again.
* **Reading, validating, changing the served version, or setting an installation setting or a marketplace default:** Safe to repeat.
* **Deleting a plugin or removing an installation setting:** A repeat returns `404` if the first request succeeded. Treat that as success if the IDs in the request are right.
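
These rules can be encoded in a client roughly as follows. The operation names and the helpers `may_repeat` and `delete_succeeded` are hypothetical labels for this sketch, not API identifiers.

```python
# Hypothetical operation names. Uploads are left out on purpose: check whether
# the upload was stored before you send it again.
REPEATABLE = frozenset({
    "read",
    "validate",
    "change_served_version",
    "set_installation_setting",
    "set_marketplace_default",
    "delete_plugin",
    "remove_installation_setting",
})


def may_repeat(operation: str) -> bool:
    """Hypothetical helper: True if the request can be resent without a check."""
    return operation in REPEATABLE


def delete_succeeded(status: int, is_repeat: bool) -> bool:
    """Hypothetical helper: a 404 on a repeat counts as success if the IDs are right."""
    return 200 <= status < 300 or (is_repeat and status == 404)
```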

When one status has several causes that you would handle differently, the error also carries `error.details.error_code`, and `error.details.plugin_id` or `error.details.plugin_version_id` when the cause involves one:

```json
{
  "type": "error",
  "error": {
    "type": "invalid_request_error",
    "message": "...",
    "details": {
      "error_code": "plugin_name_taken",
      "plugin_id": "plugin_01Hq3vX8kZcN2mB7pR4tY9wL"
    }
  },
  "request_id": "req_018EeWyXxfu5pfWkrYcMdjWG"
}
```

| `error_code` | Status | Meaning and what to do |
| ----- | ----- | ----- |
| `plugin_name_taken` | 409 | The marketplace already holds this name. `details.plugin_id` is the plugin that holds it, and someone else might have made it. To see who, [get the plugin](https://platform.claude.com/docs/en/manage-claude/plugins-api#get-a-plugin) and read its `created_by`, which is `null` when no creator is recorded. Upload versions to it only if it is the plugin you meant to update. Otherwise, or when `plugin_id` is absent, upload under another name. |
| `skill_name_taken` | 409 | The plugin is in the library marketplace and one of its skills has the name of an organization skill. `details.skill_name` names it. Retry with an upload or a version that has no skill of that name. You can also remove the organization skill in claude.ai. |
| `registration_pending` | 503 | The files were stored, but the plugin’s skills could not yet be made available to members. See [If an upload returns `registration_pending`](https://platform.claude.com/docs/en/manage-claude/plugins-api/troubleshooting#run-the-registration-again). |
| `scan_pending` | 409 | The version’s `content_scan` reads `processing`. Retry once the scan finishes. |
| `scan_failed` | 400 | The version’s scan blocks it, so it cannot be served (see [Content scanning](https://platform.claude.com/docs/en/manage-claude/plugins-api#content-scanning)). Choose another version or see [If the scan blocks a version](https://platform.claude.com/docs/en/manage-claude/plugins-api/troubleshooting#if-the-scan-blocks-a-version). |
| `cmek_key_disabled`, `cmek_key_network_blocked` | 400 | Your organization’s customer-managed encryption key is unavailable. See [Customer-managed encryption keys](https://platform.claude.com/docs/en/manage-claude/plugins-api#customer-managed-encryption-keys). |
| `sandbox_egress_restricted` | 403 | The request came from a sandbox in which Claude runs code, and that sandbox has restricted network access. Send the request from outside the sandbox. |
| `unsupported_charset` | 400 | On an upload or `validate_archive`, the request’s `Content-Type` header names a charset other than UTF-8, ISO-8859-1, or US-ASCII. Send the request with no charset, or with one of these. |

New codes might be added. Treat a code you do not recognize the way you treat its status.
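
A handler could branch on `error_code` first and fall back to the status, as in this minimal sketch. It covers only some of the codes, and the name `next_step` and the strings it returns are hypothetical.

```python
# Hypothetical summaries for a few of the codes in the table.
STEP_BY_CODE = {
    "scan_pending": "retry after the scan finishes",
    "scan_failed": "choose another version",
    "cmek_key_disabled": "restore the encryption key",
    "cmek_key_network_blocked": "restore the encryption key",
}


def next_step(status: int, body: dict) -> str:
    """Hypothetical helper: pick an action from an error response."""
    details = body.get("error", {}).get("details") or {}
    code = details.get("error_code")
    if code == "plugin_name_taken":
        plugin_id = details.get("plugin_id")
        if plugin_id is None:
            return "upload under another name"
        return f"check created_by on {plugin_id}"
    if code in STEP_BY_CODE:
        return STEP_BY_CODE[code]
    # No code, or one this sketch does not know: handle it by its status.
    if status == 429:
        return "wait for retry-after"
    if status >= 500:
        return "retry if the request is safe to repeat"
    return f"look up status {status} in the status table"
```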

## Troubleshooting

If a content scan blocks a version or an upload fails, see [Troubleshoot the Plugins API](https://platform.claude.com/docs/en/manage-claude/plugins-api/troubleshooting).

## Activity Feed events

Writes through this API are recorded on your organization’s Compliance API Activity Feed (see [Query the Activity Feed](https://platform.claude.com/docs/en/manage-claude/compliance-activity-feed)), attributed to the API key as an `api_actor` carrying its `apikey_` ID. The same actor appears in `created_by` on the plugins and versions the key creates. A write that changes no field or setting records nothing.

| Event | Emitted when |
| ----- | ----- |
| `claude_plugin_created` | A plugin is created by an upload (here or in claude.ai) or by an accepted request to publish. A plugin created by a Git synchronization emits only `claude_plugin_version_created`. |
| `claude_plugin_version_created` | A version is stored. Versions stored by a Git synchronization are attributed to a `system_actor`. |
| `claude_plugin_updated` | A new version is uploaded to an existing plugin. |
| `claude_plugin_served_version_updated` | The served version changes. |
| `claude_plugin_deleted` | A plugin is deleted on its own, here or in claude.ai. |
| `plugin_installation_preference_updated` | An installation setting is set or removed. |
| `marketplace_created` | The first upload creates the library marketplace. |
| `marketplace_updated` | A marketplace’s default installation setting changes, or an administrator or owner starts a synchronization in claude.ai. |
| `marketplace_deleted` | A marketplace is deleted in claude.ai together with its plugins (no per-plugin events). |
| `claude_plugin_archive_accessed` | A member-owned plugin’s archive is downloaded. A record is not guaranteed (see [Download a version’s files](https://platform.claude.com/docs/en/manage-claude/plugins-api#download-a-versions-files)). No other read through this API is recorded. |
| `claude_plugin_security_scan_completed` | A content scan ends with `status: completed`, whatever its `assessment`. A scan that ends `errored` emits no event. |

The plugin, version, and marketplace IDs in these events are the same IDs this API returns. An event can also name a marketplace that this API does not list, such as a marketplace of plugins that Anthropic publishes. `plugin_installation_preference_updated` identifies the plugin by its `name` and `marketplace_id` rather than its `id`. In `claude_plugin_security_scan_completed`, `plugin_version` is not a version ID, and no field of a [plugin version](https://platform.claude.com/docs/en/manage-claude/plugins-api#plugin-versions) corresponds to it.

Changing a marketplace’s default installation setting records one `marketplace_updated` event. It records no per-plugin events, even though the organization-wide value of every plugin that inherits the default changes.

Shares given or withdrawn in claude.ai appear on the feed as `role_assignment_granted` and `role_assignment_revoked` events.

This API does not report deletions: a deleted plugin is absent from the next list. A plugin removed by a Git synchronization, by deleting its marketplace (one `marketplace_deleted` event), or by deleting a member’s account or the organization emits no per-plugin event, so re-list the full inventory periodically to catch removals.
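
One way to catch removals is to compare each full listing with the previous one. This sketch assumes that both listings are complete and that each plugin row has an `id`. `removed_plugins` is a hypothetical name.

```python
def removed_plugins(previous: list[dict], current: list[dict]) -> list[dict]:
    """Hypothetical helper: rows from the previous listing that are now absent.

    Assumption: both lists were paged to the end. A partial listing would
    report plugins as removed when they still exist.
    """
    current_ids = {plugin["id"] for plugin in current}
    return [plugin for plugin in previous if plugin["id"] not in current_ids]
```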

## Customer-managed encryption keys

If your organization uses a [customer-managed encryption key](https://platform.claude.com/docs/en/manage-claude/cmek), a version’s files and five of its fields are encrypted with it: `display_name`, `description`, `manifest_version`, `release_notes`, and `components`. While the key is unavailable, the following applies:

* Reads and lists normally still succeed, with those five fields returned as `null`. The other fields are returned as usual.
* The `null` values can appear on every plugin and version in the response, so a `null` there does not show that none was declared.
* Downloading an archive, creating a plugin or a version, and changing the served version return `400` with `cmek_key_disabled` or `cmek_key_network_blocked`.
* Deleting a plugin in the library marketplace can return `400 cmek_key_disabled`. The plugin is then not deleted, because its skills must first be withdrawn from claude.ai and that needs the key. Installation settings work normally.
* Any of these requests can also return `503` (see [Error responses](https://platform.claude.com/docs/en/manage-claude/plugins-api#error-responses)).

Restoring the key clears all of these.
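
If you mirror the inventory into your own store, you might not want these `null` values to overwrite what you saved earlier. The following sketch uses a heuristic of its own, not an API signal: it treats a row whose five fields are all `null` as possibly unreadable. `refreshed_row` is a hypothetical name.

```python
ENCRYPTED_FIELDS = (
    "display_name",
    "description",
    "manifest_version",
    "release_notes",
    "components",
)


def refreshed_row(cached: dict, fresh: dict) -> dict:
    """Hypothetical helper: update a cached row from a new read."""
    # Assumption: all five fields being null suggests the key is unavailable.
    if all(fresh.get(field) is None for field in ENCRYPTED_FIELDS):
        kept = {field: cached[field] for field in ENCRYPTED_FIELDS if field in cached}
        return {**fresh, **kept}  # take the other fields from the new read
    return dict(fresh)
```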

## See also

<CardGroup cols={2}>
  <Card title="Admin API keys and tokens" href="https://platform.claude.com/docs/en/manage-claude/admin-api-keys">
    Where your primary owner creates a scoped key.
  </Card>

  <Card title="User management" href="https://platform.claude.com/docs/en/manage-claude/user-management">
    The group endpoints that supply the `rbac_group_` IDs used in installation settings.
  </Card>

  <Card title="Compliance API Activity Feed" href="https://platform.claude.com/docs/en/manage-claude/compliance-activity-feed">
    Where to query the events that this API emits.
  </Card>

  <Card title="Analytics APIs" href="https://platform.claude.com/docs/en/manage-claude/analytics-api">
    Plugin and skill usage reporting for Claude Enterprise.
  </Card>
</CardGroup>