---
title: Read Claude Academy enrollments with the Admin API
url: https://platform.claude.com/docs/en/manage-claude/academy-enrollments
description: List which members of your Claude Enterprise organization took which Claude Academy courses. Read what changed since your last run.
---

[Claude Academy](https://academy.claude.com) is Anthropic’s site for courses on using Claude. An enrollment is one member’s record in one course. The Admin API lists your organization’s enrollments so that your own systems can show who took each course and who completed it.

## When to use the enrollments endpoint

Use the enrollments endpoint when you:

* Want your learning management system to show the Claude Academy courses that members completed
* Want to match completed courses with your own list of teams or departments
* Want to recognize members who earn a badge

To see your organization’s report without writing code, [find **Org reports** in Claude Academy](https://academy.claude.com/help/faq#org-reports-access).

The enrollments endpoint is available only to Claude Enterprise organizations that don’t have HIPAA readiness enabled.

## Before you begin

You need:

* **An Enterprise Admin API key** with the [`read:academy` scope](https://platform.claude.com/docs/en/manage-claude/enterprise-admin-api-key-scopes#admin-api-claude-academy-enrollments). Ask your organization’s [primary owner](https://platform.claude.com/docs/en/manage-claude/user-management#organization-roles) to [create one in claude.ai](https://platform.claude.com/docs/en/manage-claude/admin-api-keys#create-a-key-for-a-claude-enterprise-organization). You can’t add the scope to an existing key, and the key reads only the organization that it’s created in.
* **The latest SDK or `ant` CLI**, if you use one. See [Client SDKs](https://platform.claude.com/docs/en/cli-sdks-libraries/overview#client-sdks) or [CLI installation](https://platform.claude.com/docs/en/cli-sdks-libraries/cli/quickstart#installation).

Anyone who has the key can read your members’ email addresses and course records, so store it in a secrets manager. The samples read it from the `ANTHROPIC_API_KEY` environment variable.

## List enrollments

This request lists enrollments from least recently changed to most recently changed. With this order, your next run can start at the last enrollment that you read and [read only what changed](https://platform.claude.com/docs/en/manage-claude/academy-enrollments#read-changes):

<CodeGroup>
  ```bash cURL
  # Returns one page. For the next page, send the same request with `page` set to the response's `next_page`. On the last page, `next_page` is `null`.
  curl --fail-with-body -sS -G \
    "https://api.anthropic.com/v1/organizations/academy/enrollments" \
    -d "order_by=updated_at" \
    -d "order=asc" \
    -d "limit=1000" \
    -H "x-api-key: $ANTHROPIC_API_KEY" \
    -H "anthropic-version: 2026-10-21"
  ```

  ```bash CLI
  # Automatically fetches more pages as needed, so `--limit` sets the page size, not the total.
  ant organization:academy:enrollments list \
    --order-by updated_at \
    --order asc \
    --limit 1000
  ```

  ```python Python
  import anthropic

  client = anthropic.Anthropic()

  enrollments = client.organization.academy.enrollments.list(
      order_by="updated_at", order="asc", limit=1000
  )

  # Automatically fetches more pages as needed, so `limit` sets the page size, not the total.
  for enrollment in enrollments:
      if enrollment.actor.type == "user_actor":
          print(
              f"{enrollment.actor.user_id}: {enrollment.course_id} "
              f"({enrollment.status.type}, {enrollment.updated_at.isoformat()})"
          )
  ```

  ```typescript TypeScript
  import Anthropic from "@anthropic-ai/sdk";

  const client = new Anthropic();

  const enrollments = await client.organization.academy.enrollments.list({
    order_by: "updated_at",
    order: "asc",
    limit: 1000
  });

  // Automatically fetches more pages as needed, so `limit` sets the page size, not the total.
  for await (const enrollment of enrollments) {
    if (enrollment.actor.type === "user_actor") {
      console.log(
        `${enrollment.actor.user_id}: ${enrollment.course_id} (${enrollment.status.type}, ${enrollment.updated_at})`
      );
    }
  }
  ```

  ```csharp C#
  using Anthropic;
  using Anthropic.Models.Organization.Academy.Enrollments;

  AnthropicClient client = new();

  var page = await client.Organization.Academy.Enrollments.List(new()
  {
      OrderBy = AcademyEnrollmentListOrderBy.UpdatedAt,
      Order = AcademyEnrollmentListOrder.Asc,
      Limit = 1000,
  });

  // Automatically fetches more pages as needed, so `Limit` sets the page size, not the total.
  await foreach (var enrollment in page.Paginate())
  {
      if (enrollment.Actor.TryPickUser(out var user))
      {
          Console.WriteLine($"{user.UserID}: {enrollment.CourseID} ({enrollment.Status.Type.Raw()}, {enrollment.UpdatedAt:O})");
      }
  }
  ```

  ```go Go
  package main

  import (
  	"context"
  	"fmt"
  	"log"
  	"time"

  	"github.com/anthropics/anthropic-sdk-go/v2"
  )

  func main() {
  	client := anthropic.NewClient()

  	enrollments := client.Organization.Academy.Enrollments.ListAutoPaging(
  		context.Background(),
  		anthropic.OrganizationAcademyEnrollmentListParams{
  			OrderBy: anthropic.OrganizationAcademyEnrollmentListParamsOrderByUpdatedAt,
  			Order:   anthropic.OrganizationAcademyEnrollmentListParamsOrderAsc,
  			Limit:   anthropic.Int(1000),
  		},
  	)

  	// Automatically fetches more pages as needed, so `Limit` sets the page size, not the total.
  	for enrollments.Next() {
  		enrollment := enrollments.Current()
  		if enrollment.Actor.Type == "user_actor" {
  			fmt.Printf("%s: %s (%s, %s)\n", enrollment.Actor.UserID, enrollment.CourseID, enrollment.Status.Type, enrollment.UpdatedAt.Format(time.RFC3339Nano))
  		}
  	}
  	if err := enrollments.Err(); err != nil {
  		log.Fatal(err)
  	}
  }
  ```

  ```java Java
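  import com.anthropic.client.AnthropicClient;
  import com.anthropic.client.okhttp.AnthropicOkHttpClient;
  import com.anthropic.models.organization.academy.enrollments.EnrollmentListParams;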

  void main() {
      AnthropicClient client = AnthropicOkHttpClient.fromEnv();

      var params = EnrollmentListParams.builder()
          .orderBy(EnrollmentListParams.OrderBy.UPDATED_AT)
          .order(EnrollmentListParams.Order.ASC)
          .limit(1000)
          .build();
      var enrollments = client.organization().academy().enrollments().list(params);

      // Automatically fetches more pages as needed, so `limit` sets the page size, not the total.
      for (var enrollment : enrollments.autoPager()) {
          enrollment.actor().user().ifPresent(user ->
              IO.println(user.userId() + ": " + enrollment.courseId() + " (" + enrollment.status().type().asString() + ", " + enrollment.updatedAt() + ")")
          );
      }
  }
  ```

  ```php PHP
  <?php

  use Anthropic\Client;

  require_once __DIR__ . '/vendor/autoload.php';

  $client = new Client();

  $enrollments = $client->organization->academy->enrollments->list(
      orderBy: 'updated_at',
      order: 'asc',
      limit: 1000,
  );

  // Automatically fetches more pages as needed, so `limit` sets the page size, not the total.
  foreach ($enrollments->pagingEachItem() as $enrollment) {
      if ($enrollment->actor->type === 'user_actor') {
          echo "{$enrollment->actor->userID}: {$enrollment->courseID} ({$enrollment->status->type}, {$enrollment->updatedAt->format(\DateTimeInterface::RFC3339_EXTENDED)})\n";
      }
  }
  ```

  ```ruby Ruby
  require "anthropic"
  require "time"

  client = Anthropic::Client.new

  enrollments = client.organization.academy.enrollments.list(
    order_by: :updated_at,
    order: :asc,
    limit: 1000
  )

  # Automatically fetches more pages as needed, so `limit` sets the page size, not the total.
  enrollments.auto_paging_each do |enrollment|
    if enrollment.actor.type == :user_actor
      puts "#{enrollment.actor.user_id}: #{enrollment.course_id} (#{enrollment.status.type}, #{enrollment.updated_at.iso8601(3)})"
    end
  end
  ```

  ```rust Rust
  use anthropic::types::organization::academy::enrollments::{
      AcademyEnrollmentActor, EnrollmentListOrder, EnrollmentListOrderBy, EnrollmentListParams,
  };

  // cargo add anthropic --features admin
  let client = anthropic::Client::from_env()?;

  let params = EnrollmentListParams::new()
      .order_by(EnrollmentListOrderBy::UpdatedAt)
      .order(EnrollmentListOrder::Asc)
      .limit(1000);
  let mut enrollments = client
      .organization()
      .academy()
      .enrollments()
      .list(params)
      .auto_pager();

  // Automatically fetches more pages as needed, so `limit` sets the page size, not the total.
  while let Some(enrollment) = enrollments.try_next().await? {
      if let AcademyEnrollmentActor::User(user) = &enrollment.actor {
          println!(
              "{}: {} ({}, {})",
              user.user_id,
              enrollment.course_id,
              enrollment.status.kind(),
              enrollment.updated_at
          );
      }
  }
  ```
</CodeGroup>

```json Response
{
  "data": [
    {
      "type": "academy_enrollment",
      "id": "acen_01HXYZABCDEFGH",
      "actor": {
        "type": "user_actor",
        "user_id": "user_01J3K4L5M6N7P8",
        "email_address": "sam@example.com"
      },
      "course_id": "acco_tk9do23ky8ac",
      "course_title": "Claude Code 101",
      "status": {
        "type": "completed",
        "completed_at": "2026-10-08T18:04:00Z"
      },
      "created_at": "2026-10-03T16:20:00Z",
      "updated_at": "2026-10-08T18:04:10.250000Z",
      "badge_issued_at": "2026-10-08T18:04:10Z"
    }
  ],
  "next_page": null
}
```

For what each field holds, see [Enrollment fields](https://platform.claude.com/docs/en/manage-claude/academy-enrollments/fields-and-rules#fields). Anthropic can add types of actor, so check that `actor.type` is `user_actor` before you read the actor’s other fields.
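If you parse the JSON response yourself, the actor check might look like this minimal sketch. The `member_rows` helper, the second enrollment, and its `example_future_actor` type are hypothetical. They stand in for an actor type that your code doesn’t know yet.

```python
def member_rows(enrollments):
    """Hypothetical helper: yield (user_id, email_address, course_id) per member enrollment."""
    for enrollment in enrollments:
        actor = enrollment["actor"]
        # Other actor types might not have these fields, so skip them before reading.
        if actor["type"] != "user_actor":
            continue
        yield actor["user_id"], actor["email_address"], enrollment["course_id"]


data = [
    {
        "actor": {
            "type": "user_actor",
            "user_id": "user_01J3K4L5M6N7P8",
            "email_address": "sam@example.com",
        },
        "course_id": "acco_tk9do23ky8ac",
    },
    # Hypothetical enrollment with an actor type invented for this example.
    {"actor": {"type": "example_future_actor"}, "course_id": "acco_tk9do23ky8ac"},
]

rows = list(member_rows(data))
print(rows)  # Only the `user_actor` enrollment is included.
```

Skipping unknown types keeps the run working if a new type appears. You might also log the skipped enrollments so that you notice them.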

If `data` is empty, no enrollments [count toward your organization](https://platform.claude.com/docs/en/manage-claude/academy-enrollments/fields-and-rules#listed-enrollments).
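The SDKs and the CLI fetch more pages for you. If you call the endpoint directly, you follow `next_page` yourself. This sketch shows one way to do that with the Python standard library, using the URL and headers from the cURL request. The `fetch_page` and `iter_enrollments` helpers and the 30-second timeout are assumptions, and the sketch has no retries.

```python
import json
import os
import urllib.parse
import urllib.request

URL = "https://api.anthropic.com/v1/organizations/academy/enrollments"


def fetch_page(params):
    """Hypothetical helper: send one request and return the parsed response body."""
    request = urllib.request.Request(
        f"{URL}?{urllib.parse.urlencode(params)}",
        headers={
            "x-api-key": os.environ["ANTHROPIC_API_KEY"],
            "anthropic-version": "2026-10-21",
        },
    )
    # The timeout is an assumed value. Tune it for your environment.
    with urllib.request.urlopen(request, timeout=30) as response:
        return json.load(response)


def iter_enrollments(params, fetch=fetch_page):
    """Hypothetical helper: yield every enrollment across all pages."""
    page_params = dict(params)
    while True:
        body = fetch(page_params)
        yield from body["data"]
        # On the last page, `next_page` is null, which Python parses as None.
        if body["next_page"] is None:
            return
        # Send the same request again, with `page` set to the response's `next_page`.
        page_params = {**params, "page": body["next_page"]}
```

For example, loop over `iter_enrollments({"order_by": "updated_at", "order": "asc", "limit": 1000})` to read the whole list. The `fetch` parameter lets you test the loop without calling the API.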

## Check completions and badges

Each enrollment records completion and the badge in separate fields. Read the field that answers your question:

* **Whether the member completed the course:** Check that `status.type` is `completed`. Don’t check the badge instead, because some courses have no badge, and a badge can be deleted or revoked.
* **Whether and when the member got the course’s badge:** Read `badge_issued_at` (csharp, go: `BadgeIssuedAt`; java: `badgeIssuedAt()`; php: `badgeIssuedAt`).
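A minimal sketch of both checks on a parsed JSON enrollment follows. The `summarize` helper and the sample enrollment are hypothetical, and `badge_issued_at` is `null` when the member has no badge.

```python
def summarize(enrollment):
    """Hypothetical helper: report completion and the badge as separate facts."""
    status = enrollment["status"]
    # Completion comes from the status, never from the badge.
    completed = status["type"] == "completed"
    return {
        "completed": completed,
        "completed_at": status.get("completed_at") if completed else None,
        # The field is null when there is no badge.
        "badge_issued_at": enrollment.get("badge_issued_at"),
    }


# Hypothetical enrollment: the member completed the course but has no badge.
enrollment = {
    "status": {"type": "completed", "completed_at": "2026-10-08T18:04:00Z"},
    "badge_issued_at": None,
}

summary = summarize(enrollment)
print(summary["completed"], summary["badge_issued_at"])  # True None
```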

## Read only what changed

On each later run, filter by the largest `updated_at` (csharp, go: `UpdatedAt`; java: `updatedAt()`; php: `updatedAt`) that you’ve read so far. This request lists the enrollments that were updated at or after that time:

<CodeGroup>
  ```bash cURL
  # Returns one page. For the next page, send the same request with `page` set to the response's `next_page`. On the last page, `next_page` is `null`.
  curl --fail-with-body -sS -G \
    "https://api.anthropic.com/v1/organizations/academy/enrollments" \
    -d "updated_at[gte]=2026-10-08T18:04:10.250000Z" \
    -d "order_by=updated_at" \
    -d "order=asc" \
    -d "limit=1000" \
    -H "x-api-key: $ANTHROPIC_API_KEY" \
    -H "anthropic-version: 2026-10-21"
  ```

  ```bash CLI
  # Automatically fetches more pages as needed, so `--limit` sets the page size, not the total.
  ant organization:academy:enrollments list \
    --updated-at-gte 2026-10-08T18:04:10.250000Z \
    --order-by updated_at \
    --order asc \
    --limit 1000
  ```

  ```python Python
  import anthropic

  client = anthropic.Anthropic()

  last_updated_at = "2026-10-08T18:04:10.250000Z"

  enrollments = client.organization.academy.enrollments.list(
      updated_at_gte=last_updated_at,
      order_by="updated_at",
      order="asc",
      limit=1000,
  )

  # Automatically fetches more pages as needed, so `limit` sets the page size, not the total.
  for enrollment in enrollments:
      if enrollment.actor.type == "user_actor":
          print(
              f"{enrollment.actor.user_id}: {enrollment.course_id} "
              f"({enrollment.status.type}, {enrollment.updated_at.isoformat()})"
          )
  ```

  ```typescript TypeScript
  import Anthropic from "@anthropic-ai/sdk";

  const client = new Anthropic();

  const lastUpdatedAt = "2026-10-08T18:04:10.250000Z";

  const enrollments = await client.organization.academy.enrollments.list({
    "updated_at[gte]": lastUpdatedAt,
    order_by: "updated_at",
    order: "asc",
    limit: 1000
  });

  // Automatically fetches more pages as needed, so `limit` sets the page size, not the total.
  for await (const enrollment of enrollments) {
    if (enrollment.actor.type === "user_actor") {
      console.log(
        `${enrollment.actor.user_id}: ${enrollment.course_id} (${enrollment.status.type}, ${enrollment.updated_at})`
      );
    }
  }
  ```

  ```csharp C#
  using Anthropic;
  using Anthropic.Models.Organization.Academy.Enrollments;

  AnthropicClient client = new();

  var lastUpdatedAt = DateTimeOffset.Parse("2026-10-08T18:04:10.250000Z");

  var page = await client.Organization.Academy.Enrollments.List(new()
  {
      UpdatedAtGte = lastUpdatedAt,
      OrderBy = AcademyEnrollmentListOrderBy.UpdatedAt,
      Order = AcademyEnrollmentListOrder.Asc,
      Limit = 1000,
  });

  // Automatically fetches more pages as needed, so `Limit` sets the page size, not the total.
  await foreach (var enrollment in page.Paginate())
  {
      if (enrollment.Actor.TryPickUser(out var user))
      {
          Console.WriteLine($"{user.UserID}: {enrollment.CourseID} ({enrollment.Status.Type.Raw()}, {enrollment.UpdatedAt:O})");
      }
  }
  ```

  ```go Go
  package main

  import (
  	"context"
  	"fmt"
  	"log"
  	"time"

  	"github.com/anthropics/anthropic-sdk-go/v2"
  )

  func main() {
  	client := anthropic.NewClient()

  	lastUpdatedAt := time.Date(2026, 10, 8, 18, 4, 10, 250_000_000, time.UTC)

  	enrollments := client.Organization.Academy.Enrollments.ListAutoPaging(
  		context.Background(),
  		anthropic.OrganizationAcademyEnrollmentListParams{
  			UpdatedAtGte: anthropic.Time(lastUpdatedAt),
  			OrderBy:      anthropic.OrganizationAcademyEnrollmentListParamsOrderByUpdatedAt,
  			Order:        anthropic.OrganizationAcademyEnrollmentListParamsOrderAsc,
  			Limit:        anthropic.Int(1000),
  		},
  	)

  	// Automatically fetches more pages as needed, so `Limit` sets the page size, not the total.
  	for enrollments.Next() {
  		enrollment := enrollments.Current()
  		if enrollment.Actor.Type == "user_actor" {
  			fmt.Printf("%s: %s (%s, %s)\n", enrollment.Actor.UserID, enrollment.CourseID, enrollment.Status.Type, enrollment.UpdatedAt.Format(time.RFC3339Nano))
  		}
  	}
  	if err := enrollments.Err(); err != nil {
  		log.Fatal(err)
  	}
  }
  ```

  ```java Java
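  import com.anthropic.client.AnthropicClient;
  import com.anthropic.client.okhttp.AnthropicOkHttpClient;
  import com.anthropic.models.organization.academy.enrollments.EnrollmentListParams;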
  import java.time.OffsetDateTime;

  void main() {
      AnthropicClient client = AnthropicOkHttpClient.fromEnv();

      var lastUpdatedAt = OffsetDateTime.parse("2026-10-08T18:04:10.250000Z");

      var params = EnrollmentListParams.builder()
          .updatedAtGte(lastUpdatedAt)
          .orderBy(EnrollmentListParams.OrderBy.UPDATED_AT)
          .order(EnrollmentListParams.Order.ASC)
          .limit(1000)
          .build();
      var enrollments = client.organization().academy().enrollments().list(params);

      // Automatically fetches more pages as needed, so `limit` sets the page size, not the total.
      for (var enrollment : enrollments.autoPager()) {
          enrollment.actor().user().ifPresent(user ->
              IO.println(user.userId() + ": " + enrollment.courseId() + " (" + enrollment.status().type().asString() + ", " + enrollment.updatedAt() + ")")
          );
      }
  }
  ```

  ```php PHP
  <?php

  use Anthropic\Client;

  require_once __DIR__ . '/vendor/autoload.php';

  $client = new Client();

  $lastUpdatedAt = new \DateTimeImmutable('2026-10-08T18:04:10.250000Z');

  $enrollments = $client->organization->academy->enrollments->list(
      updatedAtGte: $lastUpdatedAt,
      orderBy: 'updated_at',
      order: 'asc',
      limit: 1000,
  );

  // Automatically fetches more pages as needed, so `limit` sets the page size, not the total.
  foreach ($enrollments->pagingEachItem() as $enrollment) {
      if ($enrollment->actor->type === 'user_actor') {
          echo "{$enrollment->actor->userID}: {$enrollment->courseID} ({$enrollment->status->type}, {$enrollment->updatedAt->format(\DateTimeInterface::RFC3339_EXTENDED)})\n";
      }
  }
  ```

  ```ruby Ruby
  require "anthropic"
  require "time"

  client = Anthropic::Client.new

  last_updated_at = Time.iso8601("2026-10-08T18:04:10.250000Z")

  enrollments = client.organization.academy.enrollments.list(
    updated_at_gte: last_updated_at,
    order_by: :updated_at,
    order: :asc,
    limit: 1000
  )

  # Automatically fetches more pages as needed, so `limit` sets the page size, not the total.
  enrollments.auto_paging_each do |enrollment|
    if enrollment.actor.type == :user_actor
      puts "#{enrollment.actor.user_id}: #{enrollment.course_id} (#{enrollment.status.type}, #{enrollment.updated_at.iso8601(3)})"
    end
  end
  ```

  ```rust Rust
  use anthropic::{
      Timestamp,
      types::organization::academy::enrollments::{
          AcademyEnrollmentActor, EnrollmentListOrder, EnrollmentListOrderBy,
          EnrollmentListParams,
      },
  };

  // cargo add anthropic --features admin
  let client = anthropic::Client::from_env()?;

  let last_updated_at = Timestamp::try_from("2026-10-08T18:04:10.250000Z")?;

  let params = EnrollmentListParams::new()
      .updated_at_gte(last_updated_at)
      .order_by(EnrollmentListOrderBy::UpdatedAt)
      .order(EnrollmentListOrder::Asc)
      .limit(1000);
  let mut enrollments = client
      .organization()
      .academy()
      .enrollments()
      .list(params)
      .auto_pager();

  // Automatically fetches more pages as needed, so `limit` sets the page size, not the total.
  while let Some(enrollment) = enrollments.try_next().await? {
      if let AcademyEnrollmentActor::User(user) = &enrollment.actor {
          println!(
              "{}: {} ({}, {})",
              user.user_id,
              enrollment.course_id,
              enrollment.status.kind(),
              enrollment.updated_at
          );
      }
  }
  ```
</CodeGroup>

An enrollment keeps its `id` (csharp, go: `ID`; java: `id()`) when it changes, so you can match it with what you read before.
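One way to use this is to store enrollments by `id` and track the largest `updated_at` as you read. In this minimal sketch, the `apply_changes` and `parse_time` helpers, the in-memory `store`, and the sample values are assumptions. A real sync would likely save both the store and the cursor to a database.

```python
from datetime import datetime


def parse_time(value):
    """Hypothetical helper: parse a timestamp such as 2026-10-08T18:04:10.250000Z."""
    # Python versions before 3.11 don't accept the trailing "Z".
    return datetime.fromisoformat(value.replace("Z", "+00:00"))


def apply_changes(store, cursor, enrollments):
    """Hypothetical helper: upsert enrollments by id and return the largest updated_at."""
    for enrollment in enrollments:
        # Overwriting by id makes it harmless to read the same enrollment twice.
        store[enrollment["id"]] = enrollment
        if cursor is None or parse_time(enrollment["updated_at"]) > parse_time(cursor):
            cursor = enrollment["updated_at"]
    return cursor


# Hypothetical data: the same enrollment is read on two runs.
store = {}
first_run = [{"id": "acen_01HXYZABCDEFGH", "updated_at": "2026-10-08T18:04:10Z"}]
second_run = [{"id": "acen_01HXYZABCDEFGH", "updated_at": "2026-10-08T18:04:10.250000Z"}]

cursor = apply_changes(store, None, first_run)
cursor = apply_changes(store, cursor, second_run)
print(len(store), cursor)  # 1 2026-10-08T18:04:10.250000Z
```

Pass the returned cursor as `updated_at[gte]` on the next run. The sketch compares parsed times instead of strings, because timestamps with and without fractional seconds don’t sort correctly as text.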

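The `updated_at` filter has these limits:

* It can also return enrollments that haven’t changed. For example, it includes the value that you filter by, so it can return the last enrollment that you read again.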
* It doesn’t report an enrollment that leaves the list, such as when a member leaves your organization or deletes their Claude Academy data.
* It might not return an enrollment when its member rejoins your organization, or when an email address or a course title changes.
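One possible way to work around these limits is to list all enrollments without the filter from time to time and compare the result with what you stored. This sketch assumes that you keep enrollments in a dictionary keyed by `id`. The `reconcile` helper and the sample IDs and titles are hypothetical.

```python
def reconcile(store, full_listing):
    """Hypothetical helper: replace the store with a full listing and report the differences."""
    # Read the whole listing first, so a failed request leaves the store unchanged.
    current = {enrollment["id"]: enrollment for enrollment in full_listing}
    # Stored enrollments that are no longer listed.
    removed = sorted(store.keys() - current.keys())
    # Enrollments that are new or differ from the stored copy.
    changed = sorted(key for key, value in current.items() if store.get(key) != value)
    store.clear()
    store.update(current)
    return removed, changed


# Hypothetical data: one enrollment left the list, and one course title changed.
store = {
    "acen_example_1": {"id": "acen_example_1", "course_title": "Old title"},
    "acen_example_2": {"id": "acen_example_2", "course_title": "Claude Code 101"},
}
full_listing = [{"id": "acen_example_1", "course_title": "New title"}]

removed, changed = reconcile(store, full_listing)
print(removed, changed)  # ['acen_example_2'] ['acen_example_1']
```

How often to run a full listing depends on how current your copy needs to be.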
