---
title: Claude Tag API
url: https://platform.claude.com/docs/en/manage-claude/claude-tag-api
description: Change and audit Claude Tag's settings for Slack channels and workspaces, and control what Claude can access in them.
featureMetadata:
  status: beta
  betaHeader: experimental-claude-tag-2026-10-21
---

> **Beta:** The Claude Tag API is available to Claude Enterprise organizations only.

[Claude Tag](https://claude.com/docs/claude-tag/overview) is Claude working as a teammate in Slack: someone mentions Claude in a channel, and Claude answers in the thread. When every new project gets its own channel and Claude needs different instructions in each, manual setup doesn’t scale. With the Claude Tag API, your own systems configure and audit those channels, so nobody has to do it by hand.

## When to use the Claude Tag API

Use the Claude Tag API when you need to:

* [Turn Claude on only in approved channels](https://platform.claude.com/docs/en/manage-claude/claude-tag-api/settings#approved-channels)
* Keep [configuration in version control](https://platform.claude.com/docs/en/manage-claude/claude-tag-api/settings#sync)
* [Manage Claude Tag with Terraform](https://platform.claude.com/docs/en/manage-claude/claude-tag-api/terraform)
* [Audit Claude Tag settings](https://platform.claude.com/docs/en/manage-claude/claude-tag-api/audit)
* [Give a channel its tools](https://platform.claude.com/docs/en/manage-claude/claude-tag-api/bundles#attach) from a script

Some [tasks stay in claude.ai](https://platform.claude.com/docs/en/manage-claude/claude-tag-api/rules-and-limits#stays-in-claude-ai), such as connecting a Slack workspace.

## How the Claude Tag API works

Claude Tag settings exist at three levels: your organization’s Slack defaults in claude.ai, each workspace, and each channel. Each setting has its own [inheritance rule](https://platform.claude.com/docs/en/manage-claude/claude-tag-api/setting-values#inheritance). For example, a channel can turn Claude on while its workspace keeps Claude off, but a channel’s instructions add to its workspace’s instructions instead of replacing them.
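
The following minimal sketch models those two rules locally: a channel can turn Claude on while its workspace keeps Claude off, while instructions accumulate. The functions are hypothetical helpers, not part of the API. Check the inheritance rules for the exact behavior.

```python
from typing import Optional


def effective_enabled(workspace: bool, channel: Optional[bool]) -> bool:
    """Hypothetical helper: None means the channel inherits from its workspace."""
    if channel is not None:
        return channel
    return workspace


def effective_instructions(workspace: Optional[str], channel: Optional[str]) -> set:
    """Hypothetical helper: collect instructions from both levels."""
    return {text for text in (workspace, channel) if text is not None}


# The channel turns Claude on while its workspace keeps Claude off.
print(effective_enabled(workspace=False, channel=True))  # True

# The channel's instructions are added to the workspace's.
print(
    effective_instructions(
        "Keep answers brief.", "Answer in the language of the question."
    )
)
```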

A [Claude Tag Bundle](https://platform.claude.com/docs/en/manage-claude/claude-tag-api/bundles) is a named package of access to your tools. The Claude Tag API attaches a Bundle to a channel or workspace. The API can also change the Bundle’s instructions, [GitHub repositories](https://platform.claude.com/docs/en/manage-claude/claude-tag-bundle-repositories), [loaded plugins](https://platform.claude.com/docs/en/manage-claude/claude-tag-bundle-plugins), [service credentials](https://platform.claude.com/docs/en/manage-claude/claude-tag-api/credentials), and [allowed or blocked domains](https://platform.claude.com/docs/en/manage-claude/claude-tag-api/domains).

```mermaid
flowchart LR
  accTitle: Claude Tag settings levels and Bundles
  accDescr: A Slack workspace inherits settings from the Slack defaults, and a Slack channel inherits settings from its workspace. A Bundle can be attached to a workspace or to a channel.
  defaults["Slack defaults"] -->|inherited by| workspace["Slack workspace"]
  workspace -->|inherited by| channel["Slack channel"]
  bundle["Bundle"] -.->|attached to| workspace
  bundle -.->|attached to| channel
```

## Before you begin

You need the following:

* **A connection to Slack:** [Set up Claude Tag](https://claude.com/docs/claude-tag/admins/setup-overview) with at least one Slack workspace or Enterprise Grid.
* **A key:** Ask your organization’s primary owner to [create an Enterprise Admin API key](https://platform.claude.com/docs/en/manage-claude/admin-api-keys#create-a-key-for-a-claude-enterprise-organization) with the `read:claude_tag` scope, plus `write:claude_tag` to make changes. The samples read the key from the `ANTHROPIC_API_KEY` environment variable.
* **The `experimental-claude-tag-2026-10-21` beta:** Send it in the [beta header](https://platform.claude.com/docs/en/api/beta-headers) of every request. The SDKs and the [`ant` CLI](https://platform.claude.com/docs/en/cli-sdks-libraries/cli/quickstart) send it for you.
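
If you call the API without an SDK, every request needs the key and the beta header. This minimal sketch builds such a request with the Python standard library. The base URL and header values come from the cURL samples on this page; `build_request` is a hypothetical helper.

```python
import json
import os
import urllib.request

BASE_URL = "https://api.anthropic.com/v1/organizations/claude_tag"


def build_request(path, api_key, method="GET", body=None):
    """Hypothetical helper: build (but don't send) a Claude Tag API request."""
    headers = {
        "x-api-key": api_key,
        "anthropic-version": "2026-10-21",
        "anthropic-beta": "experimental-claude-tag-2026-10-21",
    }
    data = None
    if body is not None:
        # Only requests that carry a JSON body need a content type.
        headers["content-type"] = "application/json"
        data = json.dumps(body).encode("utf-8")
    return urllib.request.Request(
        f"{BASE_URL}/{path}", data=data, headers=headers, method=method
    )


# Read the key from the environment so that it stays out of source control.
request = build_request("slack_workspaces", os.environ.get("ANTHROPIC_API_KEY", ""))
print(request.get_method(), request.full_url)
```

Pass the result to `urllib.request.urlopen` to send it. Setting the headers in one function keeps a request from going out without the beta header.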

## Basic usage

Set up a channel to give it an ID in this API and store its settings. Setup doesn’t add Claude to the channel in Slack.

<Steps>
  <Step title="List your Slack workspaces">
    To get Slack’s own ID for your workspace, list your connected workspaces:

    <CodeGroup>
      ```bash cURL
      curl "https://api.anthropic.com/v1/organizations/claude_tag/slack_workspaces" \
        -H "x-api-key: $ANTHROPIC_API_KEY" \
        -H "anthropic-version: 2026-10-21" \
        -H "anthropic-beta: experimental-claude-tag-2026-10-21"
      ```

      ```bash CLI
      ant beta:organization:claude-tag:slack-workspaces list
      ```

      ```python Python
      import anthropic

      client = anthropic.Anthropic()

      workspaces = client.beta.organization.claude_tag.slack_workspaces.list()

      # Automatically fetches more pages as needed.
      for workspace in workspaces:
          print(f"{workspace.id}: {workspace.slack.workspace_id}")
      ```

      ```typescript TypeScript
      import Anthropic from "@anthropic-ai/sdk";

      const client = new Anthropic();

      const workspaces = await client.beta.organization.claudeTag.slackWorkspaces.list();

      // Automatically fetches more pages as needed.
      for await (const workspace of workspaces) {
        console.log(`${workspace.id}: ${workspace.slack.workspace_id}`);
      }
      ```

      ```csharp C#
      using System;
      using Anthropic;

      AnthropicClient client = new();

      var page = await client.Beta.Organization.ClaudeTag.SlackWorkspaces.List();

      await foreach (var workspace in page.Paginate())
      {
          Console.WriteLine($"{workspace.ID}: {workspace.Slack.WorkspaceID}");
      }
      ```

      ```go Go
      package main

      import (
      	"context"
      	"fmt"
      	"log"

      	"github.com/anthropics/anthropic-sdk-go/v2"
      )

      func main() {
      	client := anthropic.NewClient()

      	workspaces := client.Beta.Organization.ClaudeTag.SlackWorkspaces.ListAutoPaging(
      		context.Background(),
      		anthropic.BetaOrganizationClaudeTagSlackWorkspaceListParams{},
      	)

      	// Automatically fetches more pages as needed.
      	for workspaces.Next() {
      		workspace := workspaces.Current()
      		fmt.Printf("%s: %s\n", workspace.ID, workspace.Slack.WorkspaceID)
      	}
      	if err := workspaces.Err(); err != nil {
      		log.Fatal(err)
      	}
      }
      ```

      ```java Java
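      import com.anthropic.client.AnthropicClient;
      import com.anthropic.client.okhttp.AnthropicOkHttpClient;

      void main() {
          AnthropicClient client = AnthropicOkHttpClient.fromEnv();

          var workspaces = client.beta().organization().claudeTag().slackWorkspaces().list();

          // Automatically fetches more pages as needed.
          for (var workspace : workspaces.autoPager()) {
              IO.println(workspace.id() + ": " + workspace.slack().workspaceId());
          }
      }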
      ```

      ```php PHP
      <?php

      require_once __DIR__ . '/vendor/autoload.php';

      use Anthropic\Client;

      $client = new Client();

      $workspaces = $client->beta->organization->claudeTag->slackWorkspaces->list();

      // Automatically fetches more pages as needed.
      foreach ($workspaces->pagingEachItem() as $workspace) {
          echo "{$workspace->id}: {$workspace->slack->workspaceID}\n";
      }
      ```

      ```ruby Ruby
      require "anthropic"

      client = Anthropic::Client.new

      page = client.beta.organization.claude_tag.slack_workspaces.list

      page.auto_paging_each do |workspace|
        puts "#{workspace.id}: #{workspace.slack.workspace_id}"
      end
      ```

      ```rust Rust
      // cargo add anthropic --features admin
      let client = Client::from_env()?;

      let params = SlackWorkspaceListParams::new();
      let mut workspaces = client
          .beta()
          .organization()
          .claude_tag()
          .slack_workspaces()
          .list(params)
          .auto_pager();

      // Automatically fetches more pages as needed.
      while let Some(workspace) = workspaces.try_next().await? {
          println!("{}: {}", workspace.id, workspace.slack.workspace_id);
      }
      ```
    </CodeGroup>

    Copy `slack.workspace_id` from the response:

    ```json Response
    {
      "data": [
        {
          "type": "slack_workspace",
          "id": "slws_011CZkZnWa7xPc3uJfZe5LgT",
          "slack": {
            "workspace_id": "T01ABCD2EFG"
          },
          "settings": {
            "enabled": null,
            "instructions": "Keep answers brief.",
            "model": null,
            "environment_id": null,
            "guest_policy": null,
            "reply_mode": null
          },
          "sources": {
            "enabled": null,
            "instructions": [
              {
                "type": "slack_workspace",
                "slack_workspace_id": "slws_011CZkZnWa7xPc3uJfZe5LgT"
              }
            ],
            "model": null,
            "environment_id": null,
            "guest_policy": null,
            "reply_mode": null
          },
          "created_at": "2026-09-02T17:04:11Z",
          "updated_at": "2026-10-06T09:41:53Z"
        }
      ],
      "next_page": null
    }
    ```
  </Step>

  <Step title="Set up a channel">
    <Warning>
      If the channel is already set up, this request replaces the settings that you send and keeps the others.
    </Warning>

    Send Slack’s workspace ID, the channel ID (shown in the channel’s details in Slack), and any settings to store. This request stores only instructions:

    <CodeGroup>
      ```bash cURL
      curl -X POST "https://api.anthropic.com/v1/organizations/claude_tag/slack_channels" \
        -H "content-type: application/json" \
        -H "x-api-key: $ANTHROPIC_API_KEY" \
        -H "anthropic-version: 2026-10-21" \
        -H "anthropic-beta: experimental-claude-tag-2026-10-21" \
        -d '{
          "slack": {"workspace_id": "T01ABCD2EFG", "channel_id": "C05HJKL6MNP"},
          "settings": {"instructions": "Answer in the language of the question."}
        }'
      ```

      ```bash CLI
      ant beta:organization:claude-tag:slack-channels create \
        --slack '{workspace_id: T01ABCD2EFG, channel_id: C05HJKL6MNP}' \
        --settings '{instructions: "Answer in the language of the question."}'
      ```

      ```python Python
      import anthropic

      client = anthropic.Anthropic()

      channel = client.beta.organization.claude_tag.slack_channels.create(
          slack={"workspace_id": "T01ABCD2EFG", "channel_id": "C05HJKL6MNP"},
          settings={"instructions": "Answer in the language of the question."},
      )

      print(channel.id)
      ```

      ```typescript TypeScript
      import Anthropic from "@anthropic-ai/sdk";

      const client = new Anthropic();

      const channel = await client.beta.organization.claudeTag.slackChannels.create({
        slack: { workspace_id: "T01ABCD2EFG", channel_id: "C05HJKL6MNP" },
        settings: { instructions: "Answer in the language of the question." }
      });

      console.log(channel.id);
      ```

      ```csharp C#
      using System;
      using Anthropic;

      AnthropicClient client = new();

      var channel = await client.Beta.Organization.ClaudeTag.SlackChannels.Create(
          new()
          {
              Slack = new() { WorkspaceID = "T01ABCD2EFG", ChannelID = "C05HJKL6MNP" },
              Settings = new() { Instructions = "Answer in the language of the question." },
          }
      );

      Console.WriteLine(channel.ID);
      ```

      ```go Go
      package main

      import (
      	"context"
      	"fmt"
      	"log"

      	"github.com/anthropics/anthropic-sdk-go/v2"
      )

      func main() {
      	client := anthropic.NewClient()

      	channel, err := client.Beta.Organization.ClaudeTag.SlackChannels.New(
      		context.Background(),
      		anthropic.BetaOrganizationClaudeTagSlackChannelNewParams{
      			Slack: anthropic.BetaClaudeTagSlackChannelIdentifiersParam{
      				WorkspaceID: "T01ABCD2EFG",
      				ChannelID:   "C05HJKL6MNP",
      			},
      			Settings: anthropic.BetaClaudeTagSettingsCreateParam{
      				Instructions: anthropic.String("Answer in the language of the question."),
      			},
      		},
      	)
      	if err != nil {
      		log.Fatal(err)
      	}

      	fmt.Println(channel.ID)
      }
      ```

      ```java Java
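      import com.anthropic.client.AnthropicClient;
      import com.anthropic.client.okhttp.AnthropicOkHttpClient;
      import com.anthropic.models.beta.organization.claudetag.BetaClaudeTagSettingsCreate;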
      import com.anthropic.models.beta.organization.claudetag.BetaClaudeTagSlackChannelIdentifiers;
      import com.anthropic.models.beta.organization.claudetag.slackchannels.SlackChannelCreateParams;

      void main() {
          AnthropicClient client = AnthropicOkHttpClient.fromEnv();

          var params = SlackChannelCreateParams.builder()
              .slack(BetaClaudeTagSlackChannelIdentifiers.builder()
                  .workspaceId("T01ABCD2EFG")
                  .channelId("C05HJKL6MNP")
                  .build())
              .settings(BetaClaudeTagSettingsCreate.builder()
                  .instructions("Answer in the language of the question.")
                  .build())
              .build();
          var channel = client.beta().organization().claudeTag().slackChannels().create(params);

          IO.println(channel.id());
      }
      ```

      ```php PHP
      <?php

      require_once __DIR__ . '/vendor/autoload.php';

      use Anthropic\Client;

      $client = new Client();

      $channel = $client->beta->organization->claudeTag->slackChannels->create(
          slack: ['workspaceID' => 'T01ABCD2EFG', 'channelID' => 'C05HJKL6MNP'],
          settings: ['instructions' => 'Answer in the language of the question.'],
      );

      echo "{$channel->id}\n";
      ```

      ```ruby Ruby
      require "anthropic"

      client = Anthropic::Client.new

      channel = client.beta.organization.claude_tag.slack_channels.create(
        slack: { workspace_id: "T01ABCD2EFG", channel_id: "C05HJKL6MNP" },
        settings: { instructions: "Answer in the language of the question." }
      )

      puts channel.id
      ```

      ```rust Rust
      let client = Client::from_env()?;

      let slack = BetaClaudeTagSlackChannelIdentifiers::builder()
          .workspace_id("T01ABCD2EFG")
          .channel_id("C05HJKL6MNP")
          .build();
      let settings =
          BetaClaudeTagSettingsCreate::new().instructions("Answer in the language of the question.");
      let params = SlackChannelCreateParams::new(slack).settings(settings);
      let channel = client
          .beta()
          .organization()
          .claude_tag()
          .slack_channels()
          .create(params)
          .await?;

      println!("{}", channel.id);
      ```
    </CodeGroup>

    The response is the channel:

    ```json Response
    {
      "type": "slack_channel",
      "id": "slch_011CZkZmRt4vNq8sHbYw2KdX",
      "slack": {
        "workspace_id": "T01ABCD2EFG",
        "channel_id": "C05HJKL6MNP"
      },
      "settings": {
        "enabled": null,
        "instructions": "Answer in the language of the question.",
        "model": null,
        "environment_id": null,
        "guest_policy": null,
        "reply_mode": null
      },
      "sources": {
        "enabled": null,
        "instructions": [
          {
            "type": "slack_channel",
            "slack_channel_id": "slch_011CZkZmRt4vNq8sHbYw2KdX"
          }
        ],
        "model": null,
        "environment_id": null,
        "guest_policy": null,
        "reply_mode": null
      },
      "created_at": "2026-10-19T16:20:05Z",
      "updated_at": "2026-10-19T16:20:05Z"
    }
    ```
  </Step>
</Steps>
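
A script can chain the two steps so that nobody has to copy the workspace ID. This minimal sketch uses the same Python SDK calls as the steps and assumes that exactly one Slack workspace is connected; `set_up_channel` is a hypothetical helper.

```python
def set_up_channel(client, channel_id, instructions):
    """Hypothetical helper: list workspaces, set up a channel, return its API ID."""
    claude_tag = client.beta.organization.claude_tag

    # Step 1: collect Slack's own ID for each connected workspace.
    workspace_ids = [
        workspace.slack.workspace_id
        for workspace in claude_tag.slack_workspaces.list()
    ]

    # Assumption: one connected workspace. Stop instead of guessing otherwise.
    if len(workspace_ids) != 1:
        raise ValueError(f"expected 1 workspace, found {len(workspace_ids)}")

    # Step 2: set up the channel with Slack's IDs and the instructions to store.
    channel = claude_tag.slack_channels.create(
        slack={"workspace_id": workspace_ids[0], "channel_id": channel_id},
        settings={"instructions": instructions},
    )
    return channel.id
```

To try it, pass `anthropic.Anthropic()` as `client` along with a Slack channel ID such as `C05HJKL6MNP`. With several workspaces connected, take the workspace ID as an argument instead.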

The channel’s JSON includes these fields:

* **`id`:** Send this ID, not Slack’s channel ID, to [change Claude Tag settings](https://platform.claude.com/docs/en/manage-claude/claude-tag-api/settings).
* **`settings`:** Holds only the values that the channel stores, not the values that it inherits.
* **`sources`:** Names the level that each stored value comes from.

Because `enabled` is `null`, this channel inherits whether Claude is on. To check, [read what applies in a channel](https://platform.claude.com/docs/en/manage-claude/claude-tag-api/audit#read-what-applies).
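
The following minimal sketch separates the values that a channel stores from the ones that it leaves unset, using the `settings` object from the sample response. It assumes that `null` means “not stored here” for every setting, as it does for `enabled`; `split_settings` is a hypothetical helper.

```python
import json

# The `settings` object from the sample channel response.
channel = json.loads(
    """
    {
      "settings": {
        "enabled": null,
        "instructions": "Answer in the language of the question.",
        "model": null,
        "environment_id": null,
        "guest_policy": null,
        "reply_mode": null
      }
    }
    """
)


def split_settings(channel):
    """Hypothetical helper: return (stored values, names of unset settings)."""
    # Assumption: JSON null (None) means the channel stores no value.
    settings = channel["settings"]
    stored = {name: value for name, value in settings.items() if value is not None}
    unset = [name for name, value in settings.items() if value is None]
    return stored, unset


stored, unset = split_settings(channel)
print(list(stored))  # ['instructions']
print(unset)  # ['enabled', 'model', 'environment_id', 'guest_policy', 'reply_mode']
```

The check uses `is not None` because a stored `false` for `enabled` is a real value, not an unset one.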

## Considerations

Plan for the following:

* **Keys outlast their creators:** An Enterprise Admin API key belongs to the organization and keeps working after its creator leaves. Don’t share it or check it into source control.
* **People can change the same settings:** The latest change wins, whether it comes from the API, claude.ai, or Slack. To stop most manual changes, use [Claude Tag read-only mode](https://platform.claude.com/docs/en/manage-claude/claude-tag-api/read-only-mode).
* **You can’t undo a removal:** When you [remove a channel from Claude Tag](https://platform.claude.com/docs/en/manage-claude/claude-tag-api/remove-a-channel), you delete the [channel’s sessions](https://claude.com/docs/claude-tag/concepts/glossary#session) and memory.
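
Because a manual change can overwrite what your script stored, one option is to compare a channel’s `settings` with the values that you expect. This minimal sketch does that comparison locally. `find_drift` is a hypothetical helper, and the sample values, including the edited instructions, are illustrative.

```python
def find_drift(desired, stored):
    """Hypothetical helper: return the desired values that differ from `stored`."""
    return {
        name: value for name, value in desired.items() if stored.get(name) != value
    }


# Illustrative: the values that your own configuration expects.
desired = {
    "enabled": True,
    "instructions": "Answer in the language of the question.",
}

# Illustrative: the channel's `settings` after someone edits the instructions.
stored = {"enabled": True, "instructions": "Answer in English.", "model": None}

drift = find_drift(desired, stored)
print(drift)  # {'instructions': 'Answer in the language of the question.'}
```

The setup request replaces only the settings that you send, so sending `drift` as `settings` should restore those values and leave the others alone. Settings missing from `desired` are never reported.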

## Availability

The Claude Tag API is available only to Claude Enterprise organizations. An organization with a [restricted compliance configuration](https://platform.claude.com/docs/en/manage-claude/claude-tag-api/troubleshooting#compliance-configuration-restricted), such as zero data retention, can send only `GET` and `DELETE` requests.
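
A script can check its planned requests against this rule before it sends any of them. In this minimal sketch, `blocked_requests` is a hypothetical helper, and the `restricted` flag is assumed to come from your own configuration, not from the API.

```python
# The only methods allowed under a restricted compliance configuration.
RESTRICTED_METHODS = {"GET", "DELETE"}


def blocked_requests(planned, restricted):
    """Hypothetical helper: return the (method, path) pairs that aren't allowed."""
    # Assumption: `restricted` is set by you, not read from the API.
    if not restricted:
        return []
    return [
        (method, path)
        for method, path in planned
        if method.upper() not in RESTRICTED_METHODS
    ]


planned = [("GET", "slack_workspaces"), ("POST", "slack_channels")]
print(blocked_requests(planned, restricted=True))  # [('POST', 'slack_channels')]
```

Under this rule, a restricted organization can list its workspaces but can’t set up a channel, because setup is a `POST` request.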

## More on the Claude Tag API

<CardGroup cols={2}>
  <Card title="Change Claude Tag settings" icon="settings" href="https://platform.claude.com/docs/en/manage-claude/claude-tag-api/settings">
    Change how Claude behaves in a channel or workspace
  </Card>

  <Card title="Audit Claude Tag settings" icon="magnifying-glass" href="https://platform.claude.com/docs/en/manage-claude/claude-tag-api/audit">
    See which settings apply and where each comes from
  </Card>

  <Card title="Claude Tag Bundles" icon="stack" href="https://platform.claude.com/docs/en/manage-claude/claude-tag-api/bundles">
    Give Claude access to your tools
  </Card>

  <Card title="Claude Tag API troubleshooting" icon="wrench" href="https://platform.claude.com/docs/en/manage-claude/claude-tag-api/troubleshooting">
    Match a failed request to its fix
  </Card>
</CardGroup>

## Reference

<CardGroup cols={2}>
  <Card title="Claude Tag endpoints" icon="code-brackets" href="https://platform.claude.com/docs/en/api/beta/organization/claude_tag">
    Look up endpoint parameters and responses
  </Card>

  <Card title="Claude Tag setting values and inheritance" icon="sliders" href="https://platform.claude.com/docs/en/manage-claude/claude-tag-api/setting-values">
    Look up each setting’s values, limits, and inheritance rule
  </Card>

  <Card title="Claude Tag channel and workspace rules" icon="book" href="https://platform.claude.com/docs/en/manage-claude/claude-tag-api/channel-rules">
    Look up setup, removal, and Enterprise Grid rules
  </Card>

  <Card title="Claude Tag API rules and limits" icon="list" href="https://platform.claude.com/docs/en/manage-claude/claude-tag-api/rules-and-limits">
    Look up scopes, IDs, pagination, and rate limits
  </Card>

  <Card title="Claude Tag Bundle rules and limits" icon="stack" href="https://platform.claude.com/docs/en/manage-claude/claude-tag-api/bundle-rules-and-limits">
    Look up why the API accepts or refuses a Bundle change
  </Card>

  <Card title="Claude Tag credential fields and rules" icon="key" href="https://platform.claude.com/docs/en/manage-claude/claude-tag-api/credential-rules">
    Look up credential endpoints, types, and limits
  </Card>

  <Card title="Claude Tag domain fields and rules" icon="link" href="https://platform.claude.com/docs/en/manage-claude/claude-tag-api/domain-rules">
    Look up domain endpoints, match fields, and limits
  </Card>

  <Card title="Claude Tag Activity Feed events" icon="clock" href="https://platform.claude.com/docs/en/manage-claude/claude-tag-api/activity-feed-events">
    Look up the events that a change records
  </Card>
</CardGroup>
