---
title: Manage a Claude Tag Bundle's plugins
url: https://platform.claude.com/docs/en/manage-claude/claude-tag-bundle-plugins
description: Read, add, and remove the plugins that a Bundle loads, or stop a plugin from loading in Slack.
featureMetadata:
  status: beta
  betaHeader: experimental-claude-tag-2026-10-21
---

> **Beta:** The Claude Tag API is available to Claude Enterprise organizations only.

A [Claude Tag Bundle](https://platform.claude.com/docs/en/manage-claude/claude-tag-api/bundles) gives Claude tools in the Slack channels and workspaces that the Bundle is attached to. A Bundle can load plugins into [Claude’s sessions](https://claude.com/docs/claude-tag/concepts/glossary#session), adding [plugin components](https://platform.claude.com/docs/en/manage-claude/plugins-api#plugins-and-components) such as skills, hooks, and MCP servers. Use the API to manage a Bundle’s plugins from your own systems so that Claude has each team’s workflows in Slack.

## When to use Bundle plugins

Use Bundle plugins when you:

* Keep a version-controlled list of the plugins that Claude should load in Slack
* Deliver a plugin to a team from an automated pipeline
* Need a plugin to stop loading in Slack

To upload a plugin or change its contents, use the [Plugins API](https://platform.claude.com/docs/en/manage-claude/plugins-api).

## Before you begin

In addition to the [Claude Tag API prerequisites](https://platform.claude.com/docs/en/manage-claude/claude-tag-api#prerequisites), you need the following:

* **An Enterprise Admin API key:** Set it in the `ANTHROPIC_API_KEY` environment variable. It needs these scopes:

  * `read:claude_tag`, to read a Bundle’s plugins
  * `write:claude_tag`, to change them
  * `read:plugins`, to find your organization’s plugin IDs

* **A Bundle ID:** [Find a Bundle](https://platform.claude.com/docs/en/manage-claude/claude-tag-api/bundles#list-bundles) to get its `capp_` ID.
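
A pipeline can catch a missing key or a mistyped ID before it sends any request. This is a minimal sketch of such a check. The `check_prerequisites` helper is hypothetical, and it assumes only the variable name and the `capp_` prefix described on this page.

```python
import os


def check_prerequisites(bundle_id, env=os.environ):
    """Hypothetical helper: list local setup problems (empty when none are found)."""
    problems = []
    # The key must be present and non-empty.
    if not env.get("ANTHROPIC_API_KEY"):
        problems.append("ANTHROPIC_API_KEY is not set")
    # Bundle IDs start with capp_, while plugin IDs start with plugin_.
    if not bundle_id.startswith("capp_"):
        problems.append(f"{bundle_id!r} doesn't start with capp_")
    return problems


for problem in check_prerequisites("capp_011CZkZjLP1cWxj5EtMmdgbq"):
    print(problem)
```

A local check like this can’t tell whether the key has the right scopes or whether the Bundle exists.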

## Read a Bundle’s plugins

Send the Bundle’s ID to get its list of plugins:

<CodeGroup>
  ```bash cURL
  curl "https://api.anthropic.com/v1/organizations/claude_tag/bundles/capp_011CZkZjLP1cWxj5EtMmdgbq/plugins" \
    -H "x-api-key: $ANTHROPIC_API_KEY" \
    -H "anthropic-version: 2026-10-21" \
    -H "anthropic-beta: experimental-claude-tag-2026-10-21"
  ```

  ```bash CLI
  ant beta:organization:claude-tag:bundles:plugins retrieve \
    --bundle-id capp_011CZkZjLP1cWxj5EtMmdgbq
  ```

  ```python Python
  import anthropic

  client = anthropic.Anthropic()

  result = client.beta.organization.claude_tag.bundles.plugins.retrieve(
      "capp_011CZkZjLP1cWxj5EtMmdgbq"
  )

  for plugin_id in result.plugin_ids:
      print(plugin_id)
  ```

  ```typescript TypeScript
  import Anthropic from "@anthropic-ai/sdk";

  const client = new Anthropic();

  const result = await client.beta.organization.claudeTag.bundles.plugins.retrieve(
    "capp_011CZkZjLP1cWxj5EtMmdgbq"
  );

  for (const pluginId of result.plugin_ids) {
    console.log(pluginId);
  }
  ```

  ```csharp C#
  using System;
  using Anthropic;

  AnthropicClient client = new();

  var result = await client.Beta.Organization.ClaudeTag.Bundles.Plugins.Retrieve(
      "capp_011CZkZjLP1cWxj5EtMmdgbq"
  );

  foreach (var pluginId in result.PluginIds)
  {
      Console.WriteLine(pluginId);
  }
  ```

  ```go Go
  package main

  import (
  	"context"
  	"fmt"
  	"log"

  	"github.com/anthropics/anthropic-sdk-go/v2"
  )

  func main() {
  	client := anthropic.NewClient()

  	result, err := client.Beta.Organization.ClaudeTag.Bundles.Plugins.Get(
  		context.Background(),
  		"capp_011CZkZjLP1cWxj5EtMmdgbq",
  		anthropic.BetaOrganizationClaudeTagBundlePluginGetParams{},
  	)
  	if err != nil {
  		log.Fatal(err)
  	}

  	for _, pluginID := range result.PluginIDs {
  		fmt.Println(pluginID)
  	}
  }
  ```

  ```java Java
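  import com.anthropic.client.AnthropicClient;
  import com.anthropic.client.okhttp.AnthropicOkHttpClient;

  void main() {
      AnthropicClient client = AnthropicOkHttpClient.fromEnv();

      var result = client.beta().organization().claudeTag().bundles().plugins()
          .retrieve("capp_011CZkZjLP1cWxj5EtMmdgbq");

      result.pluginIds().forEach(IO::println);
  }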
  ```

  ```php PHP
  <?php

  require 'vendor/autoload.php';

  use Anthropic\Client;

  $client = new Client();

  $result = $client->beta->organization->claudeTag->bundles->plugins->retrieve(
      bundleID: 'capp_011CZkZjLP1cWxj5EtMmdgbq',
  );

  foreach ($result->pluginIDs as $pluginID) {
      echo "{$pluginID}\n";
  }
  ```

  ```ruby Ruby
  require "anthropic"

  client = Anthropic::Client.new

  bundle_id = "capp_011CZkZjLP1cWxj5EtMmdgbq"
  result = client.beta.organization.claude_tag.bundles.plugins.retrieve(bundle_id)

  puts result.plugin_ids
  ```

  ```rust Rust
  // cargo add anthropic --features admin
  let client = Client::from_env()?;

  let result = client
      .beta()
      .organization()
      .claude_tag()
      .bundles()
      .plugins()
      .retrieve("capp_011CZkZjLP1cWxj5EtMmdgbq")
      .await?;

  for plugin_id in result.plugin_ids {
      println!("{plugin_id}");
  }
  ```
</CodeGroup>

The JSON response lists each plugin’s ID in `plugin_ids`:

```json Response
{
  "type": "bundle_plugins",
  "bundle_id": "capp_011CZkZjLP1cWxj5EtMmdgbq",
  "plugin_ids": ["plugin_01Hq3vX8kZcN2mB7pR4tY9wL"]
}
```

The list can hold [plugins that don’t load](https://platform.claude.com/docs/en/manage-claude/claude-tag-api/bundle-rules-and-limits#plugin-reads), such as deleted ones.
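
If you keep a version-controlled list of plugins, you can compare it with a read to spot drift. This is a minimal sketch that works on the JSON response shape shown on this page. The `find_drift` helper and the `expected` list are hypothetical.

```python
import json


def find_drift(response_body, expected_ids):
    """Hypothetical helper: compare a read response with the IDs you expect."""
    actual = set(json.loads(response_body)["plugin_ids"])
    expected = set(expected_ids)
    return {
        # In your list, but not in the Bundle.
        "missing": sorted(expected - actual),
        # In the Bundle, but not in your list (for example, added in claude.ai).
        "unexpected": sorted(actual - expected),
    }


response_body = """{
  "type": "bundle_plugins",
  "bundle_id": "capp_011CZkZjLP1cWxj5EtMmdgbq",
  "plugin_ids": ["plugin_01Hq3vX8kZcN2mB7pR4tY9wL"]
}"""

# Assumption: this list would come from a file in version control.
expected = ["plugin_01Hq3vX8kZcN2mB7pR4tY9wL", "plugin_01Mr2wP7sU3aJ8vX5cY6nS9t"]

drift = find_drift(response_body, expected)
print(drift["missing"])  # ['plugin_01Mr2wP7sU3aJ8vX5cY6nS9t']
print(drift["unexpected"])  # []
```

A match shows only that the ID is in the list, not that the plugin loads.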

## Find plugin IDs

To add a plugin, you need its ID, which starts with `plugin_`. Where you find it depends on who published the plugin:

* **Your organization:** [List plugins](https://platform.claude.com/docs/en/manage-claude/plugins-api#list-plugins) with the Plugins API, filtered by `owner_type=organization`, and take each plugin’s `id`.
* **Anthropic:** The Plugins API doesn’t list these plugins. [Read the plugins](https://platform.claude.com/docs/en/manage-claude/claude-tag-bundle-plugins#read) of a Bundle that should run the plugin, and then add the plugin to that Bundle in claude.ai. Read the list again: the ID that wasn’t in the first read is the plugin’s ID, and it also works with other Bundles.

The API refuses to add a plugin that doesn’t meet the [conditions for adding plugins](https://platform.claude.com/docs/en/manage-claude/claude-tag-api/bundle-rules-and-limits#plugins-you-can-add).
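
Finding the ID of a plugin that Anthropic published comes down to comparing two reads. This is a minimal sketch, assuming that `before` and `after` hold the `plugin_ids` values from those reads. The `find_added_plugin_id` helper is hypothetical.

```python
def find_added_plugin_id(before, after):
    """Hypothetical helper: return the one ID that is in `after` but not in `before`."""
    added = set(after) - set(before)
    # Zero new IDs means that nothing was added. More than one is ambiguous,
    # for example when someone else changed the Bundle between the reads.
    if len(added) != 1:
        raise ValueError(f"expected 1 new plugin ID, found {len(added)}")
    return added.pop()


# Assumption: these lists stand in for the reads before and after the claude.ai change.
before = ["plugin_01Hq3vX8kZcN2mB7pR4tY9wL"]
after = ["plugin_01Hq3vX8kZcN2mB7pR4tY9wL", "plugin_01Mr2wP7sU3aJ8vX5cY6nS9t"]

print(find_added_plugin_id(before, after))  # plugin_01Mr2wP7sU3aJ8vX5cY6nS9t
```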

## Add or remove a plugin

An update replaces the Bundle’s whole list of plugins. It also has these effects:

* **Added plugins run code:** Their hooks and MCP servers run in the sessions that use the Bundle.
* **Work can be interrupted:** An update can end a running session in a channel that uses the Bundle and start a new one in its place.
* **A removal can be hard to undo:** The API can’t add back some [removed plugins](https://platform.claude.com/docs/en/manage-claude/claude-tag-api/bundle-rules-and-limits#removed-plugins), such as those limited to a group of members. [Organizations with restricted changes](https://platform.claude.com/docs/en/manage-claude/claude-tag-api/bundle-rules-and-limits#restricted-organizations) might be unable to add back any removed plugin.

<Warning>
  An update removes every plugin that you leave out, including one added in claude.ai after you read the list.
</Warning>
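
Because a removal can be hard to undo, a pipeline might stop when an update would drop a plugin that you didn’t mean to remove. This is a minimal sketch of that client-side guard, not an API feature. The `check_removals` helper and its `allowed_removals` parameter are hypothetical.

```python
def check_removals(current_ids, new_ids, allowed_removals=()):
    """Hypothetical guard: return the IDs an update removes, or raise on surprises."""
    # An update replaces the whole list, so every ID left out is removed.
    removed = set(current_ids) - set(new_ids)
    unexpected = removed - set(allowed_removals)
    if unexpected:
        raise ValueError(f"update would also remove: {sorted(unexpected)}")
    return sorted(removed)


# Assumption: the second plugin was added in claude.ai after `stale` was built.
current = ["plugin_01Hq3vX8kZcN2mB7pR4tY9wL", "plugin_01Mr2wP7sU3aJ8vX5cY6nS9t"]
stale = ["plugin_01Hq3vX8kZcN2mB7pR4tY9wL"]

try:
    check_removals(current, stale)
except ValueError as error:
    print(error)
```

Pass the IDs from a fresh read as `current_ids`. The guard can’t see a plugin that someone adds after that read.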

Read the list again just before the update, add or leave out an ID, and send the full result. You can send back entries that don’t load. This request adds a second plugin to the list from the previous response:

<CodeGroup>
  ```bash cURL
  curl -X POST "https://api.anthropic.com/v1/organizations/claude_tag/bundles/capp_011CZkZjLP1cWxj5EtMmdgbq/plugins" \
    -H "content-type: application/json" \
    -H "x-api-key: $ANTHROPIC_API_KEY" \
    -H "anthropic-version: 2026-10-21" \
    -H "anthropic-beta: experimental-claude-tag-2026-10-21" \
    -d '{
      "plugin_ids": [
        "plugin_01Hq3vX8kZcN2mB7pR4tY9wL",
        "plugin_01Mr2wP7sU3aJ8vX5cY6nS9t"
      ]
    }'
  ```

  ```bash CLI
  ant beta:organization:claude-tag:bundles:plugins update \
    --bundle-id capp_011CZkZjLP1cWxj5EtMmdgbq \
    --plugin-id plugin_01Hq3vX8kZcN2mB7pR4tY9wL \
    --plugin-id plugin_01Mr2wP7sU3aJ8vX5cY6nS9t
  ```

  ```python Python
  import anthropic

  client = anthropic.Anthropic()

  result = client.beta.organization.claude_tag.bundles.plugins.update(
      "capp_011CZkZjLP1cWxj5EtMmdgbq",
      plugin_ids=["plugin_01Hq3vX8kZcN2mB7pR4tY9wL", "plugin_01Mr2wP7sU3aJ8vX5cY6nS9t"],
  )

  for plugin_id in result.plugin_ids:
      print(plugin_id)
  ```

  ```typescript TypeScript
  import Anthropic from "@anthropic-ai/sdk";

  const client = new Anthropic();

  const result = await client.beta.organization.claudeTag.bundles.plugins.update(
    "capp_011CZkZjLP1cWxj5EtMmdgbq",
    { plugin_ids: ["plugin_01Hq3vX8kZcN2mB7pR4tY9wL", "plugin_01Mr2wP7sU3aJ8vX5cY6nS9t"] }
  );

  for (const pluginId of result.plugin_ids) {
    console.log(pluginId);
  }
  ```

  ```csharp C#
  using System;
  using Anthropic;

  AnthropicClient client = new();

  var result = await client.Beta.Organization.ClaudeTag.Bundles.Plugins.Update(
      "capp_011CZkZjLP1cWxj5EtMmdgbq",
      new() { PluginIds = ["plugin_01Hq3vX8kZcN2mB7pR4tY9wL", "plugin_01Mr2wP7sU3aJ8vX5cY6nS9t"] }
  );

  foreach (var pluginId in result.PluginIds)
  {
      Console.WriteLine(pluginId);
  }
  ```

  ```go Go
  package main

  import (
  	"context"
  	"fmt"
  	"log"

  	"github.com/anthropics/anthropic-sdk-go/v2"
  )

  func main() {
  	client := anthropic.NewClient()

  	result, err := client.Beta.Organization.ClaudeTag.Bundles.Plugins.Update(
  		context.Background(),
  		"capp_011CZkZjLP1cWxj5EtMmdgbq",
  		anthropic.BetaOrganizationClaudeTagBundlePluginUpdateParams{
  			// To clear the list, use []string{}. A nil slice is left out, which changes nothing.
  			PluginIDs: []string{"plugin_01Hq3vX8kZcN2mB7pR4tY9wL", "plugin_01Mr2wP7sU3aJ8vX5cY6nS9t"},
  		},
  	)
  	if err != nil {
  		log.Fatal(err)
  	}

  	for _, pluginID := range result.PluginIDs {
  		fmt.Println(pluginID)
  	}
  }
  ```

  ```java Java
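  import com.anthropic.client.AnthropicClient;
  import com.anthropic.client.okhttp.AnthropicOkHttpClient;
  import com.anthropic.models.beta.organization.claudetag.bundles.plugins.PluginUpdateParams;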

  void main() {
      AnthropicClient client = AnthropicOkHttpClient.fromEnv();

      var params = PluginUpdateParams.builder()
          .pluginIds(List.of("plugin_01Hq3vX8kZcN2mB7pR4tY9wL", "plugin_01Mr2wP7sU3aJ8vX5cY6nS9t"))
          .build();
      var result = client.beta().organization().claudeTag().bundles().plugins()
          .update("capp_011CZkZjLP1cWxj5EtMmdgbq", params);

      result.pluginIds().forEach(IO::println);
  }
  ```

  ```php PHP
  <?php

  require 'vendor/autoload.php';

  use Anthropic\Client;

  $client = new Client();

  $result = $client->beta->organization->claudeTag->bundles->plugins->update(
      bundleID: 'capp_011CZkZjLP1cWxj5EtMmdgbq',
      pluginIDs: ['plugin_01Hq3vX8kZcN2mB7pR4tY9wL', 'plugin_01Mr2wP7sU3aJ8vX5cY6nS9t'],
  );

  foreach ($result->pluginIDs as $pluginID) {
      echo "{$pluginID}\n";
  }
  ```

  ```ruby Ruby
  require "anthropic"

  client = Anthropic::Client.new

  bundle_id = "capp_011CZkZjLP1cWxj5EtMmdgbq"
  result = client.beta.organization.claude_tag.bundles.plugins.update(
    bundle_id,
    plugin_ids: ["plugin_01Hq3vX8kZcN2mB7pR4tY9wL", "plugin_01Mr2wP7sU3aJ8vX5cY6nS9t"]
  )

  puts result.plugin_ids
  ```

  ```rust Rust
  let client = Client::from_env()?;

  let params = PluginUpdateParams::new("capp_011CZkZjLP1cWxj5EtMmdgbq").plugin_ids([
      "plugin_01Hq3vX8kZcN2mB7pR4tY9wL",
      "plugin_01Mr2wP7sU3aJ8vX5cY6nS9t",
  ]);
  let result = client
      .beta()
      .organization()
      .claude_tag()
      .bundles()
      .plugins()
      .update(params)
      .await?;

  for plugin_id in result.plugin_ids {
      println!("{plugin_id}");
  }
  ```
</CodeGroup>

The response holds the new list:

```json Response
{
  "type": "bundle_plugins",
  "bundle_id": "capp_011CZkZjLP1cWxj5EtMmdgbq",
  "plugin_ids": ["plugin_01Hq3vX8kZcN2mB7pR4tY9wL", "plugin_01Mr2wP7sU3aJ8vX5cY6nS9t"]
}
```
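
The read, change, and update steps can live in one function, so the list that you send always starts from a fresh read. This is a minimal sketch. The `change_plugins` helper is hypothetical, and `read` and `write` are stand-ins for the retrieve and update calls, backed here by an in-memory dictionary.

```python
def change_plugins(read, write, bundle_id, add=(), remove=()):
    """Hypothetical helper: apply additions and removals to a freshly read list."""
    current = list(read(bundle_id))
    # Keep every other entry, including entries that don't load.
    updated = [plugin_id for plugin_id in current if plugin_id not in remove]
    for plugin_id in add:
        if plugin_id not in updated:
            updated.append(plugin_id)
    # Send no update when the list is unchanged.
    if updated == current:
        return current
    return write(bundle_id, updated)


# Assumption: this dictionary stands in for the API.
BUNDLE_ID = "capp_011CZkZjLP1cWxj5EtMmdgbq"
store = {BUNDLE_ID: ["plugin_01Hq3vX8kZcN2mB7pR4tY9wL"]}


def read(bundle_id):
    return store[bundle_id]


def write(bundle_id, plugin_ids):
    # Like the update endpoint, replace the whole list and return the new one.
    store[bundle_id] = list(plugin_ids)
    return store[bundle_id]


print(change_plugins(read, write, BUNDLE_ID, add=["plugin_01Mr2wP7sU3aJ8vX5cY6nS9t"]))
```

Skipping an unchanged update avoids a request that could interrupt a running session. A change made in claude.ai between the read and the update is still overwritten, so keep that gap short.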

An empty list removes every plugin. The [rules for plugin updates](https://platform.claude.com/docs/en/manage-claude/claude-tag-api/bundle-rules-and-limits#plugin-updates) show how to send one.
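
An empty list and a missing list aren’t the same: as the Go example notes, a list that’s left out changes nothing. If you build the request body yourself, this minimal sketch keeps the two cases apart. The `build_update_body` helper is hypothetical, and it assumes that an empty list uses the same JSON shape as the cURL request.

```python
import json


def build_update_body(plugin_ids):
    """Hypothetical helper: serialize the full list for an update request."""
    # Reject None so that a missing list isn't mistaken for an empty one.
    if plugin_ids is None:
        raise ValueError("pass the full list, or [] to remove every plugin")
    # Assumption: the body has the same shape as the cURL update request.
    return json.dumps({"plugin_ids": list(plugin_ids)})


print(build_update_body([]))  # {"plugin_ids": []}
```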

If a request fails, find the fix in [Claude Tag API troubleshooting](https://platform.claude.com/docs/en/manage-claude/claude-tag-api/troubleshooting).

## Stop a plugin from loading

A plugin in a Bundle can keep loading even if its [installation settings](https://platform.claude.com/docs/en/manage-claude/plugins-api#installation-settings) mark it as `not_available` or limit it to a group of members.

These steps remove the plugin everywhere it was added, although a session that’s already running might keep it:

1. Remove the plugin from any list that your pipeline sends, so it isn’t added back.

2. [List your Bundles](https://platform.claude.com/docs/en/manage-claude/claude-tag-api/bundles#list-bundles) and read each one’s plugins. Note which Bundles hold the plugin.

3. [Remove the plugin](https://platform.claude.com/docs/en/manage-claude/claude-tag-bundle-plugins#replace) from each of those Bundles.

4. If the API refuses an update because the Bundle is one of the [Bundles that it can’t change](https://platform.claude.com/docs/en/manage-claude/claude-tag-api/bundle-rules-and-limits#claude-ai-only), remove the plugin from that Bundle in claude.ai.

5. In claude.ai, remove the plugin from the other [places where plugins are attached](https://claude.com/docs/claude-tag/admins/add-connections#attach-plugins), which step 2 can miss. These places include:

   * All of Slack
   * A Slack workspace
   * A Slack channel where an admin or a member added it
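
Steps 2 through 4 can be sketched as a loop that removes the plugin where it can and collects the Bundles that need a change in claude.ai. The `remove_everywhere` helper, the `UpdateRefused` exception, and the `capp_example_` IDs are hypothetical. `read` and `write` are stand-ins for the retrieve and update calls, and `bundle_ids` is assumed to hold every ID from listing your Bundles.

```python
class UpdateRefused(Exception):
    """Hypothetical error that `write` raises when the API can't change a Bundle."""


def remove_everywhere(plugin_id, bundle_ids, read, write):
    """Hypothetical helper: return (updated Bundles, Bundles to change in claude.ai)."""
    updated, manual = [], []
    for bundle_id in bundle_ids:
        current = list(read(bundle_id))
        if plugin_id not in current:
            continue  # Leave Bundles that don't hold the plugin untouched.
        try:
            # Send the full list without the plugin.
            write(bundle_id, [other for other in current if other != plugin_id])
        except UpdateRefused:
            manual.append(bundle_id)
        else:
            updated.append(bundle_id)
    return updated, manual


# Assumption: this dictionary and set stand in for the API.
TARGET = "plugin_01Hq3vX8kZcN2mB7pR4tY9wL"
OTHER = "plugin_01Mr2wP7sU3aJ8vX5cY6nS9t"
store = {
    "capp_example_a": [TARGET, OTHER],
    "capp_example_b": [OTHER],
    "capp_example_c": [TARGET],
}
claude_ai_only = {"capp_example_c"}


def write(bundle_id, plugin_ids):
    if bundle_id in claude_ai_only:
        raise UpdateRefused(bundle_id)
    store[bundle_id] = plugin_ids


updated, manual = remove_everywhere(TARGET, list(store), store.get, write)
print(updated)  # ['capp_example_a']
print(manual)  # ['capp_example_c']
```

The sketch doesn’t cover steps 1 and 5, which happen in your pipeline and in claude.ai.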

## Considerations

Plan for the following:

* **A key can add code to sessions:** The `write:claude_tag` scope alone is enough to add a plugin, so limit who holds such a key.
* **Some organizations can’t add plugins:** [Organizations with restricted changes](https://platform.claude.com/docs/en/manage-claude/claude-tag-api/bundle-rules-and-limits#restricted-organizations) include those that store data outside the US.

## Reference

<CardGroup cols={2}>
  <Card title="Bundle plugins endpoints" icon="code-brackets" href="https://platform.claude.com/docs/en/api/beta/organization/claude_tag/bundles/plugins">
    Get and update a Bundle’s plugins
  </Card>

  <Card title="Claude Tag Bundle rules and limits" icon="stack" href="https://platform.claude.com/docs/en/manage-claude/claude-tag-api/bundle-rules-and-limits">
    Look up which plugins you can add, entry rules, and limits
  </Card>

  <Card title="Claude Tag Activity Feed events" icon="clock" href="https://platform.claude.com/docs/en/manage-claude/claude-tag-api/activity-feed-events">
    Look up the event that a plugin change records
  </Card>
</CardGroup>