---
title: Manage a Claude Tag Bundle's repositories
url: https://platform.claude.com/docs/en/manage-claude/claude-tag-bundle-repositories
description: Read and replace the GitHub repositories a Bundle lets Claude write to or only read.
featureMetadata:
  status: beta
  betaHeader: experimental-claude-tag-2026-10-21
---

> **Beta:** The Claude Tag API is available to Claude Enterprise organizations only.

A [Claude Tag Bundle](https://platform.claude.com/docs/en/manage-claude/claude-tag-api/bundles) can give Claude access to GitHub repositories wherever you attach the Bundle in Slack. Manage a Bundle’s repositories from your own systems so that Claude can work with each team’s code from Slack.

## When to use Bundle repositories

Use Bundle repositories when you:

* Keep a version-controlled list of the repositories that Claude can use from Slack
* Grant or remove a team’s repositories from a pipeline
* Want Claude to read a repository but not write to it

For a one-time change, [edit the Bundle in claude.ai](https://claude.com/docs/claude-tag/admins/configure-github#grant-repositories-through-a-bundle).

## How Bundle repositories work

Each Bundle has two lists: a write access list and a read-only list. Write access includes reading. For example, a Bundle might let Claude write to your app’s repository but only read your documentation repository.
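
The following minimal sketch models how the two lists map to an access level. The `access_level` helper and its return values are hypothetical, and it handles only exact `owner/repo` entries, not `owner/*` entries:

```python
def access_level(repo: str, write: set[str], read_only: set[str]) -> str:
    """Hypothetical helper: look up one repository in a Bundle's two lists."""
    # Handles only exact owner/repo entries, not owner/* entries.
    if repo in write:
        return "write"  # Write access includes reading.
    if repo in read_only:
        return "read"
    return "unlisted"


write = {"acme/api"}
read_only = {"acme/docs"}

print(access_level("acme/api", write, read_only))   # write
print(access_level("acme/docs", write, read_only))  # read
```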

Claude reaches repositories through its GitHub App, installed in a [connected GitHub organization](https://platform.claude.com/docs/en/manage-claude/claude-tag-api/bundle-rules-and-limits#connected-organizations). The installation determines which repositories the GitHub App reaches.

## Before you begin

In addition to the [Claude Tag API prerequisites](https://platform.claude.com/docs/en/manage-claude/claude-tag-api#prerequisites), you need the following:

* **An Enterprise Admin API key:** Put it in `ANTHROPIC_API_KEY`. It needs these scopes:

  * `read:claude_tag`, to read the lists
  * `write:claude_tag`, to change them

* **A Bundle ID:** [Find a Bundle](https://platform.claude.com/docs/en/manage-claude/claude-tag-api/bundles#list-bundles) to get its `capp_` ID.

* **GitHub:** Each repository that you add must be in a connected GitHub organization, and the GitHub App must reach it there.
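
A pipeline can check the key and the Bundle ID locally before it sends a request. This is a sketch with a hypothetical `missing_prerequisites` helper. It doesn’t check the key’s scopes or the GitHub App’s reach:

```python
import os
from collections.abc import Mapping


def missing_prerequisites(bundle_id: str, env: Mapping[str, str]) -> list[str]:
    """Hypothetical helper: list the local setup problems it can detect."""
    problems = []
    # Treat an empty value the same as an unset variable.
    if not env.get("ANTHROPIC_API_KEY"):
        problems.append("ANTHROPIC_API_KEY is not set")
    # Checks only the prefix, not whether the Bundle exists.
    if not bundle_id.startswith("capp_"):
        problems.append("Bundle ID does not start with capp_")
    return problems


for problem in missing_prerequisites("capp_011CZkZjLP1cWxj5EtMmdgbq", os.environ):
    print(problem)
```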

## Read a Bundle’s repositories

Send the Bundle’s ID. One request returns both lists, though the SDK examples print only the write access list:

<CodeGroup>
  ```bash cURL
  curl "https://api.anthropic.com/v1/organizations/claude_tag/bundles/capp_011CZkZjLP1cWxj5EtMmdgbq/repositories" \
    -H "x-api-key: $ANTHROPIC_API_KEY" \
    -H "anthropic-version: 2026-10-21" \
    -H "anthropic-beta: experimental-claude-tag-2026-10-21"
  ```

  ```bash CLI
  ant beta:organization:claude-tag:bundles:repositories retrieve \
    --bundle-id capp_011CZkZjLP1cWxj5EtMmdgbq
  ```

  ```python Python
  import anthropic

  client = anthropic.Anthropic()

  result = client.beta.organization.claude_tag.bundles.repositories.retrieve(
      "capp_011CZkZjLP1cWxj5EtMmdgbq"
  )

  for repository in result.repositories:
      print(repository)
  ```

  ```typescript TypeScript
  import Anthropic from "@anthropic-ai/sdk";

  const client = new Anthropic();

  const result = await client.beta.organization.claudeTag.bundles.repositories.retrieve(
    "capp_011CZkZjLP1cWxj5EtMmdgbq"
  );

  for (const repository of result.repositories) {
    console.log(repository);
  }
  ```

  ```csharp C#
  using System;
  using Anthropic;

  AnthropicClient client = new();

  var result = await client.Beta.Organization.ClaudeTag.Bundles.Repositories.Retrieve(
      "capp_011CZkZjLP1cWxj5EtMmdgbq"
  );

  foreach (var repository in result.Repositories)
  {
      Console.WriteLine(repository);
  }
  ```

  ```go Go
  package main

  import (
  	"context"
  	"fmt"
  	"log"

  	"github.com/anthropics/anthropic-sdk-go/v2"
  )

  func main() {
  	client := anthropic.NewClient()

  	result, err := client.Beta.Organization.ClaudeTag.Bundles.Repositories.Get(
  		context.Background(),
  		"capp_011CZkZjLP1cWxj5EtMmdgbq",
  		anthropic.BetaOrganizationClaudeTagBundleRepositoryGetParams{},
  	)
  	if err != nil {
  		log.Fatal(err)
  	}

  	for _, repository := range result.Repositories {
  		fmt.Println(repository)
  	}
  }
  ```

  ```java Java
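  import com.anthropic.client.AnthropicClient;
  import com.anthropic.client.okhttp.AnthropicOkHttpClient;

  void main() {
      AnthropicClient client = AnthropicOkHttpClient.fromEnv();

      var result = client.beta().organization().claudeTag().bundles().repositories()
          .retrieve("capp_011CZkZjLP1cWxj5EtMmdgbq");

      result.repositories().forEach(IO::println);
  }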
  ```

  ```php PHP
  <?php

  require __DIR__ . '/vendor/autoload.php';

  use Anthropic\Client;

  $client = new Client();

  $result = $client->beta->organization->claudeTag->bundles->repositories->retrieve(
      bundleID: 'capp_011CZkZjLP1cWxj5EtMmdgbq',
  );

  foreach ($result->repositories as $repository) {
      echo "{$repository}\n";
  }
  ```

  ```ruby Ruby
  require "anthropic"

  client = Anthropic::Client.new

  bundle_id = "capp_011CZkZjLP1cWxj5EtMmdgbq"
  result = client.beta.organization.claude_tag.bundles.repositories.retrieve(bundle_id)

  puts result.repositories
  ```

  ```rust Rust
  // cargo add anthropic --features admin
  let client = Client::from_env()?;

  let result = client
      .beta()
      .organization()
      .claude_tag()
      .bundles()
      .repositories()
      .retrieve("capp_011CZkZjLP1cWxj5EtMmdgbq")
      .await?;

  for repository in result.repositories {
      println!("{repository}");
  }
  ```
</CodeGroup>

The JSON response has the write access list in `repositories` and the read-only list in `read_only_repositories`:

```json Response
{
  "type": "bundle_repositories",
  "bundle_id": "capp_011CZkZjLP1cWxj5EtMmdgbq",
  "repositories": ["acme-labs/*", "acme/api"],
  "read_only_repositories": ["acme/docs"]
}
```

Each entry has one of the [repository entry forms](https://platform.claude.com/docs/en/manage-claude/claude-tag-api/bundle-rules-and-limits#entry-forms). An `owner/*` entry, such as `acme-labs/*`, covers every repository that the GitHub App reaches in that GitHub organization, including ones that it reaches later.
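
As a rough sketch, you can test whether an entry covers a repository as follows. The `covers` helper and the `acme-labs/tools` repository are hypothetical. It handles only the `owner/repo` and `owner/*` forms, and doesn’t check what the GitHub App reaches:

```python
def covers(entry: str, repo: str) -> bool:
    """Hypothetical helper: does a list entry cover an owner/repo repository?"""
    owner, _, name = entry.partition("/")
    if name == "*":
        # Keep the slash so that "acme/*" doesn't match "acme-labs/tools".
        return repo.startswith(owner + "/")
    return entry == repo


repositories = ["acme-labs/*", "acme/api"]

# "acme-labs/tools" is a hypothetical repository.
print(any(covers(e, "acme-labs/tools") for e in repositories))  # True
print(any(covers(e, "acme/docs") for e in repositories))        # False
```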

## Add or remove a repository

An update replaces each list that you send and leaves any list that you omit unchanged.
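
This sketch models that replace-or-keep rule locally. The `apply_update` helper is hypothetical and skips any validation that the API does:

```python
LISTS = ("repositories", "read_only_repositories")


def apply_update(current: dict, body: dict) -> dict:
    """Hypothetical model: a sent list replaces, an omitted list is kept."""
    return {key: list(body.get(key, current[key])) for key in LISTS}


current = {
    "repositories": ["acme-labs/*", "acme/api"],
    "read_only_repositories": ["acme/docs"],
}

# Sending only the new entry drops the existing write entries.
print(apply_update(current, {"repositories": ["acme/web"]}))
# {'repositories': ['acme/web'], 'read_only_repositories': ['acme/docs']}
```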

If you store a list, refresh its names from a new read before you send it. A [renamed repository’s former name](https://platform.claude.com/docs/en/manage-claude/claude-tag-api/bundle-rules-and-limits#renamed-repositories) can grant access to a different repository that has since taken that name.
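
One way to catch a former name is to flag each stored entry that a fresh read doesn’t return. This sketch assumes that a fresh read reports a renamed repository under its new name. The `names_to_review` helper and the `acme/old-site` and `acme/site` repositories are hypothetical:

```python
def names_to_review(stored: list[str], live: list[str]) -> list[str]:
    """Hypothetical helper: stored entries that a fresh read doesn't contain."""
    live_names = set(live)
    return [entry for entry in stored if entry not in live_names]


# Assumption: acme/old-site was renamed, and a fresh read shows acme/site.
stored = ["acme/api", "acme/old-site"]
live = ["acme/api", "acme/site"]

print(names_to_review(stored, live))  # ['acme/old-site']
```

A flagged entry could also be a repository that you mean to add or one that someone removed, so review it rather than dropping it automatically.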

<Warning>
  Updating a Bundle’s repositories removes every repository that you leave out of a list you send, including any that someone added in claude.ai after you read the list.
</Warning>
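
To see what an update would remove, you could compare the request body with a read taken just before you send it. The `dropped_entries` helper and the `acme/mobile` repository in this sketch are hypothetical:

```python
def dropped_entries(current: dict, body: dict) -> dict:
    """Hypothetical helper: entries that each sent list would remove."""
    # Only lists in the body are checked, because omitted lists are kept.
    return {
        key: [entry for entry in current[key] if entry not in sent]
        for key, sent in body.items()
    }


# Assumption: someone added the hypothetical acme/mobile in claude.ai.
current = {
    "repositories": ["acme-labs/*", "acme/api", "acme/mobile"],
    "read_only_repositories": ["acme/docs"],
}
body = {"repositories": ["acme-labs/*", "acme/api", "acme/web"]}

print(dropped_entries(current, body))  # {'repositories': ['acme/mobile']}
```

This check narrows the window for a lost change but doesn’t close it, because someone can still edit the list between your read and your update.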

To add a repository, send every current entry in its list plus the new one. This request adds `acme/web` to the write access list from the previous response:

<CodeGroup>
  ```bash cURL
  curl -X POST "https://api.anthropic.com/v1/organizations/claude_tag/bundles/capp_011CZkZjLP1cWxj5EtMmdgbq/repositories" \
    -H "content-type: application/json" \
    -H "x-api-key: $ANTHROPIC_API_KEY" \
    -H "anthropic-version: 2026-10-21" \
    -H "anthropic-beta: experimental-claude-tag-2026-10-21" \
    -d '{
      "repositories": ["acme-labs/*", "acme/api", "acme/web"]
    }'
  ```

  ```bash CLI
  ant beta:organization:claude-tag:bundles:repositories update \
    --bundle-id capp_011CZkZjLP1cWxj5EtMmdgbq \
    --repository 'acme-labs/*' \
    --repository 'acme/api' \
    --repository 'acme/web'
  ```

  ```python Python
  import anthropic

  client = anthropic.Anthropic()

  result = client.beta.organization.claude_tag.bundles.repositories.update(
      "capp_011CZkZjLP1cWxj5EtMmdgbq",
      repositories=["acme-labs/*", "acme/api", "acme/web"],
  )

  for repository in result.repositories:
      print(repository)
  ```

  ```typescript TypeScript
  import Anthropic from "@anthropic-ai/sdk";

  const client = new Anthropic();

  const result = await client.beta.organization.claudeTag.bundles.repositories.update(
    "capp_011CZkZjLP1cWxj5EtMmdgbq",
    { repositories: ["acme-labs/*", "acme/api", "acme/web"] }
  );

  for (const repository of result.repositories) {
    console.log(repository);
  }
  ```

  ```csharp C#
  using System;
  using Anthropic;

  AnthropicClient client = new();

  var result = await client.Beta.Organization.ClaudeTag.Bundles.Repositories.Update(
      "capp_011CZkZjLP1cWxj5EtMmdgbq",
      new() { Repositories = ["acme-labs/*", "acme/api", "acme/web"] }
  );

  foreach (var repository in result.Repositories)
  {
      Console.WriteLine(repository);
  }
  ```

  ```go Go
  package main

  import (
  	"context"
  	"fmt"
  	"log"

  	"github.com/anthropics/anthropic-sdk-go/v2"
  )

  func main() {
  	client := anthropic.NewClient()

  	result, err := client.Beta.Organization.ClaudeTag.Bundles.Repositories.Update(
  		context.Background(),
  		"capp_011CZkZjLP1cWxj5EtMmdgbq",
  		anthropic.BetaOrganizationClaudeTagBundleRepositoryUpdateParams{
  			// To clear the list, use []string{}. A nil slice is left out, which changes nothing.
  			Repositories: []string{"acme-labs/*", "acme/api", "acme/web"},
  		},
  	)
  	if err != nil {
  		log.Fatal(err)
  	}

  	for _, repository := range result.Repositories {
  		fmt.Println(repository)
  	}
  }
  ```

  ```java Java
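  import com.anthropic.client.AnthropicClient;
  import com.anthropic.client.okhttp.AnthropicOkHttpClient;
  import com.anthropic.models.beta.organization.claudetag.bundles.repositories.RepositoryUpdateParams;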

  void main() {
      AnthropicClient client = AnthropicOkHttpClient.fromEnv();

      var params = RepositoryUpdateParams.builder()
          .repositories(List.of("acme-labs/*", "acme/api", "acme/web"))
          .build();
      var result = client.beta().organization().claudeTag().bundles().repositories()
          .update("capp_011CZkZjLP1cWxj5EtMmdgbq", params);

      result.repositories().forEach(IO::println);
  }
  ```

  ```php PHP
  <?php

  require __DIR__ . '/vendor/autoload.php';

  use Anthropic\Client;

  $client = new Client();

  $result = $client->beta->organization->claudeTag->bundles->repositories->update(
      bundleID: 'capp_011CZkZjLP1cWxj5EtMmdgbq',
      repositories: ['acme-labs/*', 'acme/api', 'acme/web'],
  );

  foreach ($result->repositories as $repository) {
      echo "{$repository}\n";
  }
  ```

  ```ruby Ruby
  require "anthropic"

  client = Anthropic::Client.new

  bundle_id = "capp_011CZkZjLP1cWxj5EtMmdgbq"
  result = client.beta.organization.claude_tag.bundles.repositories.update(
    bundle_id,
    repositories: ["acme-labs/*", "acme/api", "acme/web"]
  )

  puts result.repositories
  ```

  ```rust Rust
  let client = Client::from_env()?;

  let params = RepositoryUpdateParams::new("capp_011CZkZjLP1cWxj5EtMmdgbq").repositories([
      "acme-labs/*",
      "acme/api",
      "acme/web",
  ]);
  let result = client
      .beta()
      .organization()
      .claude_tag()
      .bundles()
      .repositories()
      .update(params)
      .await?;

  for repository in result.repositories {
      println!("{repository}");
  }
  ```
</CodeGroup>

The response holds both lists with the new entry:

```json Response
{
  "type": "bundle_repositories",
  "bundle_id": "capp_011CZkZjLP1cWxj5EtMmdgbq",
  "repositories": ["acme-labs/*", "acme/api", "acme/web"],
  "read_only_repositories": ["acme/docs"]
}
```
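
In a pipeline, you might read the list and update it in one step instead of hard-coding the entries. This is a minimal sketch: `add_write_repository` is a hypothetical helper, and it assumes that `api` has the `retrieve` and `update` methods from this page’s Python examples:

```python
def add_write_repository(api, bundle_id: str, repo: str) -> list[str]:
    """Hypothetical helper: add one entry to a freshly read write access list."""
    # Assumption: api.retrieve and api.update behave as in the SDK examples.
    current = list(api.retrieve(bundle_id).repositories)
    if repo in current:
        return current  # Already listed, so skip the update.
    # Send only the write access list, which keeps the read-only list as is.
    result = api.update(bundle_id, repositories=[*current, repo])
    return list(result.repositories)
```

To use it, pass `client.beta.organization.claude_tag.bundles.repositories` as `api`.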

Before you remove a repository, check for [access that a removal leaves](https://platform.claude.com/docs/en/manage-claude/claude-tag-api/bundle-rules-and-limits#access-that-a-removal-leaves), such as access through another Bundle. Then send the list that holds the repository without that entry. To remove every entry, [send an empty list](https://platform.claude.com/docs/en/manage-claude/claude-tag-api/bundle-rules-and-limits#what-you-can-send).
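
This sketch builds a request body for a removal. The `removal_body` helper is hypothetical and assumes that the repository has its own `owner/name` entry:

```python
LISTS = ("repositories", "read_only_repositories")


def removal_body(current: dict, repo: str) -> dict:
    """Hypothetical helper: resend only the list that holds repo, without it."""
    # Assumption: repo is listed by name, not covered by an owner/* entry.
    return {
        key: [entry for entry in current[key] if entry != repo]
        for key in LISTS
        if repo in current[key]
    }


current = {
    "repositories": ["acme-labs/*", "acme/api", "acme/web"],
    "read_only_repositories": ["acme/docs"],
}

# Removing a list's last entry produces an empty list.
print(removal_body(current, "acme/docs"))  # {'read_only_repositories': []}
```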

If an `owner/*` entry covers the repository, replace that entry with the names of the repositories to keep. The list then no longer covers repositories that the GitHub App reaches later. Naming the repositories counts as adding them, which [organizations with restricted changes](https://platform.claude.com/docs/en/manage-claude/claude-tag-api/bundle-rules-and-limits#restricted-organizations) can’t do.
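
That replacement could look like the following sketch. It assumes that you already have `reachable`, a list of the repositories that the GitHub App reaches. The `expand_without` helper and both `acme-labs` repository names are hypothetical:

```python
def expand_without(entries: list[str], reachable: list[str], excluded: str) -> list[str]:
    """Hypothetical helper: swap owner/* for named repositories, minus one."""
    owner = excluded.split("/")[0]
    wildcard = f"{owner}/*"
    result = []
    for entry in entries:
        if entry == wildcard:
            # Name every reachable repository that the wildcard covered.
            result.extend(r for r in reachable if r.startswith(owner + "/"))
        else:
            result.append(entry)
    # dict.fromkeys drops duplicates and keeps the order.
    return [r for r in dict.fromkeys(result) if r != excluded]


# Assumption: this hypothetical list comes from your own records.
reachable = ["acme-labs/tools", "acme-labs/archive", "acme/api"]
entries = ["acme-labs/*", "acme/api"]

print(expand_without(entries, reachable, "acme-labs/archive"))
# ['acme-labs/tools', 'acme/api']
```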

## Change between write and read-only access

To move a repository from one list to the other, send both lists in one request. The lists can’t overlap, so to make a repository read-only, also [replace any `owner/*` entry](https://platform.claude.com/docs/en/manage-claude/claude-tag-bundle-repositories#replace) that covers it.
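
A script might build both lists together and stop when a wildcard would still overlap. The `make_read_only_body` helper in this sketch is hypothetical:

```python
def make_read_only_body(current: dict, repo: str) -> dict:
    """Hypothetical helper: build one request body that makes repo read-only."""
    wildcard = repo.split("/")[0] + "/*"
    if wildcard in current["repositories"]:
        # The wildcard would still grant write access, so the lists would overlap.
        raise ValueError(f"Replace {wildcard} before you move {repo}")
    return {
        "repositories": [e for e in current["repositories"] if e != repo],
        # A set avoids a duplicate entry, and sorting keeps the output stable.
        "read_only_repositories": sorted({*current["read_only_repositories"], repo}),
    }


current = {
    "repositories": ["acme-labs/*", "acme/api", "acme/web"],
    "read_only_repositories": ["acme/docs"],
}
body = make_read_only_body(current, "acme/api")

print(body["repositories"])            # ['acme-labs/*', 'acme/web']
print(body["read_only_repositories"])  # ['acme/api', 'acme/docs']
```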

This request makes `acme/api` read-only:

<CodeGroup>
  ```bash cURL
  curl -X POST "https://api.anthropic.com/v1/organizations/claude_tag/bundles/capp_011CZkZjLP1cWxj5EtMmdgbq/repositories" \
    -H "content-type: application/json" \
    -H "x-api-key: $ANTHROPIC_API_KEY" \
    -H "anthropic-version: 2026-10-21" \
    -H "anthropic-beta: experimental-claude-tag-2026-10-21" \
    -d '{
      "repositories": ["acme-labs/*", "acme/web"],
      "read_only_repositories": ["acme/api", "acme/docs"]
    }'
  ```

  ```bash CLI
  ant beta:organization:claude-tag:bundles:repositories update \
    --bundle-id capp_011CZkZjLP1cWxj5EtMmdgbq \
    --repository 'acme-labs/*' \
    --repository 'acme/web' \
    --read-only-repository 'acme/api' \
    --read-only-repository 'acme/docs'
  ```

  ```python Python
  import anthropic

  client = anthropic.Anthropic()

  result = client.beta.organization.claude_tag.bundles.repositories.update(
      "capp_011CZkZjLP1cWxj5EtMmdgbq",
      repositories=["acme-labs/*", "acme/web"],
      read_only_repositories=["acme/api", "acme/docs"],
  )

  for repository in result.read_only_repositories:
      print(repository)
  ```

  ```typescript TypeScript
  import Anthropic from "@anthropic-ai/sdk";

  const client = new Anthropic();

  const result = await client.beta.organization.claudeTag.bundles.repositories.update(
    "capp_011CZkZjLP1cWxj5EtMmdgbq",
    {
      repositories: ["acme-labs/*", "acme/web"],
      read_only_repositories: ["acme/api", "acme/docs"]
    }
  );

  for (const repository of result.read_only_repositories) {
    console.log(repository);
  }
  ```

  ```csharp C#
  using System;
  using Anthropic;

  AnthropicClient client = new();

  var result = await client.Beta.Organization.ClaudeTag.Bundles.Repositories.Update(
      "capp_011CZkZjLP1cWxj5EtMmdgbq",
      new()
      {
          Repositories = ["acme-labs/*", "acme/web"],
          ReadOnlyRepositories = ["acme/api", "acme/docs"],
      }
  );

  foreach (var repository in result.ReadOnlyRepositories)
  {
      Console.WriteLine(repository);
  }
  ```

  ```go Go
  package main

  import (
  	"context"
  	"fmt"
  	"log"

  	"github.com/anthropics/anthropic-sdk-go/v2"
  )

  func main() {
  	client := anthropic.NewClient()

  	result, err := client.Beta.Organization.ClaudeTag.Bundles.Repositories.Update(
  		context.Background(),
  		"capp_011CZkZjLP1cWxj5EtMmdgbq",
  		anthropic.BetaOrganizationClaudeTagBundleRepositoryUpdateParams{
  			Repositories:         []string{"acme-labs/*", "acme/web"},
  			ReadOnlyRepositories: []string{"acme/api", "acme/docs"},
  		},
  	)
  	if err != nil {
  		log.Fatal(err)
  	}

  	for _, repository := range result.ReadOnlyRepositories {
  		fmt.Println(repository)
  	}
  }
  ```

  ```java Java
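  import com.anthropic.client.AnthropicClient;
  import com.anthropic.client.okhttp.AnthropicOkHttpClient;
  import com.anthropic.models.beta.organization.claudetag.bundles.repositories.RepositoryUpdateParams;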

  void main() {
      AnthropicClient client = AnthropicOkHttpClient.fromEnv();

      var params = RepositoryUpdateParams.builder()
          .repositories(List.of("acme-labs/*", "acme/web"))
          .readOnlyRepositories(List.of("acme/api", "acme/docs"))
          .build();
      var result = client.beta().organization().claudeTag().bundles().repositories()
          .update("capp_011CZkZjLP1cWxj5EtMmdgbq", params);

      result.readOnlyRepositories().forEach(IO::println);
  }
  ```

  ```php PHP
  <?php

  require __DIR__ . '/vendor/autoload.php';

  use Anthropic\Client;

  $client = new Client();

  $result = $client->beta->organization->claudeTag->bundles->repositories->update(
      bundleID: 'capp_011CZkZjLP1cWxj5EtMmdgbq',
      repositories: ['acme-labs/*', 'acme/web'],
      readOnlyRepositories: ['acme/api', 'acme/docs'],
  );

  foreach ($result->readOnlyRepositories as $repository) {
      echo "{$repository}\n";
  }
  ```

  ```ruby Ruby
  require "anthropic"

  client = Anthropic::Client.new

  bundle_id = "capp_011CZkZjLP1cWxj5EtMmdgbq"
  result = client.beta.organization.claude_tag.bundles.repositories.update(
    bundle_id,
    repositories: ["acme-labs/*", "acme/web"],
    read_only_repositories: ["acme/api", "acme/docs"]
  )

  puts result.read_only_repositories
  ```

  ```rust Rust
  let client = Client::from_env()?;

  let params = RepositoryUpdateParams::new("capp_011CZkZjLP1cWxj5EtMmdgbq")
      .repositories(["acme-labs/*", "acme/web"])
      .read_only_repositories(["acme/api", "acme/docs"]);
  let result = client
      .beta()
      .organization()
      .claude_tag()
      .bundles()
      .repositories()
      .update(params)
      .await?;

  for repository in result.read_only_repositories {
      println!("{repository}");
  }
  ```
</CodeGroup>

The response shows `acme/api` in the read-only list:

```json Response
{
  "type": "bundle_repositories",
  "bundle_id": "capp_011CZkZjLP1cWxj5EtMmdgbq",
  "repositories": ["acme-labs/*", "acme/web"],
  "read_only_repositories": ["acme/api", "acme/docs"]
}
```

Claude can still write to a read-only repository in any channel where another Bundle grants write access.
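
To estimate the access in one channel, you could combine the lists of every Bundle that applies there. This sketch assumes that you already know those Bundles and have read their lists. The `channel_access` helper and both Bundles are hypothetical, and it ignores any access that the lists leave out:

```python
def channel_access(bundles: list[dict], repo: str) -> str:
    """Hypothetical helper: the highest access that any listed entry grants."""
    # An entry matches by exact name or by the owner's wildcard.
    matches = {repo, repo.split("/")[0] + "/*"}

    def listed(key: str) -> bool:
        return any(matches.intersection(bundle[key]) for bundle in bundles)

    # Write access from any Bundle outranks read-only access from another.
    if listed("repositories"):
        return "write"
    if listed("read_only_repositories"):
        return "read"
    return "unlisted"


# Assumption: two hypothetical Bundles apply to the same channel.
first = {"repositories": [], "read_only_repositories": ["acme/api"]}
second = {"repositories": ["acme/*"], "read_only_repositories": []}

print(channel_access([first], "acme/api"))          # read
print(channel_access([first, second], "acme/api"))  # write
```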

If a request fails, find the fix in [Claude Tag API troubleshooting](https://platform.claude.com/docs/en/manage-claude/claude-tag-api/troubleshooting).

## Considerations

Plan for the following:

* **The lists aren’t a full audit:** Even with two empty lists, a Bundle can hold [access the lists leave out](https://platform.claude.com/docs/en/manage-claude/claude-tag-api/bundle-rules-and-limits#unlisted-access), such as to a personal account’s repositories.
* **You can’t lock the lists:** People can edit them in claude.ai even when you [limit manual changes](https://platform.claude.com/docs/en/manage-claude/claude-tag-api/read-only-mode). The later change wins.
* **Some organizations can’t add repositories:** [Organizations with restricted changes](https://platform.claude.com/docs/en/manage-claude/claude-tag-api/bundle-rules-and-limits#restricted-organizations) include those that store data outside the US.
* **Some Bundles change only in claude.ai:** Edit [Bundles that the API can’t change](https://platform.claude.com/docs/en/manage-claude/claude-tag-api/bundle-rules-and-limits#claude-ai-only) there.
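
Because you can’t lock the lists, a scheduled job could report when they drift from your version-controlled copy. In this sketch, the `drift` helper, its output shape, and the `acme/mobile` repository are hypothetical:

```python
LISTS = ("repositories", "read_only_repositories")


def drift(desired: dict, live: dict) -> dict:
    """Hypothetical helper: differences between stored and live lists."""
    report = {}
    for key in LISTS:
        extra = sorted(set(live[key]) - set(desired[key]))    # Only in the Bundle.
        missing = sorted(set(desired[key]) - set(live[key]))  # Only in your copy.
        if extra or missing:
            report[key] = {"extra": extra, "missing": missing}
    return report


# Assumption: someone added the hypothetical acme/mobile in claude.ai.
desired = {"repositories": ["acme/web"], "read_only_repositories": ["acme/docs"]}
live = {"repositories": ["acme/web", "acme/mobile"], "read_only_repositories": ["acme/docs"]}

print(drift(desired, live))
# {'repositories': {'extra': ['acme/mobile'], 'missing': []}}
```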

## Reference

<CardGroup cols={2}>
  <Card title="Bundle repositories endpoints" icon="code-brackets" href="https://platform.claude.com/docs/en/api/beta/organization/claude_tag/bundles/repositories">
    Get and update a Bundle’s repositories
  </Card>

  <Card title="Claude Tag Bundle rules and limits" icon="stack" href="https://platform.claude.com/docs/en/manage-claude/claude-tag-api/bundle-rules-and-limits">
    Look up entry rules, limits, and what a rename does
  </Card>

  <Card title="Claude Tag Activity Feed events" icon="clock" href="https://platform.claude.com/docs/en/manage-claude/claude-tag-api/activity-feed-events">
    Look up the event that a repository change records
  </Card>
</CardGroup>
