---
title: User profiles
url: https://platform.claude.com/docs/en/manage-claude/user-profiles
description: User profiles let Anthropic tell your customers' traffic apart without requiring you to disclose identifying information. A restriction or ban can then apply to one user profile, not your whole organization.
---

When you call the Claude API, Anthropic ties each request to your organization. If your customers (“end customers”) use Claude through your product or platform, their requests arrive under your organization too, even if they never see the name Claude. For example, you might run a support chatbot for your app’s users, or you might resell API access to developers through a gateway or similar service. Without user profiles, one end customer’s usage can lead to a restriction or a ban on your whole organization.

User profiles let Anthropic tell each end customer’s API traffic apart from your own usage and from your other end customers’ traffic. A restriction or a ban can then apply to one user profile instead of your whole organization. You don’t need to share identifying information about your end customers to create or use user profiles. If only your own company uses Claude, you don’t need user profiles.
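
The following toy model shows why attribution matters: a request that carries a user profile ID can be traced to one end customer, while a request without one can be traced only to your organization. It’s a minimal sketch, not Anthropic’s enforcement logic. The `Request` record, its fields, the `narrowest_scope` function, and the ID values are all hypothetical.

```python
from dataclasses import dataclass
from typing import Optional, Tuple


@dataclass(frozen=True)
class Request:
    """Hypothetical request record; not an Anthropic schema."""
    organization_id: str
    user_profile_id: Optional[str] = None


def narrowest_scope(request: Request) -> Tuple[str, str]:
    """Return the smallest unit the request can be attributed to (illustrative only)."""
    if request.user_profile_id is not None:
        # A profile ID points to a single end customer.
        return ("user_profile", request.user_profile_id)
    # Without a profile ID, only the organization is known.
    return ("organization", request.organization_id)


# The IDs below are made-up placeholders.
print(narrowest_scope(Request("org_example")))               # ('organization', 'org_example')
print(narrowest_scope(Request("org_example", "profile_a")))  # ('user_profile', 'profile_a')
```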

When you create a user profile for an end customer, Anthropic gives it an opaque ID that holds none of the details you provide. You send that ID with every request you make for that end customer.
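
One way to organize this on your side is to create the user profile once, store its ID against your own customer key, and attach that ID to every later request. This is a minimal sketch: `fake_create_profile` stands in for the real creation call and returns a placeholder ID, the ID goes in the `anthropic-user-profile-id` request header, and an in-memory dictionary stands in for your database. For the actual request format, see [Create user profiles and attribute requests](https://platform.claude.com/docs/en/manage-claude/user-profiles/attribute-requests).

```python
import uuid
from typing import Callable, Dict


def fake_create_profile() -> str:
    """Hypothetical stand-in for the API call that returns an opaque ID."""
    return f"demo_{uuid.uuid4().hex}"  # placeholder value, for illustration only


class ProfileDirectory:
    """Hypothetical map from your own customer keys to user profile IDs."""

    def __init__(self, create_profile: Callable[[], str]) -> None:
        self._create_profile = create_profile
        self._ids: Dict[str, str] = {}  # assumption: use durable storage in production

    def profile_id_for(self, customer_key: str) -> str:
        # Create a profile the first time a customer appears, then reuse its ID.
        if customer_key not in self._ids:
            self._ids[customer_key] = self._create_profile()
        return self._ids[customer_key]


def attribute(
    headers: Dict[str, str], directory: ProfileDirectory, customer_key: str
) -> Dict[str, str]:
    """Return a copy of the request headers tagged with the customer's profile ID."""
    return {**headers, "anthropic-user-profile-id": directory.profile_id_for(customer_key)}


directory = ProfileDirectory(fake_create_profile)
first = attribute({"anthropic-version": "2026-10-21"}, directory, "customer-1")
second = attribute({"anthropic-version": "2026-10-21"}, directory, "customer-1")
print(first["anthropic-user-profile-id"] == second["anthropic-user-profile-id"])  # True
```

In this sketch, the customer key stays in your own system and only the opaque ID travels with the request.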

Whether you need user profiles [depends on who the requests are for](https://platform.claude.com/docs/en/manage-claude/user-profiles/how-user-profiles-work#when-to-use-it).

To set up user profiles:

1. [Create a user profile for each end customer](https://platform.claude.com/docs/en/manage-claude/user-profiles/attribute-requests), and send the user profile’s ID on every request you make for them.
2. [Check that your end customers’ requests carry a user profile ID](https://platform.claude.com/docs/en/manage-claude/user-profiles/attribute-requests#check-your-traffic).
3. If you offer your end customers zero data retention (ZDR) in [promptable offerings](https://platform.claude.com/docs/en/manage-claude/user-profiles/promptable-offerings) on [certain models](https://platform.claude.com/docs/en/manage-claude/api-and-data-retention#model-specific-data-retention-requirements), accept terms that cover their traffic. Then, check which end customers are eligible and split your traffic into workspaces. You can start this step before you finish the others. See [Offer zero data retention to your end customers](https://platform.claude.com/docs/en/manage-claude/user-profiles/offer-zero-data-retention).
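
The logic behind steps 2 and 3 can be sketched against your own data. This example assumes that you keep a request log that marks end customer traffic, that you already have a set of eligible user profile IDs, and that you split traffic into two workspaces, one for ZDR traffic and one for everything else. The record fields, function names, workspace names, and two-workspace split are hypothetical; the linked pages describe the actual checks.

```python
from dataclasses import dataclass
from typing import Iterable, List, Optional, Set


@dataclass(frozen=True)
class LoggedRequest:
    """Hypothetical entry in your own request log."""
    request_id: str
    for_end_customer: bool
    user_profile_id: Optional[str]


def missing_profile_ids(log: Iterable[LoggedRequest]) -> List[str]:
    """Step 2: list end customer requests that were sent without a profile ID."""
    return [
        entry.request_id
        for entry in log
        if entry.for_end_customer and not entry.user_profile_id
    ]


def pick_workspace(profile_id: str, zdr_eligible: Set[str], terms_accepted: bool) -> str:
    """Step 3: choose a workspace (assumed two-workspace split, made-up names)."""
    if terms_accepted and profile_id in zdr_eligible:
        return "workspace-zdr"
    return "workspace-standard"


# Made-up sample data.
log = [
    LoggedRequest("req-1", for_end_customer=True, user_profile_id="profile_a"),
    LoggedRequest("req-2", for_end_customer=True, user_profile_id=None),
    LoggedRequest("req-3", for_end_customer=False, user_profile_id=None),
]
print(missing_profile_ids(log))                          # ['req-2']
print(pick_workspace("profile_a", {"profile_a"}, True))  # workspace-zdr
print(pick_workspace("profile_b", {"profile_a"}, True))  # workspace-standard
```

The check skips `req-3` because it’s your own company’s usage, and the router falls back to the non-ZDR workspace unless the terms are accepted and the end customer is eligible.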

If you use Claude through a cloud platform, start with [Use user profiles on a cloud platform](https://platform.claude.com/docs/en/manage-claude/user-profiles/platforms). If you plan to offer ZDR, first ask your account team whether you can offer it.

## Choose your path

* [How user profiles work](https://platform.claude.com/docs/en/manage-claude/user-profiles/how-user-profiles-work): if you’re new to user profiles or aren’t sure you need them.
* [Create user profiles and attribute requests](https://platform.claude.com/docs/en/manage-claude/user-profiles/attribute-requests): if you write the code that creates user profiles and sends a user profile’s ID on each request.
* [Check which end customers are eligible](https://platform.claude.com/docs/en/manage-claude/user-profiles/check-eligibility): if you offer zero data retention (ZDR) to your end customers and have to check which ones are eligible.
* [Let end customers apply for zero data retention](https://platform.claude.com/docs/en/manage-claude/user-profiles/end-customer-applications): if Anthropic told you that your end customers apply to Anthropic for ZDR, so you don’t check their eligibility yourself.
* [Offer zero data retention to your end customers](https://platform.claude.com/docs/en/manage-claude/user-profiles/offer-zero-data-retention): if you offer ZDR to your end customers and have to accept terms that cover their traffic.
* [Use user profiles on a cloud platform](https://platform.claude.com/docs/en/manage-claude/user-profiles/platforms): if you use Claude through a cloud platform.
* [Manage user profiles](https://platform.claude.com/docs/en/manage-claude/user-profiles/manage-profiles): if an end customer’s details change or Anthropic restricts or bans one of your user profiles.
* [Send an end customer a link to the Verification Portal](https://platform.claude.com/docs/en/manage-claude/user-profiles-verification-portal): if an end customer wants to use an Anthropic program, such as the Cyber Verification Program, through your platform.
* [Offer Enterprise Frontier Safeguards to your customers](https://platform.claude.com/docs/en/manage-claude/enterprise-frontier-safeguards/platforms): if you accept the Enterprise Frontier Safeguards (EFS) terms and offer EFS to your end customers.
