---
title: Analytics APIs
url: https://platform.claude.com/docs/en/manage-claude/analytics-api
description: Understand which analytics API and API key your organization needs, then provision access to Claude Code productivity metrics or Claude Enterprise engagement and adoption data.
---

Anthropic provides two product analytics APIs, and which one you use depends on which Claude product your organization manages:

* The **Claude Code Analytics API** reports daily Claude Code productivity metrics for organizations that use the Claude Platform. It is part of the [Admin API](https://platform.claude.com/docs/en/manage-claude/admin-api) and uses a Console Admin API key.
* The **Claude Enterprise Analytics API** reports organization-wide engagement, adoption, and cost data across Claude products (chat, projects, Claude Code, and more) for Claude Enterprise organizations. It uses an Analytics API key created in claude.ai.

The two APIs use different key types, created in different places by different roles. This page describes which API fits your organization and how to create the right key.

## Which API do you need?

| API | Key type | Created in | Who can create it | What it covers |
| ----- | ----- | ----- | ----- | ----- |
| **Claude Code Analytics API** | Console Admin API key | [Admin keys](https://platform.claude.com/keys/admin-keys) page in the Claude Console | Organization admin | Daily Claude Code metrics for each user: sessions, lines of code, commits, pull requests, tool acceptance, and estimated cost by model |
| **Claude Enterprise Analytics API** | Analytics API key | [API settings](https://claude.ai/admin-settings/api-access) page in claude.ai (**API** under **Organization settings**) | Primary owner | Organization-wide engagement and adoption (user activity; active-user summaries; and project, skill, and connector usage), plus cost and usage reports |

The two key types differ in what they can call:

* A **Console Admin API key** (`sk-ant-admin01-...`) cannot call the Claude Enterprise Analytics API.
* An **Analytics API key** is an Enterprise Admin API key, created in claude.ai, with the `read:analytics` scope. Besides the Claude Enterprise Analytics API, it works with the [Usage and Cost Analytics API](https://platform.claude.com/docs/en/manage-claude/usage-cost-analytics-api). To call Admin API endpoints, such as those for members and invites, an Enterprise Admin API key needs other scopes. See the [Enterprise Admin API key scopes](https://platform.claude.com/docs/en/manage-claude/enterprise-admin-api-key-scopes) page.

The Claude Code Analytics API and the Claude Enterprise Analytics API both appear under the [Admin API reference](https://platform.claude.com/docs/en/api/beta/organization), but they are separate APIs. If your organization uses both the Claude Platform and Claude Enterprise, you can provision both keys and use each API for its own data.

<Note>
  Looking for token usage and cost data rather than product analytics? See the [Usage and Cost Analytics API](https://platform.claude.com/docs/en/manage-claude/usage-cost-analytics-api), which serves both Claude Console and Claude Enterprise organizations.
</Note>

If you want to view engagement and adoption data in the product rather than programmatically, use the [Analytics dashboard](https://claude.ai/analytics/activity) in claude.ai. For governance and auditing use cases (individual user actions, raw activity events, conversation content), see the [Compliance API](https://platform.claude.com/docs/en/manage-claude/compliance-api).

## Get access to the Claude Code Analytics API

The Claude Code Analytics API is free for Claude Console organizations on the Claude API. Your organization needs [access to the Admin API](https://platform.claude.com/docs/en/manage-claude/admin-api#availability), and an organization admin creates the key.

<Steps>
  <Step title="Create a Console Admin API key">
    Follow the steps in [Create a key for a Claude Console organization](https://platform.claude.com/docs/en/manage-claude/admin-api-keys#create-a-key-for-a-claude-console-organization) on the Admin API keys and tokens page.
  </Step>

  <Step title="Call the API">
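    Pass the key in the `x-api-key` header and include the `anthropic-version` header. This example reads the key from the `ANTHROPIC_ADMIN_KEY` environment variable: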

    ```bash
    curl "https://api.anthropic.com/v1/organizations/usage_report/claude_code?starting_at=2025-09-08" \
      -H "anthropic-version: 2026-10-21" \
      -H "x-api-key: $ANTHROPIC_ADMIN_KEY"
    ```
  </Step>
</Steps>

For the available metrics, request parameters, and response schema, see the [Claude Code Analytics API](https://platform.claude.com/docs/en/manage-claude/claude-code-analytics-api) guide and the [API reference](https://platform.claude.com/docs/en/api/beta/organization/usage_report/retrieve_claude_code).

## Get access to the Claude Enterprise Analytics API

The Claude Enterprise Analytics API is available to Claude Enterprise organizations. Engagement and adoption data is available on all Enterprise plans. The cost and usage endpoints apply to usage-based Enterprise plans; for seat-based Enterprise plans, they reflect usage credits only.

<Steps>
  <Step title="Sign in as the primary owner">
    Only the primary owner of the organization can turn on the Analytics API and create Analytics API keys.
  </Step>

  <Step title="Turn on the Analytics API and create a key">
    Go to the [API settings](https://claude.ai/admin-settings/api-access) page in claude.ai (**API** under **Organization settings**) and turn on the **Analytics API** toggle. Then, in the **Keys** section, click **Create key**, name the key, select the `read:analytics` scope, and click **Create**. Copy the displayed secret and store it in your secrets manager.
  </Step>

  <Step title="Call the API">
    In a cURL request, pass the key in the `x-api-key` header and include the `anthropic-version` header ([API versions](https://platform.claude.com/docs/en/api/versioning)). Endpoints live under `https://api.anthropic.com/v1/organizations/analytics/`. For request examples, parameters, and response schemas, see the [Claude Enterprise Analytics API reference](https://platform.claude.com/docs/en/api/beta/organization/analytics).
  </Step>
</Steps>
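
The request in the last step can be sketched as a small shell helper. The base URL, the two headers, and the `projects` path come from this page, and the version value is copied from the Claude Code Analytics API example. The `analytics_get` helper and the `ANTHROPIC_ANALYTICS_KEY` variable are this example's own names. Check the API reference for the exact parameters.

```bash
# Hypothetical helper: send a GET request to a Claude Enterprise Analytics API path.
# ANTHROPIC_ANALYTICS_KEY holds a key with the read:analytics scope.
analytics_get() {
  curl --silent --show-error --globoff \
    "https://api.anthropic.com/v1/organizations/analytics/$1" \
    -H "anthropic-version: 2026-10-21" \
    -H "x-api-key: $ANTHROPIC_ANALYTICS_KEY"
}

# Example call (append the query parameters from the API reference):
# analytics_get "projects"
```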

The Claude Enterprise Analytics API provides:

* **User activity:** per-user daily metrics across chat (conversations, messages, projects, files, artifacts), Claude Code (sessions, commits, pull requests, lines of code, tool actions), Chat and Cowork unified (chat activity and Cowork sessions), and other Claude products
* **Activity summaries:** organization-level daily, weekly, and monthly active users, seat counts, and pending invites
* **Project, skill, and connector usage:** adoption breakdowns for classic projects, the new projects experience, skills, and connectors
* **Cost and usage reports:** per-user and organization-level token usage and cost over time (usage-based Enterprise plans)

<Note>
  The cost and usage report endpoints under `/v1/organizations/analytics/` (`usage_report`, `cost_report`, `user_usage_report`, and `user_cost_report`) are legacy and remain supported. For new integrations, use the [Usage and Cost Analytics API](https://platform.claude.com/docs/en/manage-claude/usage-cost-analytics-api). To move an existing integration, see [Migrate from the Claude Enterprise usage and cost reports](https://platform.claude.com/docs/en/manage-claude/usage-cost-analytics-api#migrate-from-enterprise-analytics-reports). The other Claude Enterprise Analytics API endpoints are not legacy.
</Note>

For endpoint details, parameters, and response schemas, see the [Claude Enterprise Analytics API reference](https://platform.claude.com/docs/en/api/beta/organization/analytics). The following sections cover data freshness, metric definitions, and operational guidance that apply across those endpoints.

## Data availability and freshness

Claude Enterprise Analytics API data is available for dates on or after January 1, 2026.

**Engagement and adoption endpoints** (user activity, summaries, projects, skills, connectors) return a per-day snapshot for the date you specify. Data for a given day is typically available by about 13:00–13:30 UTC the following day (a 1-day lag). Until then, the most recent available day is usually 2 days before the current UTC date. Data arrives later on days when an upstream data pipeline runs late, and exact freshness varies by query. Rather than assuming a fixed time, check the error response: requesting a date that is not yet available returns a 400 error naming the most recent available day. Data that is still missing well past the typical lag usually indicates a data pipeline failure on Anthropic’s side; contact support if the gap persists.

**Cost and usage endpoints** follow a different freshness model. Data is typically available within 4 hours of the underlying usage but might take up to 24 hours. Values can change later, and there’s no fixed date after which a month’s values are final. See [Data freshness](https://platform.claude.com/docs/en/manage-claude/usage-cost-analytics-api#data-freshness).

<Note>
  Cost and usage responses include a `data_refreshed_at` timestamp. If you omit `ending_at`, it defaults to the earlier of the current time and 31 days after `starting_at`. That range can run past `data_refreshed_at`. Data after that timestamp is incomplete, and data before it might also be incomplete.
</Note>
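
The default for `ending_at` and the check against `data_refreshed_at` can be sketched as follows. The helper names and timestamps are hypothetical, and the sketch assumes GNU `date` and ISO 8601 timestamps in UTC.

```bash
# Hypothetical helpers. Assumption: GNU date and ISO 8601 timestamps in UTC.
to_epoch() { date -u -d "$1" +%s; }
to_iso() { date -u -d "@$1" +%Y-%m-%dT%H:%M:%SZ; }

# Print the earlier of the current time ($2) and 31 days after starting_at ($1).
default_ending_at() {
  cap=$(( $(to_epoch "$1") + 31 * 86400 ))
  now=$(to_epoch "$2")
  if [ "$now" -lt "$cap" ]; then to_iso "$now"; else to_iso "$cap"; fi
}

# Succeed when ending_at ($1) is later than data_refreshed_at ($2).
runs_past_refresh() {
  [ "$(to_epoch "$1")" -gt "$(to_epoch "$2")" ]
}

default_ending_at 2026-03-01T00:00:00Z 2026-03-10T12:00:00Z  # 2026-03-10T12:00:00Z
default_ending_at 2026-03-01T00:00:00Z 2026-06-01T00:00:00Z  # 2026-04-01T00:00:00Z
```

A range that ends before `data_refreshed_at` is still not guaranteed to be final, so this check only flags the part that is known to be incomplete.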

## How metrics are defined

**Active users.** A user counts as active for a day if any of the following is true:

* They sent at least one chat message in Claude.
* They had at least one Claude Code session (local or remote) associated with your Claude Enterprise organization that included tool use or git activity.
* They had at least one Cowork session with tool use or message activity.
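
The three conditions combine with a logical OR, which can be sketched as a simple check. The `is_active` helper and its three inputs are hypothetical daily counts, not API field names.

```bash
# Hypothetical helper. Arguments are one user's counts for one day:
#   $1  chat messages sent
#   $2  Claude Code sessions that included tool use or git activity
#   $3  Cowork sessions with tool use or message activity
is_active() {
  [ "$1" -gt 0 ] || [ "$2" -gt 0 ] || [ "$3" -gt 0 ]
}

is_active 0 1 0 && echo "active"    # active
is_active 0 0 0 || echo "inactive"  # inactive
```

A Claude Code session with no tool use and no git activity does not add to the second count, so it does not make a user active on its own.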

**Chat and Cowork unified.** Chat and Cowork unified brings Cowork’s features into claude.ai chat. Most activity in Chat and Cowork unified is reported under the `chat_cowork_unified` product value, not `chat` or `cowork`.

In user activity and in skill, connector, and plugin usage, Chat and Cowork unified activity appears in the `chat_cowork_unified_metrics` object. In activity summaries, it is counted in `chat_cowork_unified_daily_active_user_count`, `chat_cowork_unified_weekly_active_user_count`, and `chat_cowork_unified_monthly_active_user_count`.

When a user starts using Chat and Cowork unified, their usage moves out of your chat and Cowork figures and into the Chat and Cowork unified figures. Usage from days before a user starts using Chat and Cowork unified stays under chat or Cowork. Organization-wide figures, such as total token usage, total cost, and overall active user counts, do not change. Cost and usage reports filtered by product leave Chat and Cowork unified usage out unless `products[]` includes `chat_cowork_unified`.
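
Because usage moves between product values, one way to keep a continuous trend line is to add the three values together for each day. This is a minimal sketch: the `combined_by_day` helper, the `date product tokens` row layout, and the numbers are made up for illustration.

```bash
# Hypothetical helper. Reads "date product tokens" rows (an assumed layout) on stdin
# and prints one combined chat, Cowork, and unified total for each day.
combined_by_day() {
  awk '$2 == "chat" || $2 == "cowork" || $2 == "chat_cowork_unified" { total[$1] += $3 }
       END { for (day in total) print day, total[day] }' | sort
}

# Illustrative values: usage shifts to the unified product on the second day.
combined_by_day <<'EOF'
2026-03-01 chat 700
2026-03-01 cowork 300
2026-03-02 chat 100
2026-03-02 chat_cowork_unified 900
EOF
# 2026-03-01 1000
# 2026-03-02 1000
```

A report filtered to `chat` and `cowork` only would show a drop from 1000 to 100 for the same rows.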

Some activity from users of Chat and Cowork unified, such as voice mode, can still be reported under chat or Cowork. A user’s activity can also be split between products on the day they start using Chat and Cowork unified and on the day it is turned off for them. How the activity splits is not guaranteed.

A user can appear in both the chat or Cowork counts and the Chat and Cowork unified counts. This can occur on a day when they use Chat and Cowork unified and some of their activity is still reported under chat or Cowork. Weekly and monthly counts can include them in both when the window has activity of both kinds, even on different days. For example, the window might cover days before and after they started using Chat and Cowork unified.
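
This overlap means that adding per-product active-user counts can overstate the number of people. The following sketch shows the difference, assuming you have already reduced user activity to `user product` rows. The helper names, row layout, and user IDs are hypothetical.

```bash
# Hypothetical helpers. Both read "user product" rows (an assumed layout) on stdin.

# Count each user once for each product, which matches adding per-product counts.
sum_of_product_counts() { sort -u | awk 'END { print NR }'; }

# Count each user once, regardless of product.
distinct_users() { awk '{ print $1 }' | sort -u | awk 'END { print NR }'; }

# Illustrative rows: user_a has activity of both kinds in the window.
rows='user_a chat
user_a chat_cowork_unified
user_b cowork
user_c chat_cowork_unified'

printf '%s\n' "$rows" | sum_of_product_counts  # 4
printf '%s\n' "$rows" | distinct_users         # 3
```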

When you filter user activity by project, each day’s project activity is counted in one place only. If a user sent a chat message in Chat and Cowork unified that day, all their project activity is counted in `chat_cowork_unified_metrics.chat`. Otherwise, it is counted in `chat_metrics`. The filter takes the IDs of classic projects only; an ID that starts with `chan_` returns a 400 error.
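
Both project-filter rules can be sketched as small checks. The object names and the `chan_` prefix come from this page, while the helper names, the message-count input, and the sample ID are hypothetical.

```bash
# Hypothetical helper: fail early for IDs that the user activity project filter rejects.
is_valid_filter_id() {
  case $1 in
    chan_*) return 1 ;;  # the API returns a 400 error for these IDs
    *) return 0 ;;
  esac
}

# Hypothetical helper: name the object that holds a user's project activity for a day.
# $1 is the number of chat messages they sent in Chat and Cowork unified that day.
project_activity_object() {
  if [ "$1" -gt 0 ]; then
    echo "chat_cowork_unified_metrics.chat"
  else
    echo "chat_metrics"
  fi
}

is_valid_filter_id chan_example || echo "rejected"  # rejected
project_activity_object 2                           # chat_cowork_unified_metrics.chat
project_activity_object 0                           # chat_metrics
```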

**The new projects experience.** In the new projects experience, a project is one ongoing conversation in which Claude coordinates related work and starts a thread for each task. See [Let Claude coordinate ongoing work with Projects](https://code.claude.com/docs/en/claude-projects). These projects have their own endpoint, `/v1/organizations/analytics/projects`. The classic project usage endpoint, `/v1/organizations/analytics/apps/chat/projects`, reports classic projects only. A classic project bundles chats.

No project ID appears on both endpoints. To cover all of your organization’s project usage, call both. Usage in the new projects experience is not counted in your classic project figures, so those figures can drop as users start using it.

Upgrading a classic project archives it and creates a project in the new projects experience that has its own `chan_` ID. The upgraded project can then appear on both endpoints under two IDs, and no field links them. Its chats stay in the classic project.

On `/v1/organizations/analytics/projects`, `project_id` starts with `chan_` instead of `claude_proj_`, and `distinct_session_count` replaces `distinct_conversation_count`. Each row also has `project_status` (`active` or `archived`), which is `null` for a deleted project. `project_name` is `null` for a private project, a deleted project, or a project with no name. The endpoint takes the same query parameters as the classic project usage endpoint, and its `project_id` filter takes `chan_` IDs only.
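
Because the ID prefix identifies the kind of project, a script can use it to choose the endpoint and the count field to read. In this minimal sketch, the paths, prefixes, and field names come from this page, and the `project_source` helper and sample IDs are hypothetical.

```bash
# Hypothetical helper: print the endpoint and the count field for a project ID.
project_source() {
  case $1 in
    chan_*)
      echo "/v1/organizations/analytics/projects distinct_session_count" ;;
    claude_proj_*)
      echo "/v1/organizations/analytics/apps/chat/projects distinct_conversation_count" ;;
    *)
      echo "unrecognized project ID: $1" >&2
      return 1 ;;
  esac
}

project_source chan_example
# /v1/organizations/analytics/projects distinct_session_count
project_source claude_proj_example
# /v1/organizations/analytics/apps/chat/projects distinct_conversation_count
```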

**Per-product metric blocks.** Per-product metric objects (for example, Office Agent or Cowork metrics on a user-activity record) are always present on every record. Organizations without usage of that product see zero counts rather than a `null` object. The exception is Chat and Cowork unified: on deployments that do not offer it, its fields are left out of the response. Individual fields inside these objects can be `null`, which means the value is not available. For example, when you filter user activity by project, `distinct_skills_used_count` in `chat_metrics` is `null`. The [Claude Enterprise Analytics API reference](https://platform.claude.com/docs/en/api/beta/organization/analytics) shows which fields can be `null`.
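
A parser therefore has three cases to keep apart: a real count (including zero), a `null` field, and an omitted object. The following sketch assumes `jq` is installed. The `field_state` helper is hypothetical, and the sample record is trimmed and made up.

```bash
# Hypothetical helper: read one record on stdin and describe field $2 of object $1.
field_state() {
  jq -r --arg obj "$1" --arg field "$2" '
    if (has($obj) | not) then "object omitted"
    elif .[$obj][$field] == null then "not available"
    else (.[$obj][$field] | tostring)
    end'
}

# Illustrative record with most fields removed.
record='{"chat_metrics":{"distinct_skills_used_count":null},"cowork_metrics":{"connectors_used_count":0}}'

printf '%s\n' "$record" | field_state cowork_metrics connectors_used_count     # 0
printf '%s\n' "$record" | field_state chat_metrics distinct_skills_used_count  # not available
printf '%s\n' "$record" | field_state chat_cowork_unified_metrics chat         # object omitted
```

Storing `null` as zero would make an unavailable value look like no usage.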

**Connector names.** Connector names are normalized across sources. For example, `Atlassian MCP server`, `mcp-atlassian`, and `atlassian_MCP` all appear as `atlassian` in the connector usage endpoint.

## Working with the API

**Pagination cursors are bound to the query that issued them.** On the cost and usage endpoints, do not change query parameters mid-sequence: if you change `products[]`, `group_by[]`, `order_by`, the date range, or any filter and pass an old cursor, the request returns a 400 error. To change parameters, restart from the first page without a cursor.
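
One way to keep a cursor with its query is to build the URL once and change only the cursor inside the loop. This is a minimal sketch. The `next_page` response field, the `page` parameter, the helper names, and the `ANTHROPIC_ANALYTICS_KEY` variable are assumptions, so confirm the cursor names in the API reference.

```bash
# Hypothetical helper: GET the URL in $1 and pass any extra arguments to curl.
fetch_page() {
  page_url=$1
  shift
  curl --silent --fail --globoff --get "$page_url" "$@" \
    -H "anthropic-version: 2026-10-21" \
    -H "x-api-key: $ANTHROPIC_ANALYTICS_KEY"
}

# Hypothetical helper: print every page for one fixed path and query string ($1).
fetch_all_pages() {
  url="https://api.anthropic.com/v1/organizations/analytics/$1"
  body=$(fetch_page "$url") || return 1  # the first request has no cursor
  while :; do
    printf '%s\n' "$body"
    # Assumption: the cursor is a string in "next_page", and null or absent on the last page.
    cursor=$(printf '%s\n' "$body" | sed -n 's/.*"next_page": *"\([^"]*\)".*/\1/p')
    [ -n "$cursor" ] || break
    # Assumption: the cursor is sent back in a "page" parameter.
    body=$(fetch_page "$url" --data-urlencode "page=$cursor") || return 1
  done
}

# Example call (the timestamp format is an assumption):
# fetch_all_pages "usage_report?starting_at=2026-03-01T00:00:00Z&products[]=chat"
```

Calling `fetch_all_pages` with a different query starts again from the first page, so an old cursor is never reused.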

**List parameters use bracket notation.** Repeat the parameter for each value, for example `products[]=chat&products[]=claude_code`.
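
A small function can build the repeated form from a list of values. The `list_param` helper is hypothetical, and this sketch assumes the values need no URL encoding.

```bash
# Hypothetical helper: print name[]=value for each value, joined with "&".
# Assumption: the values are already safe to place in a URL.
list_param() {
  name=$1
  shift
  separator=""
  for value in "$@"; do
    printf '%s%s[]=%s' "$separator" "$name" "$value"
    separator="&"
  done
  printf '\n'
}

list_param products chat claude_code  # products[]=chat&products[]=claude_code
```

Quote the resulting URL so that the shell does not interpret `&` or the brackets. The cURL `--globoff` option turns off cURL’s own handling of brackets as URL patterns.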

**Amount fields are decimal strings in cents.** Currency amounts are returned as decimal strings such as `"41280.000000"` (which represents $412.80 USD). To convert to dollars, parse as a decimal and divide by 100. Avoid binary floating-point parsing for values that might exceed several million dollars.
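
Dividing by 100 moves the decimal point two places to the left, so one option is to do the conversion on the string and skip floating-point arithmetic. The `cents_to_dollars` helper is hypothetical, and this sketch assumes non-negative amounts.

```bash
# Hypothetical helper: convert a decimal string in cents to dollars without rounding.
# Assumption: the amount is not negative.
cents_to_dollars() {
  whole=${1%%.*}
  fraction=""
  case $1 in *.*) fraction=${1#*.} ;; esac
  # Pad to three digits so that amounts under one dollar keep a leading zero.
  while [ "${#whole}" -lt 3 ]; do whole="0$whole"; done
  dollars=${whole%??}        # everything except the last two digits
  cents=${whole#"$dollars"}  # the last two digits
  printf '%s.%s%s\n' "$dollars" "$cents" "$fraction"
}

cents_to_dollars "41280.000000"  # 412.80000000
cents_to_dollars "5.5"           # 0.055
```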

**Some rows have no model.** When you group a cost or usage report by `model`, rows for usage or cost that isn’t attributed to a model, such as code execution and some flat fees, have `model: null`. These rows can also have `context_window: null`. Before November 1, 2026 (UTC), some of these rows have `model: "no-model"` instead. Treat both values the same.
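
Treating both values the same can be as simple as mapping them to one label before you aggregate. In this sketch, the `total_by_model` helper, the `unattributed` label, the `model amount` row layout, and the sample values are all assumptions.

```bash
# Hypothetical helper. Reads "model amount" rows (an assumed layout) on stdin and
# sums whole-number amounts, folding null and no-model into one label.
total_by_model() {
  awk '{ model = ($1 == "null" || $1 == "no-model") ? "unattributed" : $1
         total[model] += $2 }
       END { for (model in total) print model, total[model] }' | sort
}

# Illustrative rows; "model-a" is a placeholder name.
total_by_model <<'EOF'
model-a 500
null 20
no-model 30
EOF
# model-a 500
# unattributed 50
```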

**Some rows have no product.** When you group a cost or usage report by `product`, rows for usage or cost that isn’t attributed to a known product have `product: null`. These rows can include some usage and cost from the most recent hours. That recent data also has no user, so `user_usage_report` and `user_cost_report` leave it out. A later data refresh assigns the product, and the user if there is one. When you request recent days again, replace your stored rows instead of merging them, so that you don’t count the same cost twice.
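
Replacing stored rows can be sketched as dropping every row from the first re-requested day onward and appending the new response. The `replace_from` helper, the `date product amount` row layout, and the numbers are assumptions, and the sketch assumes the new request covers every day from the start date through your latest stored day.

```bash
# Hypothetical helper: keep rows in file $2 dated before $1, then append file $3.
# Assumption: rows are "date product amount" with YYYY-MM-DD dates.
replace_from() {
  awk -v start="$1" '($1 "") < (start "")' "$2"
  cat "$3"
}

stored=$(mktemp)
fresh=$(mktemp)
# Illustrative rows: 100 has no product at first, and a later refresh assigns it to chat.
printf '%s\n' '2026-03-01 chat 500' '2026-03-02 chat 200' '2026-03-02 null 100' > "$stored"
printf '%s\n' '2026-03-02 chat 300' > "$fresh"

replace_from 2026-03-02 "$stored" "$fresh"
# 2026-03-01 chat 500
# 2026-03-02 chat 300
rm -f "$stored" "$fresh"
```

The total stays at 800. Merging on date and product would keep the stale `null` row and report 900.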

**Rate limits apply at the organization level**, not to each key. The default is 60 requests per minute across all endpoints in this API. If that is not sufficient for your use case, contact your Anthropic account team to discuss adjusting the limit.
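
Because the limit is shared, scripts that run at the same time need to split it. A minimal sketch, assuming a fixed number of workers and no other callers in your organization, is a fixed pause after each request. The helper names and the `ANTHROPIC_ANALYTICS_KEY` variable are hypothetical.

```bash
# Hypothetical helper: whole seconds each worker waits between requests.
# $1 is the number of concurrent workers; $2 is the per-minute limit (default 60).
pause_seconds() {
  workers=$1
  limit=${2:-60}
  echo $(( (60 * workers + limit - 1) / limit ))  # 60 * workers / limit, rounded up
}

# Hypothetical helper: request each URL in turn, waiting $1 seconds after each one.
run_paced() {
  pause=$1
  shift
  for url in "$@"; do
    curl --silent --globoff "$url" \
      -H "anthropic-version: 2026-10-21" \
      -H "x-api-key: $ANTHROPIC_ANALYTICS_KEY"
    sleep "$pause"
  done
}

pause_seconds 1  # 1
pause_seconds 3  # 3
```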

## Versioning

Send the `anthropic-version` header on every request; see [API versions](https://platform.claude.com/docs/en/api/versioning) for the available versions.

## Known limitations

### Claude Code through Amazon Bedrock

If your organization uses Claude Code through Amazon Bedrock, the Claude Enterprise Analytics API does not return Claude Code activity for that usage.

### Claude Code and Cowork with customer-managed encryption keys

If your organization uses [customer-managed encryption keys](https://platform.claude.com/docs/en/manage-claude/cmek), Anthropic leaves some details of Claude Code and Cowork use out of its usage analytics, to protect your data. As a result, do not use the following Claude Enterprise Analytics API numbers to measure how much your organization uses Claude Code or Cowork. They can be zero or lower than actual use:

* **Code changes:** In user activity, these fields in `claude_code_metrics.core_metrics` can be zero: `lines_of_code` (lines added and removed) and `commit_count`. The `pull_request_count` field can be lower than the real number of pull requests.
* **Skills started with a slash command:** If a user starts a skill in Claude Code or Cowork by typing a slash command, such as `/skill-name`, that use is not counted. This applies to skill usage, and to Cowork skill counts in user activity. Skills that Claude invokes without a slash command are still counted.

Connector numbers can also be low. See [Cowork connector calls in cloud sessions](https://platform.claude.com/docs/en/manage-claude/analytics-api#cowork-connector-calls-in-cloud-sessions).

For other analytics changes with customer-managed encryption keys, see [What CMEK covers on Claude Enterprise](https://platform.claude.com/docs/en/manage-claude/cmek-coverage-claude-enterprise#turned-off-or-changed).

### Cowork connector calls in cloud sessions

Some Cowork sessions run in the cloud in Anthropic-managed environments instead of on the user’s machine. `connectors_used_count` in [user activity](https://platform.claude.com/docs/en/api/beta/organization/analytics/users/list) counts the successful connector calls made in those cloud sessions. For dates before November 9, 2026, the count leaves out most of those calls. This applies to `connectors_used_count` in both `cowork_metrics` and `chat_cowork_unified_metrics.sessions`.

Counts for dates before November 9, 2026, are not restated. If your organization runs Cowork sessions in the cloud, these counts rise on that date with no change in use. As a result, do not compare totals from before and after that date. The count for the most recent available day can also be low until the next day’s data arrives.

For dates before December 14, 2026, the following numbers leave out most connector use in cloud sessions:

* **Distinct connectors:** In user activity, this applies to `distinct_connectors_used_count` in the same two objects. A user can have connector calls and zero distinct connectors on the same day.
* **Connector usage:** In [connector usage](https://platform.claude.com/docs/en/api/beta/organization/analytics/connectors/list), this applies to `distinct_user_count` and `unclassified_call_count` for each connector.

Numbers for dates before December 14, 2026, are not restated. If your organization runs Cowork sessions in the cloud, these numbers can rise on that date with no change in use. `read_call_count` and `write_call_count` can fall, because some calls move to `unclassified_call_count`. Do not compare totals from before and after that date.
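
A reporting script can guard against both cutoffs by checking whether a date range crosses the one that applies to a field. The field names and dates come from this section, and the `is_comparable` helper is hypothetical. The sketch assumes `YYYY-MM-DD` dates.

```bash
# Hypothetical helper: succeed when the range $2 to $3 stays on one side of the
# cutoff for field $1. Assumption: dates are YYYY-MM-DD and $2 is not after $3.
is_comparable() {
  case $1 in
    connectors_used_count)
      cutoff=20261109 ;;
    distinct_connectors_used_count|distinct_user_count|unclassified_call_count|read_call_count|write_call_count)
      cutoff=20261214 ;;
    *)
      return 0 ;;  # this section describes no cutoff for other fields
  esac
  # Remove the dashes so that the dates compare as integers.
  first=$(printf '%s\n' "$2" | sed 's/-//g')
  last=$(printf '%s\n' "$3" | sed 's/-//g')
  [ "$last" -lt "$cutoff" ] || [ "$first" -ge "$cutoff" ]
}

is_comparable connectors_used_count 2026-11-01 2026-11-30 || echo "crosses cutoff"  # crosses cutoff
is_comparable read_call_count 2026-11-01 2026-11-30 && echo "comparable"            # comparable
```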

Some numbers can be low on any date:

* **Restricted organizations:** The numbers in the preceding list can be low if your organization uses [customer-managed encryption keys](https://platform.claude.com/docs/en/manage-claude/cmek). The same applies under some other data-handling restrictions. To check whether one applies to your organization, ask your Anthropic account team.
* **Session counts:** In connector usage, `distinct_session_connector_used_count` can leave out many cloud sessions. This applies to `cowork_metrics` and `chat_cowork_unified_metrics.sessions`.

## Next steps

<CardGroup cols={2}>
  <Card title="Claude Code Analytics API" href="https://platform.claude.com/docs/en/manage-claude/claude-code-analytics-api">
    Track Claude Code sessions, code changes, and tool usage with a Console Admin API key.
  </Card>

  <Card title="Usage and Cost Analytics API" href="https://platform.claude.com/docs/en/manage-claude/usage-cost-analytics-api">
    Track token usage and costs for your organization.
  </Card>

  <Card title="Claude Enterprise Analytics API reference" href="https://platform.claude.com/docs/en/api/beta/organization/analytics">
    Endpoint reference for engagement, adoption, and cost data.
  </Card>

  <Card title="Set up the Compliance API" href="https://platform.claude.com/docs/en/manage-claude/compliance-api-access">
    Audit and compliance data uses its own key types.
  </Card>
</CardGroup>