---
title: Claude Code Analytics API
url: https://platform.claude.com/docs/en/manage-claude/claude-code-analytics-api
description: Programmatically access your organization's Claude Code usage analytics and productivity metrics with the Claude Code Analytics Admin API.
---

<Tip>
  The Admin API isn’t available to organizations on the claude.ai Team plan, and an individual Claude Console account can’t create an Admin API key.
</Tip>

If your company has a Claude Console organization, you can use the Admin API with that organization; see [Admin API keys and tokens](https://platform.claude.com/docs/en/manage-claude/admin-api-keys). If you have an individual Console account, first set up an organization on the [Organization settings](https://platform.claude.com/settings/organization) page (`platform.claude.com/settings/organization`) in the Claude Console.

The Claude Code Analytics Admin API provides programmatic access to daily aggregated usage metrics for Claude Code users, allowing organizations to analyze developer productivity and build custom dashboards. This API provides more detail than the basic [Analytics dashboard](https://platform.claude.com/spending/claude-code) in the Claude Console, without the complexity of the OpenTelemetry integration.

Use this API to monitor, analyze, and optimize your Claude Code adoption:

* **Developer productivity analysis:** Track sessions, lines of code added/removed, commits, and pull requests created using Claude Code
* **Tool usage metrics:** Monitor acceptance and rejection rates for different Claude Code tools (Edit, MultiEdit, Write, NotebookEdit)
* **Cost analysis:** View estimated costs and token usage broken down by Claude model
* **Custom reporting:** Export data to build executive dashboards and reports for management teams
* **Usage justification:** Provide metrics to justify and expand Claude Code adoption internally

<Check>
  **Admin API credentials required.** These endpoints are part of the Admin API.
</Check>

Authenticate with a [Console Admin API key](https://platform.claude.com/docs/en/manage-claude/admin-api-keys) or an access token with the `org:admin` scope. You can also use a personal or service account key scoped to the organization. A personal or service account key has the permissions of its user or service account. Keys scoped to a single workspace, including workspace keys, don’t work. See [Admin API authentication](https://platform.claude.com/docs/en/manage-claude/admin-api#authentication).

<Note>
  The Claude Code Analytics API is available on the Claude API. If you’re using Claude Platform on AWS, view Claude Code usage on the **Usage** page in the Claude Console instead.
</Note>

<Note>
  **Claude Enterprise organizations:** Claude Code activity for claude.ai users is reported by the Claude Enterprise Analytics API, which uses an Analytics API key instead of an Admin API key. See [Analytics APIs](https://platform.claude.com/docs/en/manage-claude/analytics-api) to find which API and key type your organization needs.
</Note>

## Quick start

Get your organization’s Claude Code analytics for a specific day:

```bash cURL
curl "https://api.anthropic.com/v1/organizations/usage_report/claude_code?\
starting_at=2025-09-08&\
limit=20" \
  -H "anthropic-version: 2026-10-21" \
  -H "x-api-key: $ANTHROPIC_ADMIN_KEY"
```

<Tip>
  **Set a User-Agent header for integrations**

  If you’re building an integration, set your User-Agent header to help Anthropic understand usage patterns:

  ```text wrap
  User-Agent: YourApp/1.0.0 (https://example.com)
  ```
</Tip>
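
The following is a minimal Python sketch of the quick start request with a User-Agent header added. The endpoint, query parameters, and headers come from this page. The helper names `build_request` and `fetch` and the 30-second timeout are illustrative assumptions, not part of an official SDK.

```python
import json
import os
import urllib.parse
import urllib.request

ENDPOINT = "https://api.anthropic.com/v1/organizations/usage_report/claude_code"


def build_request(api_key: str, starting_at: str, limit: int = 20) -> urllib.request.Request:
    """Hypothetical helper: build the quick start GET request without sending it."""
    query = urllib.parse.urlencode({"starting_at": starting_at, "limit": limit})
    return urllib.request.Request(
        f"{ENDPOINT}?{query}",
        headers={
            "anthropic-version": "2026-10-21",
            "x-api-key": api_key,
            # Replace the placeholder with your integration's name and URL
            "User-Agent": "YourApp/1.0.0 (https://example.com)",
        },
    )


def fetch(request: urllib.request.Request) -> dict:
    """Hypothetical helper: send the request and decode the JSON body."""
    # The 30-second timeout is an assumed value
    with urllib.request.urlopen(request, timeout=30) as response:
        return json.load(response)


# Call the API only when an admin key is present in the environment
admin_key = os.environ.get("ANTHROPIC_ADMIN_KEY")
if admin_key:
    report = fetch(build_request(admin_key, "2025-09-08"))
    print(f"Received {len(report['data'])} records")
```

Keeping request construction separate from the network call lets you check the URL and headers without contacting the API.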

## Claude Code Analytics API

Track Claude Code usage, productivity metrics, and developer activity across your organization with the `/v1/organizations/usage_report/claude_code` endpoint.

### Key concepts

* **Daily aggregation:** Returns metrics for a single day specified by the `starting_at` parameter
* **Actor-level data:** An actor (a user or API key) can have several records for the specified day, one for each combination of `terminal_type`, `customer_type`, `subscription_type`, and `is_remote` values
* **Productivity metrics:** Track sessions, lines of code, commits, pull requests, and tool usage
* **Token and cost data:** Monitor usage and estimated costs broken down by Claude model
* **Cursor-based pagination:** Handle large datasets with stable pagination using opaque cursors
* **Data freshness:** Responses include only data older than 1 hour, which keeps pagination results consistent

For complete parameter details and response schemas, see the [Claude Code Analytics API reference](https://platform.claude.com/docs/en/api/beta/organization/usage_report/retrieve_claude_code).

### Basic examples

#### Get analytics for a specific day

```bash cURL
curl "https://api.anthropic.com/v1/organizations/usage_report/claude_code?\
starting_at=2025-09-08" \
  -H "anthropic-version: 2026-10-21" \
  -H "x-api-key: $ANTHROPIC_ADMIN_KEY"
```

#### Get analytics with pagination

```bash cURL
# First request
curl "https://api.anthropic.com/v1/organizations/usage_report/claude_code?\
starting_at=2025-09-08&\
limit=20" \
  -H "anthropic-version: 2026-10-21" \
  -H "x-api-key: $ANTHROPIC_ADMIN_KEY"

# Subsequent request: pass the previous response's next_page value as page
curl "https://api.anthropic.com/v1/organizations/usage_report/claude_code?\
starting_at=2025-09-08&\
page=page_MjAyNS0wNS0xNFQwMDowMDowMFo=" \
  -H "anthropic-version: 2026-10-21" \
  -H "x-api-key: $ANTHROPIC_ADMIN_KEY"
```

### Request parameters

| Parameter | Type | Required | Description |
| ----- | ----- | ----- | ----- |
| `starting_at` | string | Yes | UTC date in YYYY-MM-DD format; returns metrics for this single day only |
| `limit` | integer | No | Number of records per page (default: 20, max: 1000) |
| `page` | string | No | Opaque cursor token from previous response’s `next_page` field |
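
As a rough sketch, the parameters in this table can be assembled and checked on the client before you send a request. The function name `build_query` is hypothetical. The API reference documents a default of 20, a minimum of 1, and a maximum of 1000 for `limit`.

```python
from datetime import date
from typing import Optional
from urllib.parse import urlencode


def build_query(day: date, limit: Optional[int] = None, page: Optional[str] = None) -> str:
    """Hypothetical helper: return a URL-encoded query string for one day."""
    # starting_at is the only required parameter
    params = {"starting_at": day.strftime("%Y-%m-%d")}
    if limit is not None:
        # The documented range for limit is 1 to 1000
        if not 1 <= limit <= 1000:
            raise ValueError("limit must be between 1 and 1000")
        params["limit"] = str(limit)
    if page is not None:
        # The cursor is opaque: pass it through without parsing it
        params["page"] = page
    return urlencode(params)


print(build_query(date(2025, 9, 8), limit=100))
# starting_at=2025-09-08&limit=100
```

`urlencode` also percent-encodes reserved characters in the cursor, such as a trailing `=`.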

### Available metrics

Each response record contains the following metrics for one combination of dimension values, so an actor can have several records for the same day. To get an actor’s daily totals, add up all of its records.

#### Dimensions

* **date:** Date in RFC 3339 format (UTC timestamp)
* **actor:** The user or API key that performed the Claude Code actions (either `user_actor` with `email_address` or `api_actor` with `api_key_name`)
* **organization\_id:** Organization UUID
* **customer\_type:** Type of customer account (`api` or `subscription`); records cover only usage authenticated against your Claude Console organization
* **terminal\_type:** Type of terminal or environment where Claude Code was used (for example, `vscode`, `iTerm.app`, `tmux`)
* **subscription\_type:** Subscription type reported with the usage (`enterprise` or `team`), or `null` if there is none
* **is\_remote:** Whether the usage came from remote Claude Code sessions (`true`) or local sessions (`false`)
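
If you store records in your own database, the dimensions can serve as a composite key so that importing the same day twice overwrites rows instead of duplicating them. An actor has one record for each combination of `terminal_type`, `customer_type`, `subscription_type`, and `is_remote` values on a given day. The name `record_key` and the second sample record are hypothetical.

```python
def record_key(record: dict) -> tuple:
    """Hypothetical helper: build a composite key from a record's dimensions."""
    actor = record["actor"]
    if actor["type"] == "user_actor":
        actor_id = actor["email_address"]
    else:
        # An api_actor is identified by api_key_name
        actor_id = actor["api_key_name"]
    return (
        record["date"],
        record["organization_id"],
        actor["type"],
        actor_id,
        record["customer_type"],
        record["terminal_type"],
        record["subscription_type"],
        record["is_remote"],
    )


vscode_record = {
    "date": "2025-09-08T00:00:00Z",
    "actor": {"type": "user_actor", "email_address": "developer@example.com"},
    "organization_id": "dc9f6c26-b22c-4831-8d01-0446bada88f1",
    "customer_type": "api",
    "terminal_type": "vscode",
    "subscription_type": None,
    "is_remote": False,
}
# Hypothetical second record: same actor and day, different terminal
tmux_record = {**vscode_record, "terminal_type": "tmux"}

store = {}
for _ in range(2):  # Import the same day twice
    for record in (vscode_record, tmux_record):
        store[record_key(record)] = record

print(len(store))  # 2
```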

#### Core metrics

* **num\_sessions:** Number of distinct Claude Code sessions this actor initiated for the record’s combination of dimension values
* **lines\_of\_code.added:** Total number of lines of code added across all files by Claude Code
* **lines\_of\_code.removed:** Total number of lines of code removed across all files by Claude Code
* **commits\_by\_claude\_code:** Number of git commits created through Claude Code’s commit functionality
* **pull\_requests\_by\_claude\_code:** Number of pull requests created through Claude Code’s PR functionality
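
Because one actor can appear in several records, per-actor daily totals require summing these metrics. The following sketch shows one way to do that. The names `daily_totals` and `make_record` are hypothetical, and the second record’s values are made up for illustration.

```python
from collections import Counter, defaultdict


def daily_totals(records: list) -> dict:
    """Hypothetical helper: sum core metrics across each actor's records."""
    totals = defaultdict(Counter)
    for record in records:
        actor = record["actor"]
        # Include the actor type so an email and a key name never collide
        key = (actor["type"], actor.get("email_address") or actor["api_key_name"])
        core = record["core_metrics"]
        # Counter.update adds these values to the running totals
        totals[key].update({
            "num_sessions": core["num_sessions"],
            "lines_added": core["lines_of_code"]["added"],
            "lines_removed": core["lines_of_code"]["removed"],
            "commits": core["commits_by_claude_code"],
            "pull_requests": core["pull_requests_by_claude_code"],
        })
    return {key: dict(counts) for key, counts in totals.items()}


def make_record(sessions, added, removed, commits, pull_requests):
    """Hypothetical helper: build a trimmed sample record for one user."""
    return {
        "actor": {"type": "user_actor", "email_address": "developer@example.com"},
        "core_metrics": {
            "num_sessions": sessions,
            "lines_of_code": {"added": added, "removed": removed},
            "commits_by_claude_code": commits,
            "pull_requests_by_claude_code": pull_requests,
        },
    }


# Two records for the same user; the second has made-up values
records = [make_record(5, 1543, 892, 12, 2), make_record(2, 100, 40, 1, 0)]
totals = daily_totals(records)
print(totals[("user_actor", "developer@example.com")]["num_sessions"])  # 7
```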

#### Tool action metrics

Counts of accepted and rejected tool proposals, broken down by tool type:

* **edit\_tool.accepted/rejected:** Number of Edit tool proposals that the user accepted/rejected
* **multi\_edit\_tool.accepted/rejected:** Number of MultiEdit tool proposals that the user accepted/rejected
* **write\_tool.accepted/rejected:** Number of Write tool proposals that the user accepted/rejected
* **notebook\_edit\_tool.accepted/rejected:** Number of NotebookEdit tool proposals that the user accepted/rejected

#### Model breakdown

For each Claude model used:

* **model:** Claude model identifier (for example, `claude-opus-5`)
* **tokens.input/output:** Input and output token counts for this model
* **tokens.cache\_read/cache\_creation:** Cache read and cache creation token counts for this model
* **estimated\_cost.amount:** Estimated cost for this model in US cents (for example, `113` is 1.13 USD)
* **estimated\_cost.currency:** Currency code for the cost amount (always `USD`)
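
Since amounts are reported in cents, a cost report needs to sum them per model and then convert to dollars. This is a minimal sketch; the name `cost_by_model` is hypothetical, and the second amount is a made-up value.

```python
from collections import defaultdict
from decimal import Decimal


def cost_by_model(records: list) -> dict:
    """Hypothetical helper: total the estimated cost per model, in USD."""
    cents = defaultdict(Decimal)
    for record in records:
        for entry in record["model_breakdown"]:
            # Going through str avoids binary floating-point artifacts
            cents[entry["model"]] += Decimal(str(entry["estimated_cost"]["amount"]))
    # Convert cents to dollars once, after summing
    return {model: total / 100 for model, total in cents.items()}


# Trimmed sample records; the amount 87 is made up for illustration
records = [
    {"model_breakdown": [
        {"model": "claude-opus-5-6", "estimated_cost": {"currency": "USD", "amount": amount}}
    ]}
    for amount in (113, 87)
]

for model, dollars in cost_by_model(records).items():
    print(f"{model}: {dollars:.2f} USD")
# claude-opus-5-6: 2.00 USD
```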

### Response structure

The API returns data in the following format:

```json
{
  "data": [
    {
      "date": "2025-09-08T00:00:00Z",
      "actor": {
        "type": "user_actor",
        "email_address": "developer@example.com"
      },
      "organization_id": "dc9f6c26-b22c-4831-8d01-0446bada88f1",
      "customer_type": "api",
      "terminal_type": "vscode",
      "subscription_type": null,
      "is_remote": false,
      "core_metrics": {
        "num_sessions": 5,
        "lines_of_code": {
          "added": 1543,
          "removed": 892
        },
        "commits_by_claude_code": 12,
        "pull_requests_by_claude_code": 2
      },
      "tool_actions": {
        "edit_tool": {
          "accepted": 45,
          "rejected": 5
        },
        "multi_edit_tool": {
          "accepted": 12,
          "rejected": 2
        },
        "write_tool": {
          "accepted": 8,
          "rejected": 1
        },
        "notebook_edit_tool": {
          "accepted": 3,
          "rejected": 0
        }
      },
      "model_breakdown": [
        {
          "model": "claude-opus-5-6",
          "tokens": {
            "input": 100000,
            "output": 35000,
            "cache_read": 10000,
            "cache_creation": 5000
          },
          "estimated_cost": {
            "currency": "USD",
            "amount": 113
          }
        }
      ]
    }
  ],
  "has_more": false,
  "next_page": null
}
```
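
Spreadsheet and dashboard tools usually expect flat rows rather than nested JSON. The following sketch flattens each record into dot-separated columns and collapses `model_breakdown` into a single cost total. The names `flatten`, `to_csv`, and the `estimated_cost_cents` column are hypothetical choices, not part of the API.

```python
import csv
import io


def flatten(mapping: dict, prefix: str = "") -> dict:
    """Hypothetical helper: turn nested dicts into dot-separated keys."""
    flat = {}
    for key, value in mapping.items():
        name = f"{prefix}{key}"
        if isinstance(value, dict):
            flat.update(flatten(value, f"{name}."))
        else:
            flat[name] = value
    return flat


def to_csv(records: list) -> str:
    """Hypothetical helper: write one CSV row per record."""
    rows = []
    for record in records:
        row = flatten({k: v for k, v in record.items() if k != "model_breakdown"})
        # Hypothetical column: sum the per-model costs into one value in cents
        row["estimated_cost_cents"] = sum(
            entry["estimated_cost"]["amount"] for entry in record["model_breakdown"]
        )
        rows.append(row)
    # Use the union of columns, because actor fields differ by actor type
    columns = sorted({column for row in rows for column in row})
    buffer = io.StringIO()
    writer = csv.DictWriter(buffer, fieldnames=columns)
    writer.writeheader()
    writer.writerows(rows)
    return buffer.getvalue()


# A trimmed version of the sample record
sample = {
    "date": "2025-09-08T00:00:00Z",
    "actor": {"type": "user_actor", "email_address": "developer@example.com"},
    "core_metrics": {"num_sessions": 5, "lines_of_code": {"added": 1543, "removed": 892}},
    "model_breakdown": [
        {"model": "claude-opus-5-6", "estimated_cost": {"currency": "USD", "amount": 113}}
    ],
}
print(to_csv([sample]))
```

If you need per-model token counts, write `model_breakdown` to a second table with one row per record and model instead.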

## Pagination

The API supports cursor-based pagination for organizations with large numbers of users:

1. Make your initial request, optionally setting `limit`.
2. If `has_more` is `true` in the response, pass the `next_page` value as the `page` parameter in your next request.
3. Repeat until `has_more` is `false`.

The cursor encodes the position of the last record, so pagination stays stable even as new data arrives. Each pagination session keeps a consistent data boundary, so you don’t miss or duplicate records.
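
These steps can be sketched as a generator that yields every record for one day. The names `iter_records` and `fetch_page` are hypothetical; `fetch_page` stands in for whatever function sends the HTTP request and returns the decoded JSON. The canned responses are made up.

```python
from typing import Callable, Iterator


def iter_records(
    fetch_page: Callable[[dict], dict], starting_at: str, limit: int = 1000
) -> Iterator[dict]:
    """Hypothetical helper: yield records from every page for one day."""
    params = {"starting_at": starting_at, "limit": limit}
    while True:
        response = fetch_page(params)
        yield from response["data"]
        if not response["has_more"]:
            return
        # Subsequent request: send starting_at with the cursor from next_page
        params = {"starting_at": starting_at, "page": response["next_page"]}


# Made-up responses keyed by cursor, standing in for real HTTP calls
canned = {
    None: {"data": [{"terminal_type": "vscode"}], "has_more": True, "next_page": "cursor_2"},
    "cursor_2": {"data": [{"terminal_type": "tmux"}], "has_more": False, "next_page": None},
}

records = list(iter_records(lambda params: canned[params.get("page")], "2025-09-08"))
print(len(records))  # 2
```

A generator lets you process records as pages arrive instead of holding the full day in memory.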

## Common use cases

* **Executive dashboards:** Create high-level reports showing Claude Code impact on development velocity
* **AI tool comparison:** Export metrics to compare Claude Code with other AI coding tools such as Copilot and Cursor
* **Developer productivity analysis:** Track individual and team productivity metrics over time
* **Cost tracking and allocation:** Monitor spending patterns and allocate costs by team or project
* **Adoption monitoring:** Identify which teams and users are getting the most value from Claude Code
* **ROI justification:** Provide concrete metrics to justify and expand Claude Code adoption internally
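
The documented dimensions identify actors rather than your internal teams, so allocating costs by team means joining records with a mapping you maintain. This sketch assumes such a mapping exists; `TEAM_BY_ACTOR`, `cost_by_team`, the team names, the API key name, and the second amount are all hypothetical.

```python
from collections import Counter

# Hypothetical mapping from your own directory, not returned by the API
TEAM_BY_ACTOR = {"developer@example.com": "platform"}


def cost_by_team(records: list, teams: dict) -> dict:
    """Hypothetical helper: total the estimated cost per team, in cents."""
    cents = Counter()
    for record in records:
        actor = record["actor"]
        actor_id = actor.get("email_address") or actor["api_key_name"]
        # Keep unmapped actors visible so the team totals still add up
        team = teams.get(actor_id, "unassigned")
        cents[team] += sum(
            entry["estimated_cost"]["amount"] for entry in record["model_breakdown"]
        )
    return dict(cents)


# Trimmed sample records; the API key name and its amount are made up
records = [
    {
        "actor": {"type": "user_actor", "email_address": "developer@example.com"},
        "model_breakdown": [{"estimated_cost": {"currency": "USD", "amount": 113}}],
    },
    {
        "actor": {"type": "api_actor", "api_key_name": "ci-key"},
        "model_breakdown": [{"estimated_cost": {"currency": "USD", "amount": 50}}],
    },
]
print(cost_by_team(records, TEAM_BY_ACTOR))
# {'platform': 113, 'unassigned': 50}
```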

## Frequently asked questions

### How fresh is the analytics data?

Claude Code analytics data typically appears within 1 hour after the activity completes. To keep pagination results consistent, responses include only data older than 1 hour.
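
For a scheduled export, this delay means a UTC day is unlikely to be complete until about 01:00 UTC the next day. The following sketch picks the most recent day that has cleared the delay. The name `latest_complete_day` is hypothetical, and treating 1 hour as sufficient is an assumption; pass a larger `delay` for a wider margin.

```python
from datetime import date, datetime, timedelta, timezone


def latest_complete_day(now: datetime, delay: timedelta = timedelta(hours=1)) -> date:
    """Hypothetical helper: return the last UTC day that ended at least `delay` ago."""
    # Assumption: all data for a day is available once `delay` has passed
    cutoff = now.astimezone(timezone.utc) - delay
    # The day containing the cutoff is still partial, so step back one day
    return cutoff.date() - timedelta(days=1)


print(latest_complete_day(datetime(2025, 9, 9, 0, 30, tzinfo=timezone.utc)))  # 2025-09-07
print(latest_complete_day(datetime(2025, 9, 9, 1, 0, tzinfo=timezone.utc)))  # 2025-09-08
```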

### Can this API return real-time metrics?

No, this API provides daily aggregated metrics only. For real-time monitoring, consider using the [OpenTelemetry integration](https://code.claude.com/docs/en/monitoring-usage).

### How are users identified in the data?

Users are identified through the `actor` field in two ways:

* **`user_actor`:** Contains `email_address` for users who authenticate through OAuth (most common)
* **`api_actor`:** Contains `api_key_name` for users who authenticate with an API key

The `customer_type` field is either `api` or `subscription`. Every record, whichever value it has, describes usage authenticated against your Claude Console organization.

### Does this API include usage from Claude subscription plans?

No. When someone signs in to Claude Code with a Claude subscription plan, such as Pro, Max, Team, or Enterprise, their usage is attributed to their claude.ai organization, and this API doesn’t return it.

To track that usage, use one of these options:

* **Claude Enterprise Analytics API:** Reports Claude Code activity for Claude Enterprise organizations and isn’t available on other plans. See [Analytics APIs](https://platform.claude.com/docs/en/manage-claude/analytics-api).
* **Analytics dashboard in claude.ai:** Available on Team and Enterprise plans. See [Track team usage with analytics](https://code.claude.com/docs/en/analytics).
* **OpenTelemetry export:** Works on any plan. See [Monitoring usage with OpenTelemetry](https://code.claude.com/docs/en/monitoring-usage).

### What’s the data retention period?

Historical Claude Code analytics data is retained and accessible through the API. There is no specified deletion period for this data.

### Which Claude Code deployments are supported?

This API only tracks Claude Code usage on the Claude API.

### What does it cost to use this API?

Calls to the Claude Code Analytics API are free.

### How do you calculate tool acceptance rates?

For each tool type, the acceptance rate is `accepted / (accepted + rejected)`. For example, if the Edit tool shows 45 accepted and 5 rejected, the acceptance rate is 45 / 50, or 90 percent. The rate is undefined when both counts are 0.
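
A minimal sketch of this formula applied across several records follows. The name `acceptance_rates` is hypothetical, returning `None` for unused tools is an assumed convention, and all counts other than the 45 and 5 are made up.

```python
from collections import Counter


def acceptance_rates(records: list) -> dict:
    """Hypothetical helper: compute accepted / (accepted + rejected) per tool."""
    accepted, total = Counter(), Counter()
    for record in records:
        for tool, counts in record["tool_actions"].items():
            # Pool the raw counts first, then divide once per tool
            accepted[tool] += counts["accepted"]
            total[tool] += counts["accepted"] + counts["rejected"]
    # Assumed convention: None marks a tool with no proposals
    return {tool: accepted[tool] / n if n else None for tool, n in total.items()}


# Trimmed sample record; the write_tool counts are made up
records = [{
    "tool_actions": {
        "edit_tool": {"accepted": 45, "rejected": 5},
        "write_tool": {"accepted": 0, "rejected": 0},
    }
}]
print(acceptance_rates(records))
# {'edit_tool': 0.9, 'write_tool': None}
```

Pooling counts before dividing weights each proposal equally. Averaging per-record rates would instead give a record with 1 proposal the same weight as a record with 50.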

### What time zone is used for the date parameter?

All dates are in UTC. The `starting_at` parameter uses YYYY-MM-DD format and selects the day that begins at midnight UTC on that date.
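
A period defined in local time can span more than one UTC day, and each request returns a single day. This sketch lists the `starting_at` values that overlap a local time range. The name `utc_days` and the UTC-7 offset are illustrative assumptions.

```python
from datetime import datetime, timedelta, timezone


def utc_days(start: datetime, end: datetime) -> list:
    """Hypothetical helper: list the UTC dates from start to end, inclusive."""
    if start.tzinfo is None or end.tzinfo is None:
        raise ValueError("start and end must be time zone aware")
    first = start.astimezone(timezone.utc).date()
    last = end.astimezone(timezone.utc).date()
    # One starting_at value, and therefore one request series, per UTC day
    return [
        (first + timedelta(days=offset)).isoformat()
        for offset in range((last - first).days + 1)
    ]


# Hypothetical workday from 09:00 to 18:00 at UTC-7
local = timezone(timedelta(hours=-7))
days = utc_days(datetime(2025, 9, 8, 9, tzinfo=local), datetime(2025, 9, 8, 18, tzinfo=local))
print(days)  # ['2025-09-08', '2025-09-09']
```

Because metrics are aggregated per UTC day, the returned days can include activity from outside the local range.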

## See also

The Claude Code Analytics API helps you understand and optimize your team’s development workflow. Learn more about related features:

* [Admin API](https://platform.claude.com/docs/en/manage-claude/admin-api)
* [Admin API reference](https://platform.claude.com/docs/en/api/beta/organization)
* [Claude Code Analytics dashboard](https://platform.claude.com/spending/claude-code) in the Claude Console
* [Usage and Cost Analytics API](https://platform.claude.com/docs/en/manage-claude/usage-cost-analytics-api) - Track token usage and cost across your organization
* [Compliance API](https://platform.claude.com/docs/en/manage-claude/compliance-api) - Retrieve audit and activity data
* [Identity and access management](https://code.claude.com/docs/en/iam)
* [Monitoring usage with OpenTelemetry](https://code.claude.com/docs/en/monitoring-usage) for custom metrics and alerting