---
title: Rate Limits API
url: https://platform.claude.com/docs/en/manage-claude/rate-limits-api
description: Programmatically read your organization's API rate limits and set workspace rate limits with the Rate Limits API.
---

<Tip>
  The Admin API isn’t available to organizations on the claude.ai Team plan, and an individual Claude Console account can’t create an Admin API key.
</Tip>

If your company has a Claude Console organization, you can use the Admin API with that organization; see the [Admin API keys and tokens](https://platform.claude.com/docs/en/manage-claude/admin-api-keys) page. An individual Console account must first set up an organization on the [Organization settings](https://platform.claude.com/settings/organization) page in the Claude Console.

The Rate Limits API provides programmatic access to the rate limits configured for your organization and its workspaces. This is the same information shown on the [Rate limits page in the Claude Console](https://platform.claude.com/spending/rate-limits). You can also use it to set and clear a workspace’s rate limits.

Use this API to:

* **Keep gateways and proxies in sync:** Read your current limits at startup and on a schedule instead of hardcoding values that drift when Anthropic adjusts them.
* **Review headroom:** Compare past usage from the [Usage and Cost Analytics API](https://platform.claude.com/docs/en/manage-claude/usage-cost-analytics-api) against your configured limits.
* **Audit workspace configuration:** Verify that workspace overrides match what your provisioning automation expects.
* **Manage workspace limits from code:** Set and clear each workspace’s limits from your provisioning automation instead of editing them in the Console.
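
For the gateway case, a minimal sketch of “read at startup and on a schedule” might look like the following. The `RateLimitCache` class, its `fetch` callback, and the one-hour interval are hypothetical and not part of any SDK. The sketch assumes `fetch` returns the list of rate limit entries.

```python
import logging
import time
from typing import Any, Callable

logger = logging.getLogger(__name__)


class RateLimitCache:
    """Hypothetical helper that keeps a local copy of the rate limit entries."""

    def __init__(
        self,
        fetch: Callable[[], list[Any]],
        refresh_seconds: float = 3600.0,  # Assumed interval; tune for your gateway.
        clock: Callable[[], float] = time.monotonic,
    ) -> None:
        self._fetch = fetch
        self._refresh_seconds = refresh_seconds
        self._clock = clock
        # Read once at startup. A failure here propagates to the caller.
        self._entries = fetch()
        self._fetched_at = clock()

    def entries(self) -> list[Any]:
        """Return cached entries, refetching them once the interval has passed."""
        if self._clock() - self._fetched_at >= self._refresh_seconds:
            try:
                self._entries = self._fetch()
            except Exception:
                # Keep serving the last known limits if a refresh fails.
                logger.exception("Rate limit refresh failed")
            # Wait a full interval before the next attempt, even after a failure.
            self._fetched_at = self._clock()
        return self._entries
```

With the Python SDK, `fetch` could be `lambda: list(client.organization.rate_limits.list())`. Keeping the last known values after a failed refresh is one design choice; a stricter gateway might prefer to raise.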

<Check>
  **Admin API credentials required.** These endpoints are part of the Admin API.
</Check>

Authenticate with a [Console Admin API key](https://platform.claude.com/docs/en/manage-claude/admin-api-keys) or an access token with the `org:admin` scope. You can also use a personal or service account key scoped to the organization. A personal or service account key has the permissions of its user or service account. Keys scoped to a single workspace, including workspace keys, don’t work. See [Admin API authentication](https://platform.claude.com/docs/en/manage-claude/admin-api#authentication).

The SDK’s default client and the CLI read the Admin API key from the `ANTHROPIC_API_KEY` environment variable. The SDK exposes the organization and workspace endpoints as follows:

* **Python, Ruby:** `client.organization.rate_limits` and `client.organization.workspaces.rate_limits`
* **TypeScript:** `client.organization.rateLimits` and `client.organization.workspaces.rateLimits`
* **C#, Go:** `client.Organization.RateLimits` and `client.Organization.Workspaces.RateLimits`
* **Java:** `client.organization().rateLimits()` and `client.organization().workspaces().rateLimits()`
* **PHP:** `$client->organization->rateLimits` and `$client->organization->workspaces->rateLimits`
* **Rust:** `client.organization().rate_limits()` and `client.organization().workspaces().rate_limits()`

The comments in each list example say whether it fetches more pages or reads only the first.

## Quick start

List the rate limits configured for your organization:

<CodeGroup>
  ```bash cURL
  # Returns one page, which holds every entry when `limit` is omitted.
  curl "https://api.anthropic.com/v1/organizations/rate_limits" \
    -H "x-api-key: $ANTHROPIC_API_KEY" \
    -H "anthropic-version: 2026-10-21"
  ```

  ```bash CLI
  # Automatically fetches more pages as needed.
  ant organization:rate-limits list
  ```

  ```python Python
  import anthropic

  client = anthropic.Anthropic()

  rate_limits = client.organization.rate_limits.list()

  # Automatically fetches more pages as needed.
  for entry in rate_limits:
      models = f" ({', '.join(entry.models)})" if entry.models else ""
      print(f"{entry.group.type}{models}")
      for limit in entry.limits:
          print(f"  {limit.type}: {limit.value}")
  ```

  ```typescript TypeScript
  import Anthropic from "@anthropic-ai/sdk";

  const client = new Anthropic();

  const rateLimits = await client.organization.rateLimits.list();

  // Automatically fetches more pages as needed.
  for await (const entry of rateLimits) {
    const models = entry.models ? ` (${entry.models.join(", ")})` : "";
    console.log(`${entry.group.type}${models}`);
    for (const limit of entry.limits) {
      console.log(`  ${limit.type}: ${limit.value}`);
    }
  }
  ```

  ```csharp C#
  using Anthropic;

  AnthropicClient client = new();

  var rateLimits = await client.Organization.RateLimits.List();

  // Automatically fetches more pages as needed.
  await foreach (var entry in rateLimits.Paginate())
  {
      var models = entry.Models is null ? "" : $" ({string.Join(", ", entry.Models)})";
      Console.WriteLine($"{entry.Group.Type.Raw()}{models}");
      foreach (var limit in entry.Limits)
      {
          Console.WriteLine($"  {limit.Type}: {limit.Value}");
      }
  }
  ```

  ```go Go
  package main

  import (
  	"context"
  	"fmt"
  	"log"
  	"strings"

  	"github.com/anthropics/anthropic-sdk-go/v2"
  )

  func main() {
  	client := anthropic.NewClient()

  	rateLimits := client.Organization.RateLimits.ListAutoPaging(context.Background(), anthropic.OrganizationRateLimitListParams{})

  	// Automatically fetches more pages as needed.
  	for rateLimits.Next() {
  		entry := rateLimits.Current()
  		models := ""
  		if len(entry.Models) > 0 {
  			models = fmt.Sprintf(" (%s)", strings.Join(entry.Models, ", "))
  		}
  		fmt.Printf("%s%s\n", entry.Group.Type, models)
  		for _, limit := range entry.Limits {
  			fmt.Printf("  %s: %d\n", limit.Type, limit.Value)
  		}
  	}
  	if err := rateLimits.Err(); err != nil {
  		log.Fatal(err)
  	}
  }
  ```

  ```java Java
  import com.anthropic.client.AnthropicClient;
  import com.anthropic.client.okhttp.AnthropicOkHttpClient;

  void main() {
      AnthropicClient client = AnthropicOkHttpClient.fromEnv();

      var rateLimits = client.organization().rateLimits().list();

      // Automatically fetches more pages as needed.
      for (var entry : rateLimits.autoPager()) {
          var models = entry.models()
              .map(modelIds -> " (" + String.join(", ", modelIds) + ")")
              .orElse("");
          IO.println(entry.group().type().asString() + models);
          for (var limit : entry.limits()) {
              IO.println("  " + limit.type() + ": " + limit.value());
          }
      }
  }
  ```

  ```php PHP
  use Anthropic\Client;

  $client = new Client();

  $rateLimits = $client->organization->rateLimits->list();

  // Reads only the first page, which holds every entry when `limit` is omitted.
  foreach ($rateLimits->data as $entry) {
      $models = $entry->models ? ' (' . implode(', ', $entry->models) . ')' : '';
      echo "{$entry->group->type}{$models}\n";
      foreach ($entry->limits as $limit) {
          echo "  {$limit->type}: {$limit->value}\n";
      }
  }
  ```

  ```ruby Ruby
  require "anthropic"

  client = Anthropic::Client.new

  rate_limits = client.organization.rate_limits.list

  # Reads only the first page, which holds every entry when `limit` is omitted.
  rate_limits.data.each do |entry|
    models = entry.models ? " (#{entry.models.join(", ")})" : ""
    puts "#{entry.group.type}#{models}"
    entry.limits.each do |limit|
      puts "  #{limit.type}: #{limit.value}"
    end
  end
  ```

  ```rust Rust
  // cargo add anthropic --features admin
  let client = Client::from_env()?;

  let params = RateLimitListParams::new();
  let mut rate_limits = client
      .organization()
      .rate_limits()
      .list(params)
      .auto_pager();

  // Automatically fetches more pages as needed.
  while let Some(entry) = rate_limits.try_next().await? {
      let group = entry.group.kind();
      match entry.models {
          Some(models) => println!("{group} ({})", models.join(", ")),
          None => println!("{group}"),
      }
      for limit in entry.limits {
          println!("  {}: {}", limit.limit_type, limit.value);
      }
  }
  ```
</CodeGroup>

On [Claude Models on Google Cloud (Anthropic managed)](https://platform.claude.com/docs/en/build-with-claude/claude-models-on-google-cloud/anthropic-managed), you can call the endpoints that read limits. Use the platform’s base URL and credentials instead of `https://api.anthropic.com` and an Admin API key. See the Admin API page’s [Cloud platforms](https://platform.claude.com/docs/en/manage-claude/admin-api#cloud-platforms) section.

## Organization rate limits

The `/v1/organizations/rate_limits` endpoint returns the rate limits applied at the organization level for the Messages API and its supporting resources. Limits for other products, such as [Claude Managed Agents](https://platform.claude.com/docs/en/managed-agents/overview), are not included.

### Key concepts

* **Rate limit groups:** Each entry in the response represents one rate limit group. Model rate limits are grouped so that several model versions share a single set of limits. The other groups cover the Message Batches API and the web search tool.
* **`group` object:** Present on every entry, it identifies the rate limit group the entry applies to. It always has `type`, which is one of the `group_type` values, and `id`, an opaque identifier with the `rlg_` prefix. On `model_group` entries it also has `display_name`, Anthropic’s current label for the group, such as `Claude Sonnet 4.x`. The label is for display only and might change. Other group types have no `display_name`.
* **The `id` inside `group`:** A group has the same `id` in every organization and on every workspace override, and it never changes. Use it to match entries across organizations or against your own catalog. The entry’s own `id` differs for each organization, and `models` changes when Anthropic moves a model between groups. Neither is a stable key for the group.
* **`group_type`:** The query parameter that restricts the list to one group type. See [Filtering by group type](https://platform.claude.com/docs/en/manage-claude/rate-limits-api#filtering-by-group-type) for the values.
* **`models` list:** For `model_group` entries, the `models` field lists every model ID and alias that counts against that group’s limits. Use this list to look up which group any model string falls under. For other group types, `models` is `null`.
* **`limits` list:** Each group carries a list of `{type, value}` pairs. The `type` field identifies the limiter (such as `requests_per_minute`, `input_tokens_per_minute`, or `output_tokens_per_minute`) and `value` is the configured limit. See [Rate limits](https://platform.claude.com/docs/en/api/rate-limits) for how each limiter is measured and enforced.
* **`source` on workspace limits:** On the workspace endpoint, every limit value also carries `source`, which says where `value` comes from: `{"type": "workspace"}` for an override stored on the workspace, or `{"type": "organization"}` for a value inherited from the organization. By default, the workspace endpoint returns overrides only, so `source.type` is `workspace` on every value. Inherited values appear when you pass `include_inherited=true`. See [Workspace rate limits](https://platform.claude.com/docs/en/manage-claude/rate-limits-api#workspace-rate-limits).
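
These concepts can be combined into two lookup tables: one keyed on the stable `group.id`, and one that maps each model string to its group. This is a minimal sketch that assumes the entries are the parsed `data` array as plain dictionaries. The `index_rate_limits` helper is hypothetical, and the sample entries are abbreviated from the example response on this page.

```python
def index_rate_limits(entries):
    """Hypothetical helper: index entries by group ID and by model string."""
    limits_by_group = {}
    group_by_model = {}
    for entry in entries:
        # group.id is the stable key; the entry's own id differs per organization.
        group_id = entry["group"]["id"]
        limits_by_group[group_id] = {
            limit["type"]: limit["value"] for limit in entry["limits"]
        }
        # models is null (None) for groups that aren't model groups.
        for model in entry["models"] or []:
            group_by_model[model] = group_id
    return limits_by_group, group_by_model


entries = [
    {
        "group": {"type": "model_group", "id": "rlg_01Hq7YkP3mZ9dTwRx4cVbN2s"},
        "models": ["claude-opus-5-5", "claude-opus-5-6"],
        "limits": [{"type": "requests_per_minute", "value": 4000}],
    },
    {
        "group": {"type": "batch", "id": "rlg_01Wn3pBz6kCg9vHtQ7mLxD5a"},
        "models": None,
        "limits": [{"type": "enqueued_batch_requests", "value": 500000}],
    },
]

limits_by_group, group_by_model = index_rate_limits(entries)
print(limits_by_group[group_by_model["claude-opus-5-6"]])
# {'requests_per_minute': 4000}
```

Because `models` can change when a model moves between groups, rebuild `group_by_model` on each fetch and persist only data keyed on `group.id`.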

For complete parameter details and response schemas, see the [Organization Rate Limits API reference](https://platform.claude.com/docs/en/api/organization/rate_limits/list).

### List all organization rate limits

<CodeGroup>
  ```bash cURL
  # Returns one page, which holds every entry when `limit` is omitted.
  curl "https://api.anthropic.com/v1/organizations/rate_limits" \
    -H "x-api-key: $ANTHROPIC_API_KEY" \
    -H "anthropic-version: 2026-10-21"
  ```

  ```bash CLI
  # Automatically fetches more pages as needed.
  ant organization:rate-limits list
  ```

  ```python Python
  import anthropic

  client = anthropic.Anthropic()

  rate_limits = client.organization.rate_limits.list()

  # Automatically fetches more pages as needed.
  for entry in rate_limits:
      models = f" ({', '.join(entry.models)})" if entry.models else ""
      print(f"{entry.group.type}{models}")
      for limit in entry.limits:
          print(f"  {limit.type}: {limit.value}")
  ```

  ```typescript TypeScript
  import Anthropic from "@anthropic-ai/sdk";

  const client = new Anthropic();

  const rateLimits = await client.organization.rateLimits.list();

  // Automatically fetches more pages as needed.
  for await (const entry of rateLimits) {
    const models = entry.models ? ` (${entry.models.join(", ")})` : "";
    console.log(`${entry.group.type}${models}`);
    for (const limit of entry.limits) {
      console.log(`  ${limit.type}: ${limit.value}`);
    }
  }
  ```

  ```csharp C#
  using Anthropic;

  AnthropicClient client = new();

  var rateLimits = await client.Organization.RateLimits.List();

  // Automatically fetches more pages as needed.
  await foreach (var entry in rateLimits.Paginate())
  {
      var models = entry.Models is null ? "" : $" ({string.Join(", ", entry.Models)})";
      Console.WriteLine($"{entry.Group.Type.Raw()}{models}");
      foreach (var limit in entry.Limits)
      {
          Console.WriteLine($"  {limit.Type}: {limit.Value}");
      }
  }
  ```

  ```go Go
  package main

  import (
  	"context"
  	"fmt"
  	"log"
  	"strings"

  	"github.com/anthropics/anthropic-sdk-go/v2"
  )

  func main() {
  	client := anthropic.NewClient()

  	rateLimits := client.Organization.RateLimits.ListAutoPaging(context.Background(), anthropic.OrganizationRateLimitListParams{})

  	// Automatically fetches more pages as needed.
  	for rateLimits.Next() {
  		entry := rateLimits.Current()
  		models := ""
  		if len(entry.Models) > 0 {
  			models = fmt.Sprintf(" (%s)", strings.Join(entry.Models, ", "))
  		}
  		fmt.Printf("%s%s\n", entry.Group.Type, models)
  		for _, limit := range entry.Limits {
  			fmt.Printf("  %s: %d\n", limit.Type, limit.Value)
  		}
  	}
  	if err := rateLimits.Err(); err != nil {
  		log.Fatal(err)
  	}
  }
  ```

  ```java Java
  import com.anthropic.client.AnthropicClient;
  import com.anthropic.client.okhttp.AnthropicOkHttpClient;

  void main() {
      AnthropicClient client = AnthropicOkHttpClient.fromEnv();

      var rateLimits = client.organization().rateLimits().list();

      // Automatically fetches more pages as needed.
      for (var entry : rateLimits.autoPager()) {
          var models = entry.models()
              .map(modelIds -> " (" + String.join(", ", modelIds) + ")")
              .orElse("");
          IO.println(entry.group().type().asString() + models);
          for (var limit : entry.limits()) {
              IO.println("  " + limit.type() + ": " + limit.value());
          }
      }
  }
  ```

  ```php PHP
  use Anthropic\Client;

  $client = new Client();

  $rateLimits = $client->organization->rateLimits->list();

  // Reads only the first page, which holds every entry when `limit` is omitted.
  foreach ($rateLimits->data as $entry) {
      $models = $entry->models ? ' (' . implode(', ', $entry->models) . ')' : '';
      echo "{$entry->group->type}{$models}\n";
      foreach ($entry->limits as $limit) {
          echo "  {$limit->type}: {$limit->value}\n";
      }
  }
  ```

  ```ruby Ruby
  require "anthropic"

  client = Anthropic::Client.new

  rate_limits = client.organization.rate_limits.list

  # Reads only the first page, which holds every entry when `limit` is omitted.
  rate_limits.data.each do |entry|
    models = entry.models ? " (#{entry.models.join(", ")})" : ""
    puts "#{entry.group.type}#{models}"
    entry.limits.each do |limit|
      puts "  #{limit.type}: #{limit.value}"
    end
  end
  ```

  ```rust Rust
  let client = Client::from_env()?;

  let params = RateLimitListParams::new();
  let mut rate_limits = client
      .organization()
      .rate_limits()
      .list(params)
      .auto_pager();

  // Automatically fetches more pages as needed.
  while let Some(entry) = rate_limits.try_next().await? {
      let group = entry.group.kind();
      match entry.models {
          Some(models) => println!("{group} ({})", models.join(", ")),
          None => println!("{group}"),
      }
      for limit in entry.limits {
          println!("  {}: {}", limit.limit_type, limit.value);
      }
  }
  ```
</CodeGroup>

An entry can cover models that its `display_name` doesn’t name. In this response, the first entry is labeled `Claude Opus 5.5`, but Claude Opus 5.5 and Claude Opus 5.6 share its limits:

```json
{
  "data": [
    {
      "id": "rlt_01NwFawrTvAijwqn8AjKVBPS",
      "type": "rate_limit",
      "group": {
        "type": "model_group",
        "id": "rlg_01Hq7YkP3mZ9dTwRx4cVbN2s",
        "display_name": "Claude Opus 5.5"
      },
      "models": ["claude-opus-5-5", "claude-opus-5-6"],
      "limits": [
        { "type": "requests_per_minute", "value": 4000 },
        { "type": "input_tokens_per_minute", "value": 10000000 },
        { "type": "output_tokens_per_minute", "value": 800000 }
      ]
    },
    {
      "id": "rlt_016qriyigbdebqkzhMujdHkX",
      "type": "rate_limit",
      "group": {
        "type": "model_group",
        "id": "rlg_01Kd5wMv8nSq2LcXy6tRfJ4b",
        "display_name": "Claude Opus 4.x"
      },
      "models": [
        "claude-opus-4-5",
        "claude-opus-4-5-20251101",
        "claude-opus-4-6",
        "claude-opus-4-7",
        "claude-opus-4-8"
      ],
      "limits": [
        { "type": "requests_per_minute", "value": 4000 },
        { "type": "input_tokens_per_minute", "value": 10000000 },
        { "type": "output_tokens_per_minute", "value": 800000 }
      ]
    },
    {
      "id": "rlt_01EyY8kq14eviKJPgepbgBH4",
      "type": "rate_limit",
      "group": { "type": "batch", "id": "rlg_01Wn3pBz6kCg9vHtQ7mLxD5a" },
      "models": null,
      "limits": [{ "type": "enqueued_batch_requests", "value": 500000 }]
    }
  ],
  "next_page": null
}
```
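
Because the models in a group share one set of limits, a headroom check has to add up usage across every model in `models` before comparing it to `value`. The following rough sketch does that for the first entry. The `group_headroom` helper and the usage numbers are hypothetical, and it assumes the usage figures all cover the same minute.

```python
def group_headroom(entry, limiter, usage_by_model):
    """Hypothetical helper: limit minus the group's combined usage, or None."""
    limits = {limit["type"]: limit["value"] for limit in entry["limits"]}
    if limiter not in limits:
        return None  # The entry has no value for this limiter type.
    # Every model ID and alias in the group counts against the same limit.
    used = sum(usage_by_model.get(model, 0) for model in entry["models"] or [])
    return limits[limiter] - used


entry = {
    "models": ["claude-opus-5-5", "claude-opus-5-6"],
    "limits": [{"type": "requests_per_minute", "value": 4000}],
}
# Placeholder request counts for one minute, not real data.
usage = {"claude-opus-5-5": 1500, "claude-opus-5-6": 1000, "claude-opus-4-8": 900}

print(group_headroom(entry, "requests_per_minute", usage))  # 1500
```

Usage for `claude-opus-4-8` is ignored because that model belongs to a different group. Treat the result as an estimate; [Rate limits](https://platform.claude.com/docs/en/api/rate-limits) describes how each limiter is measured and enforced.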

### Look up the limits for a specific model

Pass any model ID or alias as the `model` query parameter to return only the entry that contains it:

<CodeGroup>
  ```bash cURL
  # Returns one page, which holds every entry when `limit` is omitted.
  curl "https://api.anthropic.com/v1/organizations/rate_limits?model=claude-opus-5-6" \
    -H "x-api-key: $ANTHROPIC_API_KEY" \
    -H "anthropic-version: 2026-10-21"
  ```

  ```bash CLI
  # Automatically fetches more pages as needed.
  ant organization:rate-limits list --model claude-opus-5-6
  ```

  ```python Python
  import anthropic

  client = anthropic.Anthropic()

  rate_limits = client.organization.rate_limits.list(model="claude-opus-5-6")

  # Automatically fetches more pages as needed.
  for entry in rate_limits:
      models = f" ({', '.join(entry.models)})" if entry.models else ""
      print(f"{entry.group.type}{models}")
      for limit in entry.limits:
          print(f"  {limit.type}: {limit.value}")
  ```

  ```typescript TypeScript
  import Anthropic from "@anthropic-ai/sdk";

  const client = new Anthropic();

  const rateLimits = await client.organization.rateLimits.list({
    model: "claude-opus-5-6"
  });

  // Automatically fetches more pages as needed.
  for await (const entry of rateLimits) {
    const models = entry.models ? ` (${entry.models.join(", ")})` : "";
    console.log(`${entry.group.type}${models}`);
    for (const limit of entry.limits) {
      console.log(`  ${limit.type}: ${limit.value}`);
    }
  }
  ```

  ```csharp C#
  using Anthropic;

  AnthropicClient client = new();

  var rateLimits = await client.Organization.RateLimits.List(new()
  {
      Model = "claude-opus-5-6"
  });

  // Automatically fetches more pages as needed.
  await foreach (var entry in rateLimits.Paginate())
  {
      var models = entry.Models is null ? "" : $" ({string.Join(", ", entry.Models)})";
      Console.WriteLine($"{entry.Group.Type.Raw()}{models}");
      foreach (var limit in entry.Limits)
      {
          Console.WriteLine($"  {limit.Type}: {limit.Value}");
      }
  }
  ```

  ```go Go
  package main

  import (
  	"context"
  	"fmt"
  	"log"
  	"strings"

  	"github.com/anthropics/anthropic-sdk-go/v2"
  )

  func main() {
  	client := anthropic.NewClient()

  	rateLimits := client.Organization.RateLimits.ListAutoPaging(context.Background(), anthropic.OrganizationRateLimitListParams{
  		Model: anthropic.String(anthropic.ModelClaudeOpus5_6),
  	})

  	// Automatically fetches more pages as needed.
  	for rateLimits.Next() {
  		entry := rateLimits.Current()
  		models := ""
  		if len(entry.Models) > 0 {
  			models = fmt.Sprintf(" (%s)", strings.Join(entry.Models, ", "))
  		}
  		fmt.Printf("%s%s\n", entry.Group.Type, models)
  		for _, limit := range entry.Limits {
  			fmt.Printf("  %s: %d\n", limit.Type, limit.Value)
  		}
  	}
  	if err := rateLimits.Err(); err != nil {
  		log.Fatal(err)
  	}
  }
  ```

  ```java Java
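  import com.anthropic.client.AnthropicClient;
  import com.anthropic.client.okhttp.AnthropicOkHttpClient;
  import com.anthropic.models.messages.Model;
  import com.anthropic.models.organization.ratelimits.RateLimitListParams;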

  void main() {
      AnthropicClient client = AnthropicOkHttpClient.fromEnv();

      var params = RateLimitListParams.builder()
          .model(Model.CLAUDE_OPUS_5_6.asString())
          .build();
      var rateLimits = client.organization().rateLimits().list(params);

      // Automatically fetches more pages as needed.
      for (var entry : rateLimits.autoPager()) {
          var models = entry.models()
              .map(modelIds -> " (" + String.join(", ", modelIds) + ")")
              .orElse("");
          IO.println(entry.group().type().asString() + models);
          for (var limit : entry.limits()) {
              IO.println("  " + limit.type() + ": " + limit.value());
          }
      }
  }
  ```

  ```php PHP
  use Anthropic\Client;
  use Anthropic\Messages\Model;

  $client = new Client();

  $rateLimits = $client->organization->rateLimits->list(
      model: Model::CLAUDE_OPUS_5_6->value,
  );

  // Reads only the first page, which holds every entry when `limit` is omitted.
  foreach ($rateLimits->data as $entry) {
      $models = $entry->models ? ' (' . implode(', ', $entry->models) . ')' : '';
      echo "{$entry->group->type}{$models}\n";
      foreach ($entry->limits as $limit) {
          echo "  {$limit->type}: {$limit->value}\n";
      }
  }
  ```

  ```ruby Ruby
  require "anthropic"

  client = Anthropic::Client.new

  rate_limits = client.organization.rate_limits.list(model: Anthropic::Model::CLAUDE_OPUS_5_6)

  # Reads only the first page, which holds every entry when `limit` is omitted.
  rate_limits.data.each do |entry|
    models = entry.models ? " (#{entry.models.join(", ")})" : ""
    puts "#{entry.group.type}#{models}"
    entry.limits.each do |limit|
      puts "  #{limit.type}: #{limit.value}"
    end
  end
  ```

  ```rust Rust
  let client = Client::from_env()?;

  let params = RateLimitListParams::new().model(Model::ClaudeOpus5_6.as_str());
  let mut rate_limits = client
      .organization()
      .rate_limits()
      .list(params)
      .auto_pager();

  // Automatically fetches more pages as needed.
  while let Some(entry) = rate_limits.try_next().await? {
      let group = entry.group.kind();
      match entry.models {
          Some(models) => println!("{group} ({})", models.join(", ")),
          None => println!("{group}"),
      }
      for limit in entry.limits {
          println!("  {}: {}", limit.limit_type, limit.value);
      }
  }
  ```
</CodeGroup>

If the model string doesn’t match any group, the endpoint returns a 404 error. Every model your organization has access to matches a group. The `model` parameter is supported on the organization endpoint only; the workspace endpoint doesn’t accept it.
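
One way to handle the 404 is to treat it as “no matching group” and let every other error propagate. This sketch uses only the standard library, with the same URL and headers as the cURL example. The `find_model_group` helper is hypothetical, and it assumes a successful response holds the matching entry as the first item in `data`.

```python
import json
import os
import urllib.error
import urllib.parse
import urllib.request


def find_model_group(model):
    """Hypothetical helper: return the entry that contains `model`, or None."""
    query = urllib.parse.urlencode({"model": model})
    request = urllib.request.Request(
        f"https://api.anthropic.com/v1/organizations/rate_limits?{query}",
        headers={
            "x-api-key": os.environ["ANTHROPIC_API_KEY"],
            "anthropic-version": "2026-10-21",
        },
    )
    try:
        with urllib.request.urlopen(request) as response:
            page = json.load(response)
    except urllib.error.HTTPError as error:
        if error.code == 404:
            return None  # The model string doesn't match any group.
        raise  # Authentication and server errors still surface.
    # Assumption: the filtered response has the matching entry first.
    return page["data"][0]
```

For example, `find_model_group("claude-opus-5-6")` would return the entry whose `models` list contains that ID.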

## Workspace rate limits

The `/v1/organizations/workspaces/{workspace_id}/rate_limits` endpoint returns the rate limit overrides configured for a single workspace. To also see the values the workspace inherits, pass `include_inherited=true` (see [Include inherited values](https://platform.claude.com/docs/en/manage-claude/rate-limits-api#include-inherited-values)). To change the overrides, see [Set workspace rate limits](https://platform.claude.com/docs/en/manage-claude/rate-limits-api#set-workspace-rate-limits).

By default, the response includes only overrides, so anything missing from it is inherited from the organization:

* A group that is absent from `data` has no workspace override at all. The workspace inherits the organization-level limits for that group (it is not unlimited).
* Within a group that is present, a limiter type that is absent from `limits[]` has no workspace override for that limiter. The workspace inherits the organization value for it.
* For each limiter that is present, `org_limit` is the organization-level value for the same limiter, or `null` if the organization has no configured limit for that limiter type, and `source` is `{"type": "workspace"}`.
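
These inheritance rules amount to starting from the organization’s limits and overlaying the workspace’s overrides one limiter at a time. A minimal sketch, assuming both inputs are parsed `data` arrays; the `effective_limits` helper is hypothetical, and the sample entries are abbreviated from the example responses on this page.

```python
def effective_limits(org_entries, workspace_entries):
    """Hypothetical helper: merge overrides onto organization limits by group ID."""
    # Start with the organization values, which absent groups inherit unchanged.
    merged = {
        entry["group"]["id"]: {lim["type"]: lim["value"] for lim in entry["limits"]}
        for entry in org_entries
    }
    for entry in workspace_entries:
        group = merged.setdefault(entry["group"]["id"], {})
        # Replace only the limiter types the workspace overrides.
        for lim in entry["limits"]:
            group[lim["type"]] = lim["value"]
    return merged


OPUS = "rlg_01Hq7YkP3mZ9dTwRx4cVbN2s"
BATCH = "rlg_01Wn3pBz6kCg9vHtQ7mLxD5a"

org = [
    {
        "group": {"id": OPUS},
        "limits": [
            {"type": "requests_per_minute", "value": 4000},
            {"type": "output_tokens_per_minute", "value": 800000},
        ],
    },
    {
        "group": {"id": BATCH},
        "limits": [{"type": "enqueued_batch_requests", "value": 500000}],
    },
]
workspace = [
    {"group": {"id": OPUS}, "limits": [{"type": "requests_per_minute", "value": 1000}]}
]

merged = effective_limits(org, workspace)
print(merged[OPUS])
# {'requests_per_minute': 1000, 'output_tokens_per_minute': 800000}
print(merged[BATCH])
# {'enqueued_batch_requests': 500000}
```

The sketch keeps every organization group, including model groups the workspace can’t access. Passing `include_inherited=true` returns the merged values in one request, limited to the groups that apply to the workspace.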

For complete parameter details and response schemas, see the [Workspace Rate Limits API reference](https://platform.claude.com/docs/en/api/organization/workspaces/rate_limits/list).

<Tip>
  To retrieve your organization’s workspace IDs, use the [List Workspaces](https://platform.claude.com/docs/en/api/organization/workspaces/list) endpoint, or find them under [Workspaces in the Claude Console](https://platform.claude.com/settings/workspaces). List Workspaces includes the default workspace only when you pass `include_default=true`.
</Tip>

<CodeGroup>
  ```bash cURL
  # Returns one page, which holds every entry when `limit` is omitted.
  curl "https://api.anthropic.com/v1/organizations/workspaces/wrkspc_01JwQvzr7rXLA5AGx3HKfFUJ/rate_limits" \
    -H "x-api-key: $ANTHROPIC_API_KEY" \
    -H "anthropic-version: 2026-10-21"
  ```

  ```bash CLI
  # Automatically fetches more pages as needed.
  ant organization:workspaces:rate-limits list \
    --workspace-id wrkspc_01JwQvzr7rXLA5AGx3HKfFUJ
  ```

  ```python Python
  import anthropic

  client = anthropic.Anthropic()

  rate_limits = client.organization.workspaces.rate_limits.list(
      "wrkspc_01JwQvzr7rXLA5AGx3HKfFUJ"
  )

  # Automatically fetches more pages as needed.
  for entry in rate_limits:
      models = f" ({', '.join(entry.models)})" if entry.models else ""
      print(f"{entry.group.type}{models}")
      for limit in entry.limits:
          print(f"  {limit.type}: {limit.value}")
  ```

  ```typescript TypeScript
  import Anthropic from "@anthropic-ai/sdk";

  const client = new Anthropic();

  const rateLimits = await client.organization.workspaces.rateLimits.list(
    "wrkspc_01JwQvzr7rXLA5AGx3HKfFUJ"
  );

  // Automatically fetches more pages as needed.
  for await (const entry of rateLimits) {
    const models = entry.models ? ` (${entry.models.join(", ")})` : "";
    console.log(`${entry.group.type}${models}`);
    for (const limit of entry.limits) {
      console.log(`  ${limit.type}: ${limit.value}`);
    }
  }
  ```

  ```csharp C#
  using Anthropic;

  AnthropicClient client = new();

  var rateLimits = await client.Organization.Workspaces.RateLimits.List(
      "wrkspc_01JwQvzr7rXLA5AGx3HKfFUJ"
  );

  // Automatically fetches more pages as needed.
  await foreach (var entry in rateLimits.Paginate())
  {
      var models = entry.Models is null ? "" : $" ({string.Join(", ", entry.Models)})";
      Console.WriteLine($"{entry.Group.Type.Raw()}{models}");
      foreach (var limit in entry.Limits)
      {
          Console.WriteLine($"  {limit.Type}: {limit.Value}");
      }
  }
  ```

  ```go Go
  package main

  import (
  	"context"
  	"fmt"
  	"log"
  	"strings"

  	"github.com/anthropics/anthropic-sdk-go/v2"
  )

  func main() {
  	client := anthropic.NewClient()

  	rateLimits := client.Organization.Workspaces.RateLimits.ListAutoPaging(
  		context.Background(),
  		"wrkspc_01JwQvzr7rXLA5AGx3HKfFUJ",
  		anthropic.OrganizationWorkspaceRateLimitListParams{},
  	)

  	// Automatically fetches more pages as needed.
  	for rateLimits.Next() {
  		entry := rateLimits.Current()
  		models := ""
  		if len(entry.Models) > 0 {
  			models = fmt.Sprintf(" (%s)", strings.Join(entry.Models, ", "))
  		}
  		fmt.Printf("%s%s\n", entry.Group.Type, models)
  		for _, limit := range entry.Limits {
  			fmt.Printf("  %s: %d\n", limit.Type, limit.Value)
  		}
  	}
  	if err := rateLimits.Err(); err != nil {
  		log.Fatal(err)
  	}
  }
  ```

  ```java Java
  import com.anthropic.client.AnthropicClient;
  import com.anthropic.client.okhttp.AnthropicOkHttpClient;

  void main() {
      AnthropicClient client = AnthropicOkHttpClient.fromEnv();

      var rateLimits = client.organization().workspaces().rateLimits()
          .list("wrkspc_01JwQvzr7rXLA5AGx3HKfFUJ");

      // Automatically fetches more pages as needed.
      for (var entry : rateLimits.autoPager()) {
          var models = entry.models()
              .map(modelIds -> " (" + String.join(", ", modelIds) + ")")
              .orElse("");
          IO.println(entry.group().type().asString() + models);
          for (var limit : entry.limits()) {
              IO.println("  " + limit.type() + ": " + limit.value());
          }
      }
  }
  ```

  ```php PHP
  use Anthropic\Client;

  $client = new Client();

  $rateLimits = $client->organization->workspaces->rateLimits->list(
      workspaceID: 'wrkspc_01JwQvzr7rXLA5AGx3HKfFUJ',
  );

  // Reads only the first page, which holds every entry when `limit` is omitted.
  foreach ($rateLimits->data as $entry) {
      $models = $entry->models ? ' (' . implode(', ', $entry->models) . ')' : '';
      echo "{$entry->group->type}{$models}\n";
      foreach ($entry->limits as $limit) {
          echo "  {$limit->type}: {$limit->value}\n";
      }
  }
  ```

  ```ruby Ruby
  require "anthropic"

  client = Anthropic::Client.new

  workspace_id = "wrkspc_01JwQvzr7rXLA5AGx3HKfFUJ"
  rate_limits = client.organization.workspaces.rate_limits.list(workspace_id)

  # Reads only the first page, which holds every entry when `limit` is omitted.
  rate_limits.data.each do |entry|
    models = entry.models ? " (#{entry.models.join(", ")})" : ""
    puts "#{entry.group.type}#{models}"
    entry.limits.each do |limit|
      puts "  #{limit.type}: #{limit.value}"
    end
  end
  ```

  ```rust Rust
  let client = Client::from_env()?;

  let mut rate_limits = client
      .organization()
      .workspaces()
      .rate_limits()
      .list("wrkspc_01JwQvzr7rXLA5AGx3HKfFUJ")
      .auto_pager();

  // Automatically fetches more pages as needed.
  while let Some(entry) = rate_limits.try_next().await? {
      let group = entry.group.kind();
      match entry.models {
          Some(models) => println!("{group} ({})", models.join(", ")),
          None => println!("{group}"),
      }
      for limit in entry.limits {
          println!("  {}: {}", limit.limit_type, limit.value);
      }
  }
  ```
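</CodeGroup>

In this response, the workspace overrides `requests_per_minute` and `input_tokens_per_minute` for two groups. Neither entry lists `output_tokens_per_minute`, so the workspace inherits the organization value for that limiter: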

```json
{
  "data": [
    {
      "workspace_id": "wrkspc_01JwQvzr7rXLA5AGx3HKfFUJ",
      "rate_limit_id": "rlt_01NwFawrTvAijwqn8AjKVBPS",
      "type": "workspace_rate_limit",
      "group": {
        "type": "model_group",
        "id": "rlg_01Hq7YkP3mZ9dTwRx4cVbN2s",
        "display_name": "Claude Opus 5.5"
      },
      "models": ["claude-opus-5-5", "claude-opus-5-6"],
      "limits": [
        {
          "type": "requests_per_minute",
          "value": 1000,
          "org_limit": 4000,
          "source": { "type": "workspace" }
        },
        {
          "type": "input_tokens_per_minute",
          "value": 500000,
          "org_limit": 10000000,
          "source": { "type": "workspace" }
        }
      ]
    },
    {
      "workspace_id": "wrkspc_01JwQvzr7rXLA5AGx3HKfFUJ",
      "rate_limit_id": "rlt_016qriyigbdebqkzhMujdHkX",
      "type": "workspace_rate_limit",
      "group": {
        "type": "model_group",
        "id": "rlg_01Kd5wMv8nSq2LcXy6tRfJ4b",
        "display_name": "Claude Opus 4.x"
      },
      "models": [
        "claude-opus-4-5",
        "claude-opus-4-5-20251101",
        "claude-opus-4-6",
        "claude-opus-4-7",
        "claude-opus-4-8"
      ],
      "limits": [
        {
          "type": "requests_per_minute",
          "value": 1000,
          "org_limit": 4000,
          "source": { "type": "workspace" }
        },
        {
          "type": "input_tokens_per_minute",
          "value": 500000,
          "org_limit": 10000000,
          "source": { "type": "workspace" }
        }
      ]
    }
  ],
  "next_page": null
}
```
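
A response like this one is enough to audit a workspace against what your provisioning automation expects. The following sketch keys each override on `(group.id, limiter type)` and reports any difference. The `audit_overrides` helper and the `expected` values are hypothetical, and it assumes the request omitted `include_inherited`, so `data` holds overrides only.

```python
def audit_overrides(entries, expected):
    """Hypothetical helper: map each mismatch to (expected, actual)."""
    actual = {
        (entry["group"]["id"], limit["type"]): limit["value"]
        for entry in entries
        for limit in entry["limits"]
    }
    # Check keys from both sides to catch missing and unexpected overrides.
    # None means "no override", so the organization value is inherited.
    return {
        key: (expected.get(key), actual.get(key))
        for key in sorted(expected.keys() | actual.keys())
        if expected.get(key) != actual.get(key)
    }


GROUP = "rlg_01Hq7YkP3mZ9dTwRx4cVbN2s"
entries = [
    {
        "group": {"id": GROUP},
        "limits": [
            {"type": "requests_per_minute", "value": 1000},
            {"type": "input_tokens_per_minute", "value": 500000},
        ],
    }
]
# Placeholder desired state from your own provisioning config.
expected = {
    (GROUP, "requests_per_minute"): 1000,
    (GROUP, "output_tokens_per_minute"): 100000,
}

for (group_id, limiter), (want, got) in audit_overrides(entries, expected).items():
    print(f"{limiter}: expected {want}, found {got}")
# input_tokens_per_minute: expected None, found 500000
# output_tokens_per_minute: expected 100000, found None
```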

### Include inherited values

To read a workspace’s applicable limits in one request, add the optional `include_inherited` query parameter. It defaults to `false`; a value that isn’t a boolean returns a 400 error. With `include_inherited=true`:

* `data` has one entry for each group that applies to the workspace and has an organization-level value, even if the workspace overrides none of it. A model group applies when the workspace can access at least one of its models.
* Each entry’s `limits[]` lists every limiter type the organization has a value for on that group, plus any type the workspace overrides. Each type appears once, with the workspace’s override where one is stored and the organization’s value otherwise, so one entry can mix the two.
* Each value’s `source` tells them apart: `{"type": "workspace"}` is a stored override, and `{"type": "organization"}` is an inherited value, where `value` equals `org_limit`.
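
Because one entry can mix both kinds of value, you might split them on `source.type`. A short sketch follows; the `split_by_source` helper is hypothetical, and the sample entry is an illustration assembled from the values in the earlier example responses rather than captured API output.

```python
def split_by_source(entry):
    """Hypothetical helper: separate stored overrides from inherited values."""
    overrides, inherited = {}, {}
    for limit in entry["limits"]:
        is_override = limit["source"]["type"] == "workspace"
        target = overrides if is_override else inherited
        target[limit["type"]] = limit["value"]
    return overrides, inherited


# Illustrative entry as it might look with include_inherited=true.
entry = {
    "limits": [
        {
            "type": "requests_per_minute",
            "value": 1000,
            "org_limit": 4000,
            "source": {"type": "workspace"},
        },
        {
            # Inherited, so value equals org_limit.
            "type": "output_tokens_per_minute",
            "value": 800000,
            "org_limit": 800000,
            "source": {"type": "organization"},
        },
    ]
}

overrides, inherited = split_by_source(entry)
print(overrides)  # {'requests_per_minute': 1000}
print(inherited)  # {'output_tokens_per_minute': 800000}
```

Checking `source.type` is more reliable than comparing `value` with `org_limit`, because the comparison can’t distinguish an inherited value from an override set to the same number.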

<CodeGroup>
  ```bash cURL
  # Returns one page, which holds every entry when `limit` is omitted.
  curl "https://api.anthropic.com/v1/organizations/workspaces/wrkspc_01JwQvzr7rXLA5AGx3HKfFUJ/rate_limits?include_inherited=true" \
    -H "x-api-key: $ANTHROPIC_API_KEY" \
    -H "anthropic-version: 2026-10-21"
  ```

  ```bash CLI
  # Automatically fetches more pages as needed.
  ant organization:workspaces:rate-limits list \
    --workspace-id wrkspc_01JwQvzr7rXLA5AGx3HKfFUJ \
    --include-inherited
  ```

  ```python Python
  import anthropic

  client = anthropic.Anthropic()

  rate_limits = client.organization.workspaces.rate_limits.list(
      "wrkspc_01JwQvzr7rXLA5AGx3HKfFUJ",
      include_inherited=True,
  )

  # Automatically fetches more pages as needed.
  for entry in rate_limits:
      models = f" ({', '.join(entry.models)})" if entry.models else ""
      print(f"{entry.group.type}{models}")
      for limit in entry.limits:
          print(f"  {limit.type}: {limit.value} ({limit.source.type})")
  ```

  ```typescript TypeScript
  import Anthropic from "@anthropic-ai/sdk";

  const client = new Anthropic();

  const rateLimits = await client.organization.workspaces.rateLimits.list(
    "wrkspc_01JwQvzr7rXLA5AGx3HKfFUJ",
    { include_inherited: true }
  );

  // Automatically fetches more pages as needed.
  for await (const entry of rateLimits) {
    const models = entry.models ? ` (${entry.models.join(", ")})` : "";
    console.log(`${entry.group.type}${models}`);
    for (const limit of entry.limits) {
      console.log(`  ${limit.type}: ${limit.value} (${limit.source.type})`);
    }
  }
  ```

  ```csharp C#
  using Anthropic;

  AnthropicClient client = new();

  var rateLimits = await client.Organization.Workspaces.RateLimits.List(
      "wrkspc_01JwQvzr7rXLA5AGx3HKfFUJ",
      new() { IncludeInherited = true }
  );

  // Automatically fetches more pages as needed.
  await foreach (var entry in rateLimits.Paginate())
  {
      var models = entry.Models is null ? "" : $" ({string.Join(", ", entry.Models)})";
      Console.WriteLine($"{entry.Group.Type.Raw()}{models}");
      foreach (var limit in entry.Limits)
      {
          Console.WriteLine($"  {limit.Type}: {limit.Value} ({limit.Source.Type.Raw()})");
      }
  }
  ```

  ```go Go
  package main

  import (
  	"context"
  	"fmt"
  	"log"
  	"strings"

  	"github.com/anthropics/anthropic-sdk-go/v2"
  )

  func main() {
  	client := anthropic.NewClient()

  	rateLimits := client.Organization.Workspaces.RateLimits.ListAutoPaging(
  		context.Background(),
  		"wrkspc_01JwQvzr7rXLA5AGx3HKfFUJ",
  		anthropic.OrganizationWorkspaceRateLimitListParams{
  			IncludeInherited: anthropic.Bool(true),
  		},
  	)

  	// Automatically fetches more pages as needed.
  	for rateLimits.Next() {
  		entry := rateLimits.Current()
  		models := ""
  		if len(entry.Models) > 0 {
  			models = fmt.Sprintf(" (%s)", strings.Join(entry.Models, ", "))
  		}
  		fmt.Printf("%s%s\n", entry.Group.Type, models)
  		for _, limit := range entry.Limits {
  			fmt.Printf("  %s: %d (%s)\n", limit.Type, limit.Value, limit.Source.Type)
  		}
  	}
  	if err := rateLimits.Err(); err != nil {
  		log.Fatal(err)
  	}
  }
  ```

  ```java Java
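  import com.anthropic.client.AnthropicClient;
  import com.anthropic.client.okhttp.AnthropicOkHttpClient;
  import com.anthropic.models.organization.workspaces.ratelimits.RateLimitListParams;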

  void main() {
      AnthropicClient client = AnthropicOkHttpClient.fromEnv();

      var params = RateLimitListParams.builder()
          .includeInherited(true)
          .build();
      var rateLimits = client.organization().workspaces().rateLimits()
          .list("wrkspc_01JwQvzr7rXLA5AGx3HKfFUJ", params);

      // Automatically fetches more pages as needed.
      for (var entry : rateLimits.autoPager()) {
          var models = entry.models()
              .map(modelIds -> " (" + String.join(", ", modelIds) + ")")
              .orElse("");
          IO.println(entry.group().type().asString() + models);
          for (var limit : entry.limits()) {
              IO.println("  " + limit.type() + ": " + limit.value()
                  + " (" + limit.source().type().asString() + ")");
          }
      }
  }
  ```

  ```php PHP
  use Anthropic\Client;

  $client = new Client();

  $rateLimits = $client->organization->workspaces->rateLimits->list(
      workspaceID: 'wrkspc_01JwQvzr7rXLA5AGx3HKfFUJ',
      includeInherited: true,
  );

  // Reads only the first page, which holds every entry when `limit` is omitted.
  foreach ($rateLimits->data as $entry) {
      $models = $entry->models ? ' (' . implode(', ', $entry->models) . ')' : '';
      echo "{$entry->group->type}{$models}\n";
      foreach ($entry->limits as $limit) {
          echo "  {$limit->type}: {$limit->value} ({$limit->source->type})\n";
      }
  }
  ```

  ```ruby Ruby
  require "anthropic"

  client = Anthropic::Client.new

  workspace_id = "wrkspc_01JwQvzr7rXLA5AGx3HKfFUJ"
  rate_limits = client.organization.workspaces.rate_limits.list(workspace_id, include_inherited: true)

  # Reads only the first page, which holds every entry when `limit` is omitted.
  rate_limits.data.each do |entry|
    models = entry.models ? " (#{entry.models.join(", ")})" : ""
    puts "#{entry.group.type}#{models}"
    entry.limits.each do |limit|
      puts "  #{limit.type}: #{limit.value} (#{limit.source.type})"
    end
  end
  ```

  ```rust Rust
  let client = Client::from_env()?;

  let params =
      RateLimitListParams::new("wrkspc_01JwQvzr7rXLA5AGx3HKfFUJ").include_inherited(true);
  let mut rate_limits = client
      .organization()
      .workspaces()
      .rate_limits()
      .list(params)
      .auto_pager();

  // Automatically fetches more pages as needed.
  while let Some(entry) = rate_limits.try_next().await? {
      let group = entry.group.kind();
      match entry.models {
          Some(models) => println!("{group} ({})", models.join(", ")),
          None => println!("{group}"),
      }
      for limit in entry.limits {
          let source = limit.source.kind();
          println!("  {}: {} ({source})", limit.limit_type, limit.value);
      }
  }
  ```
</CodeGroup>

```json
{
  "data": [
    {
      "workspace_id": "wrkspc_01JwQvzr7rXLA5AGx3HKfFUJ",
      "rate_limit_id": "rlt_01NwFawrTvAijwqn8AjKVBPS",
      "type": "workspace_rate_limit",
      "group": {
        "type": "model_group",
        "id": "rlg_01Hq7YkP3mZ9dTwRx4cVbN2s",
        "display_name": "Claude Opus 5.5"
      },
      "models": ["claude-opus-5-5", "claude-opus-5-6"],
      "limits": [
        {
          "type": "requests_per_minute",
          "value": 1000,
          "org_limit": 4000,
          "source": { "type": "workspace" }
        },
        {
          "type": "input_tokens_per_minute",
          "value": 500000,
          "org_limit": 10000000,
          "source": { "type": "workspace" }
        },
        {
          "type": "output_tokens_per_minute",
          "value": 800000,
          "org_limit": 800000,
          "source": { "type": "organization" }
        }
      ]
    },
    {
      "workspace_id": "wrkspc_01JwQvzr7rXLA5AGx3HKfFUJ",
      "rate_limit_id": "rlt_016qriyigbdebqkzhMujdHkX",
      "type": "workspace_rate_limit",
      "group": {
        "type": "model_group",
        "id": "rlg_01Kd5wMv8nSq2LcXy6tRfJ4b",
        "display_name": "Claude Opus 4.x"
      },
      "models": [
        "claude-opus-4-5",
        "claude-opus-4-5-20251101",
        "claude-opus-4-6",
        "claude-opus-4-7",
        "claude-opus-4-8"
      ],
      "limits": [
        {
          "type": "requests_per_minute",
          "value": 1000,
          "org_limit": 4000,
          "source": { "type": "workspace" }
        },
        {
          "type": "input_tokens_per_minute",
          "value": 500000,
          "org_limit": 10000000,
          "source": { "type": "workspace" }
        },
        {
          "type": "output_tokens_per_minute",
          "value": 800000,
          "org_limit": 800000,
          "source": { "type": "organization" }
        }
      ]
    },
    {
      "workspace_id": "wrkspc_01JwQvzr7rXLA5AGx3HKfFUJ",
      "rate_limit_id": "rlt_01EyY8kq14eviKJPgepbgBH4",
      "type": "workspace_rate_limit",
      "group": { "type": "batch", "id": "rlg_01Wn3pBz6kCg9vHtQ7mLxD5a" },
      "models": null,
      "limits": [
        {
          "type": "enqueued_batch_requests",
          "value": 500000,
          "org_limit": 500000,
          "source": { "type": "organization" }
        }
      ]
    }
  ],
  "next_page": null
}
```
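
An audit script often needs to separate stored overrides from inherited values. The following is a minimal sketch, assuming the response is already parsed into Python dictionaries; the `split_by_source` helper is hypothetical, and the sample entry is trimmed from the response above.

```python
def split_by_source(entry):
    """Hypothetical helper: return (overrides, inherited) as {type: value} dicts."""
    overrides, inherited = {}, {}
    for limit in entry["limits"]:
        # "workspace" marks a stored override; "organization" marks an inherited value.
        target = overrides if limit["source"]["type"] == "workspace" else inherited
        target[limit["type"]] = limit["value"]
    return overrides, inherited


# Trimmed sample entry: one override and one inherited value.
entry = {
    "limits": [
        {"type": "requests_per_minute", "value": 1000, "org_limit": 4000,
         "source": {"type": "workspace"}},
        {"type": "output_tokens_per_minute", "value": 800000, "org_limit": 800000,
         "source": {"type": "organization"}},
    ]
}

overrides, inherited = split_by_source(entry)
print(overrides)  # {'requests_per_minute': 1000}
print(inherited)  # {'output_tokens_per_minute': 800000}
```

The sketch reads `source` instead of comparing `value` with `org_limit`, because an override that happens to equal the organization’s value would otherwise look inherited.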

### Set workspace rate limits

To set or clear a workspace’s limits for one rate limit group, send a `POST` request to `/v1/organizations/workspaces/{workspace_id}/rate_limits/{rate_limit_id}`. For `rate_limit_id`, pass either the `id` of the group’s entry from the organization endpoint or the `rate_limit_id` of the group’s entry from the workspace list endpoint. To find the ID of a group the workspace doesn’t override yet, call the workspace list endpoint with `include_inherited=true`, which returns the groups you can set limits for. These IDs differ among organizations, so look them up in each organization you manage.
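
Because the IDs vary, automation can resolve them at run time instead of hardcoding them. This is a minimal sketch, assuming `entries` is the parsed `data` list from the workspace list endpoint; `find_rate_limit_id` is a hypothetical helper, and it matches on the `id` inside `group`, which is the same in every organization and never changes.

```python
def find_rate_limit_id(entries, group_id):
    """Hypothetical helper: return the rate_limit_id of the matching group."""
    for entry in entries:
        group = entry["group"]
        if group["id"] == group_id:
            return entry["rate_limit_id"]  # The rlt_ ID, not the group's rlg_ ID.
    raise LookupError(f"no group matches {group_id!r}")


# Trimmed sample entries from a workspace list response.
entries = [
    {"rate_limit_id": "rlt_01NwFawrTvAijwqn8AjKVBPS",
     "group": {"type": "model_group", "id": "rlg_01Hq7YkP3mZ9dTwRx4cVbN2s",
               "display_name": "Claude Opus 5.5"}},
    {"rate_limit_id": "rlt_01EyY8kq14eviKJPgepbgBH4",
     "group": {"type": "batch", "id": "rlg_01Wn3pBz6kCg9vHtQ7mLxD5a"}},
]

opus_id = find_rate_limit_id(entries, "rlg_01Hq7YkP3mZ9dTwRx4cVbN2s")
print(opus_id)  # rlt_01NwFawrTvAijwqn8AjKVBPS
```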

The request body has a `limits` array of one or more `{type, value}` entries, each for a different limiter type:

* A `value` that is an integer, zero or greater, sets the workspace’s override for that limiter type.
* A `value` of `null` clears the override, so the workspace inherits the organization’s value again. Clearing a limiter type that has no override changes nothing.
* Limiter types that the request doesn’t name keep their current values.
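
These rules can be modeled locally, for example to preview a change before sending it. The following sketch is an approximation of the behavior described here, not the server’s implementation; `apply_update` is a hypothetical helper that represents a workspace’s overrides as a `{type: value}` dictionary.

```python
def apply_update(overrides, limits):
    """Hypothetical model of an update: return the overrides after the change."""
    types = [limit["type"] for limit in limits]
    if not types or len(set(types)) != len(types):
        raise ValueError("limits needs one or more entries, each a different type")

    result = dict(overrides)  # Types the request doesn't name keep their values.
    for limit in limits:
        value = limit["value"]
        if value is None:
            result.pop(limit["type"], None)  # No effect if no override is stored.
        elif isinstance(value, int) and not isinstance(value, bool) and value >= 0:
            result[limit["type"]] = value
        else:
            raise ValueError(f"invalid value for {limit['type']}: {value!r}")
    return result


current = {"requests_per_minute": 1000, "input_tokens_per_minute": 500000}
preview = apply_update(current, [
    {"type": "requests_per_minute", "value": 1500},
    {"type": "output_tokens_per_minute", "value": None},
])
print(preview)  # {'requests_per_minute': 1500, 'input_tokens_per_minute': 500000}
```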

The following request updates a workspace’s limits for the Claude Opus 5.5 group, which also covers Claude Opus 5.6. It raises requests per minute to 2,000 and clears the override for input tokens per minute:

<CodeGroup>
  ```bash cURL
  curl "https://api.anthropic.com/v1/organizations/workspaces/wrkspc_01JwQvzr7rXLA5AGx3HKfFUJ/rate_limits/rlt_01NwFawrTvAijwqn8AjKVBPS" \
    -H "x-api-key: $ANTHROPIC_API_KEY" \
    -H "anthropic-version: 2026-10-21" \
    -H "content-type: application/json" \
    -d '{
      "limits": [
        {"type": "requests_per_minute", "value": 2000},
        {"type": "input_tokens_per_minute", "value": null}
      ]
    }'
  ```

  ```bash CLI
  ant organization:workspaces:rate-limits update \
    --workspace-id wrkspc_01JwQvzr7rXLA5AGx3HKfFUJ \
    --rate-limit-id rlt_01NwFawrTvAijwqn8AjKVBPS <<'YAML'
  limits:
    - type: requests_per_minute
      value: 2000
    - type: input_tokens_per_minute
      value: null
  YAML
  ```

  ```python Python
  import anthropic

  client = anthropic.Anthropic()

  entry = client.organization.workspaces.rate_limits.update(
      "rlt_01NwFawrTvAijwqn8AjKVBPS",
      workspace_id="wrkspc_01JwQvzr7rXLA5AGx3HKfFUJ",
      limits=[
          {"type": "requests_per_minute", "value": 2000},
          {"type": "input_tokens_per_minute", "value": None},
      ],
  )

  for limit in entry.limits:
      print(f"{limit.type}: {limit.value}")
  ```

  ```typescript TypeScript
  import Anthropic from "@anthropic-ai/sdk";

  const client = new Anthropic();

  const entry = await client.organization.workspaces.rateLimits.update(
    "rlt_01NwFawrTvAijwqn8AjKVBPS",
    {
      workspace_id: "wrkspc_01JwQvzr7rXLA5AGx3HKfFUJ",
      limits: [
        { type: "requests_per_minute", value: 2000 },
        { type: "input_tokens_per_minute", value: null }
      ]
    }
  );

  for (const limit of entry.limits) {
    console.log(`${limit.type}: ${limit.value}`);
  }
  ```

  ```csharp C#
  using Anthropic;

  AnthropicClient client = new();

  var entry = await client.Organization.Workspaces.RateLimits.Update(
      "rlt_01NwFawrTvAijwqn8AjKVBPS",
      new()
      {
          WorkspaceID = "wrkspc_01JwQvzr7rXLA5AGx3HKfFUJ",
          Limits =
          [
              new() { Type = "requests_per_minute", Value = 2000 },
              new() { Type = "input_tokens_per_minute", Value = null },
          ],
      }
  );

  foreach (var limit in entry.Limits)
  {
      Console.WriteLine($"{limit.Type}: {limit.Value}");
  }
  ```

  ```go Go
  package main

  import (
  	"context"
  	"fmt"
  	"log"

  	"github.com/anthropics/anthropic-sdk-go/v2"
  	"github.com/anthropics/anthropic-sdk-go/v2/packages/param"
  )

  func main() {
  	client := anthropic.NewClient()

  	entry, err := client.Organization.Workspaces.RateLimits.Update(
  		context.Background(),
  		"rlt_01NwFawrTvAijwqn8AjKVBPS",
  		anthropic.OrganizationWorkspaceRateLimitUpdateParams{
  			WorkspaceID: "wrkspc_01JwQvzr7rXLA5AGx3HKfFUJ",
  			Limits: []anthropic.WorkspaceRateLimitUpdateValueParam{
  				{Type: "requests_per_minute", Value: anthropic.Int(2000)},
  				{Type: "input_tokens_per_minute", Value: param.Null[int64]()},
  			},
  		},
  	)
  	if err != nil {
  		log.Fatal(err)
  	}

  	for _, limit := range entry.Limits {
  		fmt.Printf("%s: %d\n", limit.Type, limit.Value)
  	}
  }
  ```

  ```java Java
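  import com.anthropic.client.AnthropicClient;
  import com.anthropic.client.okhttp.AnthropicOkHttpClient;
  import com.anthropic.models.organization.workspaces.ratelimits.RateLimitUpdateParams;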
  import com.anthropic.models.organization.workspaces.ratelimits.WorkspaceRateLimitType;
  import com.anthropic.models.organization.workspaces.ratelimits.WorkspaceRateLimitUpdateValue;
  import java.util.Optional;

  void main() {
      AnthropicClient client = AnthropicOkHttpClient.fromEnv();

      var entry = client.organization().workspaces().rateLimits().update(
          "rlt_01NwFawrTvAijwqn8AjKVBPS",
          RateLimitUpdateParams.builder()
              .workspaceId("wrkspc_01JwQvzr7rXLA5AGx3HKfFUJ")
              .addLimit(WorkspaceRateLimitUpdateValue.builder()
                  .type(WorkspaceRateLimitType.REQUESTS_PER_MINUTE)
                  .value(2000L)
                  .build())
              .addLimit(WorkspaceRateLimitUpdateValue.builder()
                  .type(WorkspaceRateLimitType.INPUT_TOKENS_PER_MINUTE)
                  .value(Optional.empty())
                  .build())
              .build()
      );

      for (var limit : entry.limits()) {
          IO.println(limit.type() + ": " + limit.value());
      }
  }
  ```

  ```php PHP
  use Anthropic\Client;
  use Anthropic\Organization\Workspaces\RateLimits\WorkspaceRateLimitUpdateValue;

  $client = new Client();

  $entry = $client->organization->workspaces->rateLimits->update(
      'rlt_01NwFawrTvAijwqn8AjKVBPS',
      workspaceID: 'wrkspc_01JwQvzr7rXLA5AGx3HKfFUJ',
      limits: [
          WorkspaceRateLimitUpdateValue::with(type: 'requests_per_minute', value: 2000),
          WorkspaceRateLimitUpdateValue::with(type: 'input_tokens_per_minute', value: null),
      ],
  );

  foreach ($entry->limits as $limit) {
      echo "{$limit->type}: {$limit->value}\n";
  }
  ```

  ```ruby Ruby
  require "anthropic"

  client = Anthropic::Client.new

  entry = client.organization.workspaces.rate_limits.update(
    "rlt_01NwFawrTvAijwqn8AjKVBPS",
    workspace_id: "wrkspc_01JwQvzr7rXLA5AGx3HKfFUJ",
    limits: [
      { type: :requests_per_minute, value: 2000 },
      { type: :input_tokens_per_minute, value: nil }
    ]
  )

  entry.limits.each do |limit|
    puts "#{limit.type}: #{limit.value}"
  end
  ```

  ```rust Rust
  let client = Client::from_env()?;

  let requests = WorkspaceRateLimitUpdateValue::builder()
      .limit_type(WorkspaceRateLimitType::RequestsPerMinute)
      .value(2000)
      .build();
  let input_tokens = WorkspaceRateLimitUpdateValue::builder()
      .limit_type(WorkspaceRateLimitType::InputTokensPerMinute)
      .value(None)
      .build();
  let params = RateLimitUpdateParams::builder()
      .workspace_id("wrkspc_01JwQvzr7rXLA5AGx3HKfFUJ")
      .rate_limit_id("rlt_01NwFawrTvAijwqn8AjKVBPS")
      .limits([requests, input_tokens])
      .build();
  let entry = client
      .organization()
      .workspaces()
      .rate_limits()
      .update(params)
      .await?;

  for limit in entry.limits {
      println!("{}: {}", limit.limit_type, limit.value);
  }
  ```
</CodeGroup>

The response is the group’s entry, in the same shape as an entry in the workspace list endpoint’s `data` list. Its `limits` array holds the workspace’s overrides on that group after the change: a cleared limiter type isn’t listed, and `limits` is empty when no override remains. The response reflects the request’s changes even when a list request made right afterward doesn’t show them yet.

```json
{
  "workspace_id": "wrkspc_01JwQvzr7rXLA5AGx3HKfFUJ",
  "rate_limit_id": "rlt_01NwFawrTvAijwqn8AjKVBPS",
  "type": "workspace_rate_limit",
  "group": {
    "type": "model_group",
    "id": "rlg_01Hq7YkP3mZ9dTwRx4cVbN2s",
    "display_name": "Claude Opus 5.5"
  },
  "models": ["claude-opus-5-5", "claude-opus-5-6"],
  "limits": [
    {
      "type": "requests_per_minute",
      "value": 2000,
      "org_limit": 4000,
      "source": { "type": "workspace" }
    }
  ]
}
```
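
Because a list request can lag behind, the update response is the better source for confirming a change. This minimal sketch compares the requested entries with the parsed response; `unmet_changes` is a hypothetical helper.

```python
def unmet_changes(requested, response):
    """Hypothetical helper: return requested entries the response doesn't reflect."""
    stored = {limit["type"]: limit["value"] for limit in response["limits"]}
    # A cleared type is absent from the response, so .get() returns None,
    # which matches the requested value of None (null in JSON).
    return [c for c in requested if stored.get(c["type"]) != c["value"]]


requested = [
    {"type": "requests_per_minute", "value": 2000},
    {"type": "input_tokens_per_minute", "value": None},
]
response = {"limits": [{"type": "requests_per_minute", "value": 2000}]}

print(unmet_changes(requested, response))  # []
```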

Changes take effect within about an hour. Until a change takes effect, the workspace’s requests are still limited by the previous values.

Setting workspace rate limits is not available on [Claude Platform on AWS](https://platform.claude.com/docs/en/build-with-claude/claude-platform-on-aws).

#### Limiter types and values

The limiter types that you can set for a group depend on its `group.type`:

* `model_group`: `requests_per_minute`, `input_tokens_per_minute`, `output_tokens_per_minute`, `input_tokens_per_minute_cache_aware`, `tokens_per_minute`, and `tokens_per_day`
* `web_search`: `tool_uses_per_second` only
* `batch`: `requests_per_minute` only

A `model_group` also accepts [fast mode](https://platform.claude.com/docs/en/build-with-claude/fast-mode) limits, where the list endpoints show them for your organization. Their types are `fast_itpmca` (input tokens per minute, cache-aware) and `fast_otpm` (output tokens per minute).

You can clear any limiter type listed in this section on any of these group types. The list endpoints can also return limiter types that you can’t set, such as `enqueued_batch_requests`; sending one returns a 400 error.
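
A client-side check can catch an unsupported limiter type before the API rejects it. This is a minimal sketch built from the lists above; `is_allowed` and its `fast_mode` flag are hypothetical. The API remains the authority on what it accepts.

```python
SETTABLE = {
    "model_group": {
        "requests_per_minute", "input_tokens_per_minute",
        "output_tokens_per_minute", "input_tokens_per_minute_cache_aware",
        "tokens_per_minute", "tokens_per_day",
    },
    "web_search": {"tool_uses_per_second"},
    "batch": {"requests_per_minute"},
}
FAST_MODE = {"fast_itpmca", "fast_otpm"}
# Any limiter type listed above can be cleared on any of these groups.
CLEARABLE = set().union(*SETTABLE.values(), FAST_MODE)


def is_allowed(group_type, limiter_type, value, fast_mode=False):
    """Hypothetical check: can this limiter type be set (or cleared) on the group?"""
    if group_type not in SETTABLE:
        return False
    if value is None:
        return limiter_type in CLEARABLE
    allowed = SETTABLE[group_type]
    # fast_mode: True if the list endpoints show fast mode limits for your organization.
    if fast_mode and group_type == "model_group":
        allowed = allowed | FAST_MODE
    return limiter_type in allowed


print(is_allowed("batch", "requests_per_minute", 100))      # True
print(is_allowed("batch", "enqueued_batch_requests", 100))  # False
```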

If you set a value above the organization’s limit for the same limiter type, the API stores it but enforces the lower of the two. The response’s `org_limit` shows the organization’s value.
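
A gateway that mirrors these limits should therefore use the lower number rather than `value` alone. In this minimal sketch, `effective_limit` is a hypothetical helper, and `org_limit` is `null` when the organization has no value for that type.

```python
def effective_limit(limit):
    """Hypothetical helper: return the value that is enforced for one limit."""
    org_limit = limit["org_limit"]
    if org_limit is None:
        # The organization has no configured limit of this type to compare against.
        return limit["value"]
    return min(limit["value"], org_limit)


print(effective_limit({"value": 2000, "org_limit": 4000}))  # 2000
print(effective_limit({"value": 9000, "org_limit": 4000}))  # 4000
```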

#### Errors and retries

The endpoint returns a 400 error for an invalid request or an archived workspace. It returns a 404 error when the workspace isn’t found, or when `rate_limit_id` names a group that the workspace can’t use.

The API validates the whole request before it changes anything, so one invalid entry fails the request with a 400 error and leaves every limit unchanged. After validation passes, the API applies the entries one at a time. If applying one fails, the request returns an error and the entries before it stay applied. Each entry sets or clears an absolute value, so you can safely send the same request again. However, a resend overwrites any change that someone else made in the meantime to the limiter types it names.
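
The following sketch shows why resending the full request is enough to recover from a partial failure. `ApiError`, `update_with_retry`, and the simulated `flaky_send` are hypothetical, and retrying only on 429 and 5xx status codes is an assumption rather than documented behavior.

```python
import time


class ApiError(Exception):
    """Hypothetical error type that carries the HTTP status code."""

    def __init__(self, status):
        super().__init__(f"HTTP {status}")
        self.status = status


def update_with_retry(send, body, attempts=3, base_delay=1.0):
    """Resend the same body with exponential backoff on retryable errors."""
    for attempt in range(attempts):
        try:
            return send(body)
        except ApiError as error:
            # Assumption: 429 and 5xx are transient; 400 and 404 need a fix instead.
            retryable = error.status == 429 or error.status >= 500
            if not retryable or attempt == attempts - 1:
                raise
            time.sleep(base_delay * 2**attempt)


stored, calls = {}, []


def flaky_send(body):
    """Simulated server: the first call fails after applying one entry."""
    calls.append(body)
    for index, limit in enumerate(body["limits"]):
        if len(calls) == 1 and index == 1:
            raise ApiError(500)
        stored[limit["type"]] = limit["value"]
    return dict(stored)


body = {"limits": [
    {"type": "requests_per_minute", "value": 2000},
    {"type": "output_tokens_per_minute", "value": 400000},
]}
result = update_with_retry(flaky_send, body, base_delay=0)
print(result)  # {'requests_per_minute': 2000, 'output_tokens_per_minute': 400000}
```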

## Filtering by group type

Both list endpoints accept an optional `group_type` query parameter that restricts the response to a single category:

<CodeGroup>
  ```bash cURL
  # Returns one page, which holds every entry when `limit` is omitted.
  curl "https://api.anthropic.com/v1/organizations/rate_limits?group_type=batch" \
    -H "x-api-key: $ANTHROPIC_API_KEY" \
    -H "anthropic-version: 2026-10-21"
  ```

  ```bash CLI
  # Automatically fetches more pages as needed.
  ant organization:rate-limits list --group-type batch
  ```

  ```python Python
  import anthropic

  client = anthropic.Anthropic()

  rate_limits = client.organization.rate_limits.list(group_type="batch")

  # Automatically fetches more pages as needed.
  for entry in rate_limits:
      models = f" ({', '.join(entry.models)})" if entry.models else ""
      print(f"{entry.group.type}{models}")
      for limit in entry.limits:
          print(f"  {limit.type}: {limit.value}")
  ```

  ```typescript TypeScript
  import Anthropic from "@anthropic-ai/sdk";

  const client = new Anthropic();

  const rateLimits = await client.organization.rateLimits.list({ group_type: "batch" });

  // Automatically fetches more pages as needed.
  for await (const entry of rateLimits) {
    const models = entry.models ? ` (${entry.models.join(", ")})` : "";
    console.log(`${entry.group.type}${models}`);
    for (const limit of entry.limits) {
      console.log(`  ${limit.type}: ${limit.value}`);
    }
  }
  ```

  ```csharp C#
  using Anthropic;
  using Anthropic.Models.Organization.RateLimits;

  AnthropicClient client = new();

  var rateLimits = await client.Organization.RateLimits.List(new()
  {
      GroupType = GroupType.Batch
  });

  // Automatically fetches more pages as needed.
  await foreach (var entry in rateLimits.Paginate())
  {
      var models = entry.Models is null ? "" : $" ({string.Join(", ", entry.Models)})";
      Console.WriteLine($"{entry.Group.Type.Raw()}{models}");
      foreach (var limit in entry.Limits)
      {
          Console.WriteLine($"  {limit.Type}: {limit.Value}");
      }
  }
  ```

  ```go Go
  package main

  import (
  	"context"
  	"fmt"
  	"log"
  	"strings"

  	"github.com/anthropics/anthropic-sdk-go/v2"
  )

  func main() {
  	client := anthropic.NewClient()

  	rateLimits := client.Organization.RateLimits.ListAutoPaging(context.Background(), anthropic.OrganizationRateLimitListParams{
  		GroupType: anthropic.OrganizationRateLimitListParamsGroupTypeBatch,
  	})

  	// Automatically fetches more pages as needed.
  	for rateLimits.Next() {
  		entry := rateLimits.Current()
  		models := ""
  		if len(entry.Models) > 0 {
  			models = fmt.Sprintf(" (%s)", strings.Join(entry.Models, ", "))
  		}
  		fmt.Printf("%s%s\n", entry.Group.Type, models)
  		for _, limit := range entry.Limits {
  			fmt.Printf("  %s: %d\n", limit.Type, limit.Value)
  		}
  	}
  	if err := rateLimits.Err(); err != nil {
  		log.Fatal(err)
  	}
  }
  ```

  ```java Java
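  import com.anthropic.client.AnthropicClient;
  import com.anthropic.client.okhttp.AnthropicOkHttpClient;
  import com.anthropic.models.organization.ratelimits.RateLimitListParams;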

  void main() {
      AnthropicClient client = AnthropicOkHttpClient.fromEnv();

      var params = RateLimitListParams.builder()
          .groupType(RateLimitListParams.GroupType.BATCH)
          .build();
      var rateLimits = client.organization().rateLimits().list(params);

      // Automatically fetches more pages as needed.
      for (var entry : rateLimits.autoPager()) {
          var models = entry.models()
              .map(modelIds -> " (" + String.join(", ", modelIds) + ")")
              .orElse("");
          IO.println(entry.group().type().asString() + models);
          for (var limit : entry.limits()) {
              IO.println("  " + limit.type() + ": " + limit.value());
          }
      }
  }
  ```

  ```php PHP
  use Anthropic\Client;
  use Anthropic\Organization\RateLimits\RateLimitListParams\GroupType;
  // ...

  $client = new Client();

  $rateLimits = $client->organization->rateLimits->list(
      groupType: GroupType::BATCH,
  );

  // Reads only the first page, which holds every entry when `limit` is omitted.
  foreach ($rateLimits->data as $entry) {
      $models = $entry->models ? ' (' . implode(', ', $entry->models) . ')' : '';
      echo "{$entry->group->type}{$models}\n";
      foreach ($entry->limits as $limit) {
          echo "  {$limit->type}: {$limit->value}\n";
      }
  }
  ```

  ```ruby Ruby
  require "anthropic"

  client = Anthropic::Client.new

  rate_limits = client.organization.rate_limits.list(group_type: :batch)

  # Reads only the first page, which holds every entry when `limit` is omitted.
  rate_limits.data.each do |entry|
    models = entry.models ? " (#{entry.models.join(", ")})" : ""
    puts "#{entry.group.type}#{models}"
    entry.limits.each do |limit|
      puts "  #{limit.type}: #{limit.value}"
    end
  end
  ```

  ```rust Rust
  use anthropic::{
      Client,
      types::organization::rate_limits::{RateLimitListGroupType, RateLimitListParams},
  };

  #[tokio::main]
  async fn main() -> anthropic::Result<()> {
      let client = Client::from_env()?;

      let params = RateLimitListParams::new().group_type(RateLimitListGroupType::Batch);
      let mut rate_limits = client
          .organization()
          .rate_limits()
          .list(params)
          .auto_pager();

      // Automatically fetches more pages as needed.
      while let Some(entry) = rate_limits.try_next().await? {
          let group = entry.group.kind();
          match entry.models {
              Some(models) => println!("{group} ({})", models.join(", ")),
              None => println!("{group}"),
          }
          for limit in entry.limits {
              println!("  {}: {}", limit.limit_type, limit.value);
          }
      }
      Ok(())
  }
  ```
</CodeGroup>

Valid values are `model_group`, `batch`, `token_count`, `files`, `skills`, and `web_search`. The `token_count`, `files`, and `skills` values return an empty `data` list, because neither list endpoint returns the limits for the Token Counting API, the Files API, or the Skills API.

## Pagination

Both list endpoints accept optional `limit` and `page` query parameters and return a `next_page` field. `limit` ranges from 1 to 1,000. If you omit it, the response contains every remaining entry and `next_page` is `null`. If `limit` cuts the list short, `next_page` holds a cursor: pass it as `page`, with the same filters, to get the next entries. Repeat until `next_page` is `null` so that your client gets every entry.
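
For a client that calls the HTTP API directly, the loop might look like the following minimal sketch. The URL and headers match the cURL examples on this page; `fetch_page` and `iter_entries` are hypothetical helpers, and error handling is omitted.

```python
import json
import os
import urllib.parse
import urllib.request

URL = "https://api.anthropic.com/v1/organizations/rate_limits"


def fetch_page(params):
    """Hypothetical helper: request one page and return the parsed JSON body."""
    request = urllib.request.Request(
        f"{URL}?{urllib.parse.urlencode(params)}",
        headers={
            "x-api-key": os.environ["ANTHROPIC_API_KEY"],
            "anthropic-version": "2026-10-21",
        },
    )
    with urllib.request.urlopen(request) as response:
        return json.load(response)


def iter_entries(fetch, **filters):
    """Hypothetical helper: yield every entry until next_page is null."""
    params = dict(filters)
    while True:
        body = fetch(params)
        yield from body["data"]
        if body["next_page"] is None:
            return
        # Keep the same filters and add the cursor for the next request.
        params = {**filters, "page": body["next_page"]}
```

For example, `list(iter_entries(fetch_page, group_type="model_group", limit=100))` collects every model group entry, 100 at a time. Passing the fetch function as an argument lets you test the loop without network access.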

## Frequently asked questions

### Which model strings appear in the `models` list?

Every model ID and alias that counts against the group, including dated IDs (such as `claude-sonnet-4-5-20250929`) and undated aliases (such as `claude-sonnet-4-5`). Look up any model string you pass to the Messages API and you’ll find it in exactly one `model_group` entry.

The list covers the models your organization has access to, so it can differ among organizations.
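
Because each model string belongs to one group, a gateway can build a lookup table once and reuse it for each request. This minimal sketch assumes `entries` is the parsed `data` list from the organization endpoint, where each entry has a top-level `id`; `index_models` is a hypothetical helper.

```python
def index_models(entries):
    """Hypothetical helper: map each model string to its entry's top-level id."""
    index = {}
    for entry in entries:
        # Non-model groups, such as batch, have models set to null.
        for model in entry["models"] or []:
            index[model] = entry["id"]
    return index


# Trimmed sample entries.
entries = [
    {"id": "rlt_016qriyigbdebqkzhMujdHkX",
     "models": ["claude-opus-4-5", "claude-opus-4-5-20251101"]},
    {"id": "rlt_01EyY8kq14eviKJPgepbgBH4", "models": None},
]

index = index_models(entries)
# The alias and the dated ID resolve to the same group.
print(index["claude-opus-4-5"] == index["claude-opus-4-5-20251101"])  # True
```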

### What does it mean if a group is missing from the workspace response?

By default, the workspace response lists only overrides, so a missing group has no workspace override and inherits the organization-level limit. Pass `include_inherited=true` to see inherited values on the workspace endpoint, or query the organization endpoint. With `include_inherited=true`, a group is missing only when it doesn’t apply to the workspace or the organization has no limit set for it.
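
One way to tell these cases apart is to compare the two workspace responses. In this minimal sketch, `classify_group` and its return labels are hypothetical, and the inputs are the parsed `data` lists from a default request and from an `include_inherited=true` request.

```python
def classify_group(rate_limit_id, default_data, inherited_data):
    """Hypothetical helper: explain how a group relates to the workspace."""
    if any(e["rate_limit_id"] == rate_limit_id for e in default_data):
        return "overridden"  # The default response lists only overrides.
    if any(e["rate_limit_id"] == rate_limit_id for e in inherited_data):
        return "inherited"
    return "not applicable or no organization limit"


OPUS = "rlt_01NwFawrTvAijwqn8AjKVBPS"
BATCH = "rlt_01EyY8kq14eviKJPgepbgBH4"
default_data = [{"rate_limit_id": OPUS}]
inherited_data = [{"rate_limit_id": OPUS}, {"rate_limit_id": BATCH}]

print(classify_group(OPUS, default_data, inherited_data))   # overridden
print(classify_group(BATCH, default_data, inherited_data))  # inherited
```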

### Can you update rate limits with this API?

**For a workspace:** Yes. The [Set Workspace Rate Limits](https://platform.claude.com/docs/en/api/organization/workspaces/rate_limits/update) endpoint sets or clears a workspace’s overrides for one rate limit group. As `rate_limit_id`, pass the top-level `id` of the matching entry in the [organization endpoint’s response](https://platform.claude.com/docs/en/manage-claude/rate-limits-api#list-all-organization-rate-limits), not the `rlg_`-prefixed `id` inside its `group`. The lower of the workspace override and the organization-level limit applies, and a change takes effect within about an hour. For the request body and an example, see [Set workspace rate limits](https://platform.claude.com/docs/en/manage-claude/rate-limits-api#set-workspace-rate-limits). You can also set workspace rate limits on the [Rate limits page in the Claude Console](https://platform.claude.com/spending/rate-limits?workspace=default): select the workspace from the **Workspace** dropdown menu, then click **Edit** next to a model.

**For an organization:** No. To request higher limits, see [Requesting higher limits](https://platform.claude.com/docs/en/api/rate-limits#requesting-higher-limits).

## See also

* [Rate limits](https://platform.claude.com/docs/en/api/rate-limits)
* [Admin API](https://platform.claude.com/docs/en/manage-claude/admin-api)
* [Admin API reference](https://platform.claude.com/docs/en/api/organization)
* [Workspaces](https://platform.claude.com/docs/en/manage-claude/workspaces)
* [Usage and Cost Analytics API](https://platform.claude.com/docs/en/manage-claude/usage-cost-analytics-api)