---
title: Spend Limits API
url: https://platform.claude.com/docs/en/manage-claude/spend-limits-api
description: Set a spend limit on each Claude Enterprise member, see where each member's spend limit is inherited from, and review or act on members' requests for a higher limit.
---

The Spend Limits API lets you set a spend limit on each Claude Enterprise member, see where each member’s spend limit is inherited from, and review or act on members’ requests for a higher limit.

For per-user and time-bucketed usage and cost *reporting*, see [Analytics APIs](https://platform.claude.com/docs/en/manage-claude/analytics-api) or the [Usage and Cost Analytics API](https://platform.claude.com/docs/en/manage-claude/usage-cost-analytics-api).

<Check>
  **Enterprise Admin API key required**

  These endpoints require an Enterprise Admin API key. `GET` endpoints need the `read:spend_limits` scope, and `POST` and `DELETE` endpoints need the `write:spend_limits` scope.
</Check>

Your primary owner creates the key in claude.ai and selects its scopes. See [Create a key for a Claude Enterprise organization](https://platform.claude.com/docs/en/manage-claude/admin-api-keys#create-a-key-for-a-claude-enterprise-organization) on the Admin API keys and tokens page. In a cURL request, pass the key in the `x-api-key` header, together with the `anthropic-version` header ([API versions](https://platform.claude.com/docs/en/api/versioning)).

<Note>
  The Spend Limits API is available to Claude Enterprise organizations only. It is not available to Claude Platform (Claude Console) organizations.
</Note>

## Overview

The API exposes eight endpoints across two resources:

| Resource | Endpoints | Use for |
| ----- | ----- | ----- |
| **Spend limits** | `GET /v1/organizations/spend_limits/effective`<br />`GET /v1/organizations/spend_limits/{spend_limit_id}`<br />`POST /v1/organizations/spend_limits`<br />`DELETE /v1/organizations/spend_limits/{spend_limit_id}` | Read each member’s effective spend limit and period-to-date spend; set or clear a per-user override. |
| **Spend limit increase requests** | `GET /v1/organizations/spend_limit_increase_requests`<br />`GET /v1/organizations/spend_limit_increase_requests/{id}`<br />`POST /v1/organizations/spend_limit_increase_requests/{id}/approve`<br />`POST /v1/organizations/spend_limit_increase_requests/{id}/deny` | List members’ requests for a higher spend limit, with the context needed to decide; approve or deny each request. |

## Prerequisites

Your organization must be on a Claude Enterprise plan. See [How am I billed for my Enterprise plan?](https://support.claude.com/en/articles/11526368) to find out whether your plan is usage-based or seat-based.

* **Usage-based Enterprise plans:** You don’t need to set up [usage credits](https://support.claude.com/en/articles/12005970).
* **Seat-based Enterprise plans:** Turn on usage credits in [claude.ai Organization settings](https://claude.ai/admin-settings/usage). The toggle is labeled **Turn on usage credits** or **Enable extra usage**. For the steps, see [Manage usage credits for Team and seat-based Enterprise plans](https://support.claude.com/en/articles/12005970). If you can’t turn on the toggle, ask your primary owner, an organization owner, or your Anthropic account team for help.

The `ant` CLI exposes these endpoints under `ant beta:organization:spend-limits`, and the SDKs expose them under the following paths:

* **Python, Ruby:** `client.beta.organization.spend_limits`
* **TypeScript:** `client.beta.organization.spendLimits`
* **C#, Go:** `client.Beta.Organization.SpendLimits`
* **Java:** `client.beta().organization().spendLimits()`
* **PHP:** `$client->beta->organization->spendLimits`
* **Rust:** `client.beta().organization().spend_limits()`

The SDKs and the CLI send the `anthropic-version` header for you. The examples read the Admin API key from the `ANTHROPIC_API_KEY` environment variable. The SDKs and the CLI also fetch additional pages as you iterate through the results, so `limit` sets the page size, not the total number of results (see [Pagination](https://platform.claude.com/docs/en/manage-claude/spend-limits-api#pagination)).

## Quick start

List every member’s effective monthly spend limit and period-to-date spend:

<CodeGroup>
  ```bash cURL
  curl "https://api.anthropic.com/v1/organizations/spend_limits/effective?limit=20" \
    -H "x-api-key: $ANTHROPIC_API_KEY" \
    -H "anthropic-version: 2026-10-21"
  ```

  ```bash CLI
  ant beta:organization:spend-limits:effective list --limit 20
  ```

  ```python Python
  import anthropic

  client = anthropic.Anthropic()

  effective_limits = client.beta.organization.spend_limits.effective.list(limit=20)

  for effective_limit in effective_limits:
      scope = effective_limit.scope
      if scope.type == "user":
          amount = effective_limit.amount or "unlimited"
          print(f"{scope.user_id}: {effective_limit.period_to_date_spend} of {amount}")
  ```

  ```typescript TypeScript
  import Anthropic from "@anthropic-ai/sdk";

  const client = new Anthropic();

  const effectiveLimits = await client.beta.organization.spendLimits.effective.list({
    limit: 20
  });

  for await (const effectiveLimit of effectiveLimits) {
    const { scope } = effectiveLimit;
    if (scope.type === "user") {
      const amount = effectiveLimit.amount ?? "unlimited";
      console.log(`${scope.user_id}: ${effectiveLimit.period_to_date_spend} of ${amount}`);
    }
  }
  ```

  ```csharp C#
  using Anthropic;

  AnthropicClient client = new();

  var page = await client.Beta.Organization.SpendLimits.Effective.List(
      new() { Limit = 20 }
  );

  await foreach (var effectiveLimit in page.Paginate())
  {
      if (effectiveLimit.Scope.TryPickBetaSpendLimitUser(out var userScope))
      {
          var amount = effectiveLimit.Amount ?? "unlimited";
          Console.WriteLine($"{userScope.UserID}: {effectiveLimit.PeriodToDateSpend} of {amount}");
      }
  }
  ```

  ```go Go
  client := anthropic.NewClient()

  effectiveLimits := client.Beta.Organization.SpendLimits.Effective.ListAutoPaging(context.Background(), anthropic.BetaOrganizationSpendLimitEffectiveListParams{
  	Limit: anthropic.Int(20),
  })

  for effectiveLimits.Next() {
  	effectiveLimit := effectiveLimits.Current()
  	if userScope, ok := effectiveLimit.Scope.AsAny().(anthropic.BetaSpendLimitUserScope); ok {
  		amount := effectiveLimit.Amount
  		if !effectiveLimit.JSON.Amount.Valid() {
  			amount = "unlimited"
  		}
  		fmt.Printf("%s: %s of %s\n", userScope.UserID, effectiveLimit.PeriodToDateSpend, amount)
  	}
  }
  if err := effectiveLimits.Err(); err != nil {
  	log.Fatal(err)
  }
  ```

  ```java Java
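  import com.anthropic.client.AnthropicClient;
  import com.anthropic.client.okhttp.AnthropicOkHttpClient;
  import com.anthropic.models.beta.organization.spendlimits.effective.EffectiveListParams;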

  void main() {
      AnthropicClient client = AnthropicOkHttpClient.fromEnv();

      var params = EffectiveListParams.builder()
          .limit(20)
          .build();
      var effectiveLimits = client.beta().organization().spendLimits().effective().list(params);

      for (var effectiveLimit : effectiveLimits.autoPager()) {
          var amount = effectiveLimit.amount().orElse("unlimited");
          effectiveLimit.scope().user().ifPresent(userScope ->
              IO.println(userScope.userId() + ": " + effectiveLimit.periodToDateSpend() + " of " + amount)
          );
      }
  }
  ```

  ```php PHP
  use Anthropic\Beta\Organization\SpendLimits\SpendLimitUserScope;
  use Anthropic\Client;
  // ...

  $client = new Client();

  $effectiveLimits = $client->beta->organization->spendLimits->effective->list(limit: 20);

  foreach ($effectiveLimits->pagingEachItem() as $effectiveLimit) {
      $scope = $effectiveLimit->scope;
      if ($scope instanceof SpendLimitUserScope) {
          $amount = $effectiveLimit->amount ?? 'unlimited';
          echo "{$scope->userID}: {$effectiveLimit->periodToDateSpend} of {$amount}\n";
      }
  }
  ```

  ```ruby Ruby
  require "anthropic"

  client = Anthropic::Client.new

  page = client.beta.organization.spend_limits.effective.list(limit: 20)

  page.auto_paging_each do |effective_limit|
    scope = effective_limit.scope
    if scope.is_a?(Anthropic::Models::Beta::Organization::BetaSpendLimitUserScope)
      amount = effective_limit.amount || "unlimited"
      puts "#{scope.user_id}: #{effective_limit.period_to_date_spend} of #{amount}"
    end
  end
  ```

  ```rust Rust
  // cargo add anthropic --features admin
  let client = Client::from_env()?;

  let params = EffectiveListParams::new().limit(20);
  let mut effective_limits = client
      .beta()
      .organization()
      .spend_limits()
      .effective()
      .list(params)
      .auto_pager();

  while let Some(effective_limit) = effective_limits.try_next().await? {
      if let BetaSpendSummaryScope::User(scope) = effective_limit.scope {
          let spend = effective_limit.period_to_date_spend;
          let amount = effective_limit.amount.as_deref().unwrap_or("unlimited");
          println!("{}: {spend} of {amount}", scope.user_id);
      }
  }
  ```
</CodeGroup>

## Key concepts

### The spend limit hierarchy

Each member’s spend is capped by an **effective spend limit**, which is resolved from a hierarchy of scope levels. When a member has no per-user override, they inherit the spend limit configured for their group (if your organization uses group-based limits), their seat tier, or the organization-wide default. A group spend limit is a per-member default: each member who inherits it is checked against their own spend, not against a pooled group budget.

Reading `GET /v1/organizations/spend_limits/effective` returns every current member with their resolved effective spend limit, where that limit was resolved from (`source`), and their period-to-date spend. Setting a per-user override with `POST /v1/organizations/spend_limits` pins a member to a specific spend limit regardless of what they would otherwise inherit. Deleting the override returns them to the inherited spend limit (or leaves them unlimited if none exists).

The `source` field on each member’s row tells you which level their spend limit resolved from: `user` (a per-user override), `seat_tier`, `rbac_group`, or `organization`. Treat scope types as an open set; fall through on unknown values rather than failing.
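
The API resolves the hierarchy for you. This is a minimal sketch with a hypothetical helper name (`describe_source`). A per-user override always wins; rely on the returned `source` for the actual result.

```python
def describe_source(source):
    """Hypothetical helper: label a row's `source` without failing on new types."""
    kind = source.get("type")
    if kind == "user":
        return "per-user override"
    if kind == "seat_tier":
        return f"seat tier ({source.get('seat_tier', 'unknown')})"
    if kind == "rbac_group":
        return "group default"
    if kind == "organization":
        return "organization default"
    # Scope types are an open set, so fall through instead of raising.
    return f"other ({kind})"
```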

### Period

`period` is the recurring window over which the spend limit is enforced and spend resets. A spend limit is identified by its `(scope, period)` pair. The only supported period is `monthly`; monthly spend resets at 00:00 UTC on the first of each calendar month. Treat `period` as an open set.
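
If you want to show members when their spend resets, you could compute the boundary locally. A minimal sketch, where `next_reset` is a hypothetical helper that assumes a timezone-aware input:

```python
from datetime import datetime, timezone


def next_reset(period, now):
    """Hypothetical helper: next reset instant, or None for an unknown period."""
    if period != "monthly":
        return None  # `period` is an open set; don't guess at new values.
    # Convert first, because the boundary is defined in UTC, not local time.
    now = now.astimezone(timezone.utc)
    if now.month == 12:
        year, month = now.year + 1, 1
    else:
        year, month = now.year, now.month + 1
    return datetime(year, month, 1, tzinfo=timezone.utc)
```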

### Amounts and currency

All monetary values are strings in **minor units of the organization’s billing currency** (cents, for USD). For example, `"50000"` represents $500.00 USD. To display a USD value in dollars, parse it as a decimal and divide by 100; avoid binary floating-point, which can lose precision on large values.
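
One way to do the conversion is sketched here with Python’s `decimal` module. The `format_usd` name is hypothetical, and the sketch assumes USD (100 minor units per dollar) and half-up rounding for display.

```python
from decimal import ROUND_HALF_UP, Decimal


def format_usd(minor_units):
    """Hypothetical helper: format a minor-unit string as US dollars."""
    # Assumption: USD, so one dollar is 100 minor units.
    dollars = Decimal(minor_units) / 100
    # Assumption: round half-up to whole cents, for display only.
    rounded = dollars.quantize(Decimal("0.01"), rounding=ROUND_HALF_UP)
    return f"${rounded:,}"


print(format_usd("50000"))  # $500.00
print(format_usd("41280.125"))  # $412.80
```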

`amount` is **nullable**. In a member’s effective row, `null` means **unlimited** (no spend limit) and `"0"` means the member cannot use Claude beyond their plan’s included usage. On a configured spend-limit row (as returned by `GET /v1/organizations/spend_limits/{id}`), `null` only means no numeric spend limit is set; read the member’s effective row to distinguish unlimited from included-usage-only.
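
Because `null` and `"0"` mean opposite things on an effective row, it helps to test for them separately. A minimal sketch; the function name and the returned labels are hypothetical, and it applies only to effective rows.

```python
from decimal import Decimal


def classify_effective_amount(amount):
    """Hypothetical helper: interpret `amount` from an *effective* row."""
    if amount is None:
        return "unlimited"  # JSON null: no spend limit applies.
    if Decimal(amount) == 0:
        return "included usage only"  # No spend beyond the plan's included usage.
    return "capped"
```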

`period_to_date_spend` is the member’s spend accrued since the start of the current `period`, in the same minor-unit format; it might include a fractional part (for example, `"41280.125"`). It might read as `"0"` if the spend reading is temporarily unavailable; treat it as informational, not transactional.

### Increase request lifecycle

A **spend limit increase request** is created when a member clicks **Request more usage** in claude.ai. Requests are not created through this API. A request’s `status` is one of:

| Status | Meaning |
| ----- | ----- |
| `pending` | Awaiting admin action. The request normally carries a live `spend_summary` so you can see the member’s current effective spend limit and period-to-date spend while deciding; `spend_summary` might be `null` if it could not be computed. |
| `approved` | The request was resolved with approval: either an admin approved it explicitly, another admin action raised the member’s spend limit, or Anthropic support raised a spend limit on the organization’s behalf. `spend_summary` is `null`. |
| `denied` | An admin declined the request. `spend_summary` is `null`. The member can send a new request right away; only a `pending` request blocks a new one. An admin can still raise the member’s spend limit directly at any time. |

Both `approved` and `denied` are terminal. A member has at most one `pending` request at a time.
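
An automated review queue might sort requests by these rules before acting on them. A minimal sketch, with a hypothetical `triage` function and hypothetical labels, that treats a missing `spend_summary` on a pending request as a case for manual review:

```python
TERMINAL_STATUSES = {"approved", "denied"}


def triage(request):
    """Hypothetical helper: decide how to route an increase request."""
    status = request["status"]
    if status in TERMINAL_STATUSES:
        return "resolved"  # Terminal: nothing left to approve or deny.
    if status != "pending":
        return "unknown status"  # Defensive fallback for unexpected values.
    if request.get("spend_summary") is None:
        return "pending, no spend context"  # The summary could not be computed.
    return "pending, ready to decide"
```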

Approving with `POST /v1/organizations/spend_limit_increase_requests/{id}/approve` writes the same per-user spend limit row that `POST /v1/organizations/spend_limits` writes. Setting a spend limit directly does **not** transition a pending request; use the approve endpoint to resolve a request.

By default, Anthropic emails the member when their request is approved or denied. Pass `suppress_notification: true` on approve or deny to suppress that email (for example, when your own system notifies the member).
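
As a rough illustration, a silent denial could be built as follows with the standard library. This sketch assumes `suppress_notification` is sent as a JSON body field; `build_deny_request` is a hypothetical helper, so check the API reference for the full request schema.

```python
import json
import urllib.request

BASE_URL = "https://api.anthropic.com/v1/organizations"


def build_deny_request(request_id, api_key, suppress_notification=False):
    """Hypothetical helper: build (but do not send) a deny request."""
    # Assumption: suppress_notification is a JSON body field.
    body = json.dumps({"suppress_notification": suppress_notification})
    return urllib.request.Request(
        f"{BASE_URL}/spend_limit_increase_requests/{request_id}/deny",
        data=body.encode("utf-8"),
        headers={
            "content-type": "application/json",
            "x-api-key": api_key,
            "anthropic-version": "2026-10-21",
        },
        method="POST",
    )
```

Passing the result to `urllib.request.urlopen` would send it; the key needs the `write:spend_limits` scope.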

## Versioning

Send the `anthropic-version` header on every request; see [API versions](https://platform.claude.com/docs/en/api/versioning) for the available versions.

## Rate limiting

All eight endpoints share a single per-organization limit of **60 requests per minute**. Requests over the limit return **429 Too Many Requests**.
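
If you call the endpoints over raw HTTP, one common approach is to retry 429 responses with exponential backoff. A minimal sketch: `call_with_backoff`, the `send` callable, and the retry settings are all assumptions, not values the API prescribes.

```python
import time


def call_with_backoff(send, max_attempts=5, base_delay=1.0, sleep=time.sleep):
    """Hypothetical helper: `send()` is assumed to return (status, body)."""
    for attempt in range(max_attempts):
        status, body = send()
        if status != 429:
            return status, body
        if attempt < max_attempts - 1:
            # Double the wait after each 429: 1s, 2s, 4s, ... by default.
            sleep(base_delay * 2**attempt)
    raise RuntimeError(f"still rate limited after {max_attempts} attempts")
```

Because the limit is shared across the organization, pacing bulk jobs at or below one request per second (60 per minute) reduces the need for retries.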

## Pagination

`GET /v1/organizations/spend_limits/effective` and `GET /v1/organizations/spend_limit_increase_requests` are paginated with an **opaque cursor**. The first request returns up to `limit` rows plus a `next_page` cursor; pass that cursor unchanged as the `page` parameter on the next request, and repeat until `next_page` is `null`.

**Do not change query parameters mid-sequence.** Cursors are bound to the filters that issued them. If you change `user_ids[]`, `period[]`, `status[]`, or `actor_ids[]` and pass an old cursor, the API returns a 400 error with the message *“cursor does not match current query parameters”*. Start a new sequence from the first page instead.
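
If you aren’t using an SDK, the cursor loop can be sketched as follows. Here `fetch_page` is a hypothetical callable, assumed to send the `GET` request with the given query parameters and return the parsed JSON body.

```python
def paginate(fetch_page, filters):
    """Hypothetical helper: yield every row across all pages."""
    # Copy the filters once so every request in the sequence uses the same ones.
    fixed_filters = dict(filters)
    cursor = None
    while True:
        params = dict(fixed_filters)
        if cursor is not None:
            params["page"] = cursor  # Pass the opaque cursor unchanged.
        body = fetch_page(params)
        yield from body["data"]
        cursor = body.get("next_page")
        if cursor is None:
            return  # A null next_page marks the last page.
```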

## Serializing list parameters

List parameters use bracket notation: repeat the parameter name with `[]` for each value.

```text wrap
user_ids[]=user_01AbCdEfGh&user_ids[]=user_01JkLmNoPq
```
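
To build this query string by hand, you could repeat each list key and leave the brackets unescaped. A minimal sketch using `urllib.parse.urlencode`; `encode_query` is a hypothetical helper.

```python
from urllib.parse import urlencode


def encode_query(params):
    """Hypothetical helper: expand list values into repeated `name[]` pairs."""
    pairs = []
    for name, value in params.items():
        if isinstance(value, (list, tuple)):
            pairs.extend((f"{name}[]", item) for item in value)
        else:
            pairs.append((name, value))
    # safe="[]" keeps the brackets literal instead of percent-encoding them.
    return urlencode(pairs, safe="[]")


print(encode_query({"status": ["pending"], "limit": 50}))
# status[]=pending&limit=50
```

With cURL, pass `-g` so that the brackets aren’t interpreted as a URL glob pattern.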

## Error responses

Error responses follow the standard shape documented in [Claude API errors](https://platform.claude.com/docs/en/api/errors). Quote the `request_id` from the response body when contacting support.
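
Logging the `request_id` with every failure makes it easy to quote later. A minimal sketch, assuming the standard shape (an `error` object with `type` and `message`, plus a top-level `request_id`); `summarize_error` is a hypothetical helper.

```python
import json


def summarize_error(status, raw_body):
    """Hypothetical helper: build a one-line log message for a failed request."""
    try:
        body = json.loads(raw_body)
    except json.JSONDecodeError:
        return f"HTTP {status}: non-JSON response"
    # Assumption: standard error shape with `error.type` and `error.message`.
    error = body.get("error") or {}
    error_type = error.get("type", "unknown_error")
    message = error.get("message", "")
    request_id = body.get("request_id", "unavailable")
    return f"HTTP {status} {error_type}: {message} (request_id: {request_id})"
```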

## Spend limits

### List each member’s effective spend limit

`GET /v1/organizations/spend_limits/effective` returns one row per current member, reflecting each member’s effective spend limit, its `source` in the scope hierarchy, and their `period_to_date_spend`. Requires the `read:spend_limits` scope.

For complete parameter details and response schemas, see [List effective spend limits](https://platform.claude.com/docs/en/api/beta/organization/spend_limits/effective/list) in the API reference.

<CodeGroup>
  ```bash cURL
  curl "https://api.anthropic.com/v1/organizations/spend_limits/effective?limit=20" \
    -H "x-api-key: $ANTHROPIC_API_KEY" \
    -H "anthropic-version: 2026-10-21"
  ```

  ```bash CLI
  ant beta:organization:spend-limits:effective list --limit 20
  ```

  ```python Python
  import anthropic

  client = anthropic.Anthropic()

  effective_limits = client.beta.organization.spend_limits.effective.list(limit=20)

  for effective_limit in effective_limits:
      scope = effective_limit.scope
      if scope.type == "user":
          amount = effective_limit.amount or "unlimited"
          print(f"{scope.user_id}: {effective_limit.period_to_date_spend} of {amount}")
  ```

  ```typescript TypeScript
  import Anthropic from "@anthropic-ai/sdk";

  const client = new Anthropic();

  const effectiveLimits = await client.beta.organization.spendLimits.effective.list({
    limit: 20
  });

  for await (const effectiveLimit of effectiveLimits) {
    const { scope } = effectiveLimit;
    if (scope.type === "user") {
      const amount = effectiveLimit.amount ?? "unlimited";
      console.log(`${scope.user_id}: ${effectiveLimit.period_to_date_spend} of ${amount}`);
    }
  }
  ```

  ```csharp C#
  using Anthropic;

  AnthropicClient client = new();

  var page = await client.Beta.Organization.SpendLimits.Effective.List(
      new() { Limit = 20 }
  );

  await foreach (var effectiveLimit in page.Paginate())
  {
      if (effectiveLimit.Scope.TryPickBetaSpendLimitUser(out var userScope))
      {
          var amount = effectiveLimit.Amount ?? "unlimited";
          Console.WriteLine($"{userScope.UserID}: {effectiveLimit.PeriodToDateSpend} of {amount}");
      }
  }
  ```

  ```go Go
  client := anthropic.NewClient()

  effectiveLimits := client.Beta.Organization.SpendLimits.Effective.ListAutoPaging(context.Background(), anthropic.BetaOrganizationSpendLimitEffectiveListParams{
  	Limit: anthropic.Int(20),
  })

  for effectiveLimits.Next() {
  	effectiveLimit := effectiveLimits.Current()
  	if userScope, ok := effectiveLimit.Scope.AsAny().(anthropic.BetaSpendLimitUserScope); ok {
  		amount := effectiveLimit.Amount
  		if !effectiveLimit.JSON.Amount.Valid() {
  			amount = "unlimited"
  		}
  		fmt.Printf("%s: %s of %s\n", userScope.UserID, effectiveLimit.PeriodToDateSpend, amount)
  	}
  }
  if err := effectiveLimits.Err(); err != nil {
  	log.Fatal(err)
  }
  ```

  ```java Java
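  import com.anthropic.client.AnthropicClient;
  import com.anthropic.client.okhttp.AnthropicOkHttpClient;
  import com.anthropic.models.beta.organization.spendlimits.effective.EffectiveListParams;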

  void main() {
      AnthropicClient client = AnthropicOkHttpClient.fromEnv();

      var params = EffectiveListParams.builder()
          .limit(20)
          .build();
      var effectiveLimits = client.beta().organization().spendLimits().effective().list(params);

      for (var effectiveLimit : effectiveLimits.autoPager()) {
          var amount = effectiveLimit.amount().orElse("unlimited");
          effectiveLimit.scope().user().ifPresent(userScope ->
              IO.println(userScope.userId() + ": " + effectiveLimit.periodToDateSpend() + " of " + amount)
          );
      }
  }
  ```

  ```php PHP
  use Anthropic\Beta\Organization\SpendLimits\SpendLimitUserScope;
  use Anthropic\Client;
  // ...

  $client = new Client();

  $effectiveLimits = $client->beta->organization->spendLimits->effective->list(limit: 20);

  foreach ($effectiveLimits->pagingEachItem() as $effectiveLimit) {
      $scope = $effectiveLimit->scope;
      if ($scope instanceof SpendLimitUserScope) {
          $amount = $effectiveLimit->amount ?? 'unlimited';
          echo "{$scope->userID}: {$effectiveLimit->periodToDateSpend} of {$amount}\n";
      }
  }
  ```

  ```ruby Ruby
  require "anthropic"

  client = Anthropic::Client.new

  page = client.beta.organization.spend_limits.effective.list(limit: 20)

  page.auto_paging_each do |effective_limit|
    scope = effective_limit.scope
    if scope.is_a?(Anthropic::Models::Beta::Organization::BetaSpendLimitUserScope)
      amount = effective_limit.amount || "unlimited"
      puts "#{scope.user_id}: #{effective_limit.period_to_date_spend} of #{amount}"
    end
  end
  ```

  ```rust Rust
  let client = Client::from_env()?;

  let params = EffectiveListParams::new().limit(20);
  let mut effective_limits = client
      .beta()
      .organization()
      .spend_limits()
      .effective()
      .list(params)
      .auto_pager();

  while let Some(effective_limit) = effective_limits.try_next().await? {
      if let BetaSpendSummaryScope::User(scope) = effective_limit.scope {
          let spend = effective_limit.period_to_date_spend;
          let amount = effective_limit.amount.as_deref().unwrap_or("unlimited");
          println!("{}: {spend} of {amount}", scope.user_id);
      }
  }
  ```
</CodeGroup>

```json
{
  "data": [
    {
      "scope": { "type": "user", "user_id": "user_01AbCdEfGh" },
      "actor": {
        "type": "user_actor",
        "user_id": "user_01AbCdEfGh",
        "name": "Jane Smith",
        "email_address": "jane@example.com",
        "deleted": false
      },
      "amount": "50000",
      "currency": "USD",
      "period": "monthly",
      "source": { "type": "seat_tier", "seat_tier": "enterprise_standard" },
      "spend_limit_id": "spl_01XyZaBcDeFgHiJkLmNoPq",
      "period_to_date_spend": "31402.5"
    }
  ],
  "next_page": "page_..."
}
```
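
Rows in this shape can be used to flag members who are close to their limit. A minimal sketch over the `data` array; the `near_limit` name and the 80% default threshold are assumptions.

```python
from decimal import Decimal


def near_limit(rows, threshold=Decimal("0.8")):
    """Hypothetical helper: return (user_id, fraction_used) at or above threshold."""
    flagged = []
    for row in rows:
        if row["scope"]["type"] != "user" or row["amount"] is None:
            continue  # Skip non-user scopes and unlimited members.
        limit = Decimal(row["amount"])
        if limit == 0:
            # Included usage only; treat a "0" cap as already at-limit.
            flagged.append((row["scope"]["user_id"], Decimal("1")))
            continue
        used = Decimal(row["period_to_date_spend"]) / limit
        if used >= threshold:
            flagged.append((row["scope"]["user_id"], used))
    return flagged
```

The member in the example response has used `31402.5 / 50000 = 0.62805` of their limit, so they would not be flagged at the default threshold.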

### Get a single spend limit

`GET /v1/organizations/spend_limits/{spend_limit_id}` returns one configured spend limit by ID. Use it to inspect the row that a `spend_limit_id` field references. Requires the `read:spend_limits` scope.

For complete parameter details and response schemas, see [Retrieve a spend limit](https://platform.claude.com/docs/en/api/beta/organization/spend_limits/retrieve) in the API reference.

<CodeGroup>
  ```bash cURL
  curl "https://api.anthropic.com/v1/organizations/spend_limits/spl_01AbCdEfGhIjKlMnOpQrSt" \
    -H "x-api-key: $ANTHROPIC_API_KEY" \
    -H "anthropic-version: 2026-10-21"
  ```

  ```bash CLI
  ant beta:organization:spend-limits retrieve \
    --spend-limit-id spl_01AbCdEfGhIjKlMnOpQrSt
  ```

  ```python Python
  import anthropic

  client = anthropic.Anthropic()

  spend_limit = client.beta.organization.spend_limits.retrieve(
      "spl_01AbCdEfGhIjKlMnOpQrSt"
  )

  amount = spend_limit.amount or "none"
  print(f"id: {spend_limit.id}")
  print(f"amount: {amount}")
  ```

  ```typescript TypeScript
  import Anthropic from "@anthropic-ai/sdk";

  const client = new Anthropic();

  const spendLimit = await client.beta.organization.spendLimits.retrieve(
    "spl_01AbCdEfGhIjKlMnOpQrSt"
  );

  const amount = spendLimit.amount ?? "none";
  console.log(`id: ${spendLimit.id}`);
  console.log(`amount: ${amount}`);
  ```

  ```csharp C#
  using Anthropic;

  AnthropicClient client = new();

  var spendLimit = await client.Beta.Organization.SpendLimits.Retrieve(
      "spl_01AbCdEfGhIjKlMnOpQrSt"
  );

  var amount = spendLimit.Amount ?? "none";
  Console.WriteLine($"id: {spendLimit.ID}");
  Console.WriteLine($"amount: {amount}");
  ```

  ```go Go
  client := anthropic.NewClient()

  spendLimit, err := client.Beta.Organization.SpendLimits.Get(context.Background(), "spl_01AbCdEfGhIjKlMnOpQrSt")
  if err != nil {
  	log.Fatal(err)
  }

  amount := spendLimit.Amount
  if !spendLimit.JSON.Amount.Valid() {
  	amount = "none"
  }

  fmt.Printf("id: %s\n", spendLimit.ID)
  fmt.Printf("amount: %s\n", amount)
  ```

  ```java Java
  import com.anthropic.client.AnthropicClient;
  import com.anthropic.client.okhttp.AnthropicOkHttpClient;

  void main() {
      AnthropicClient client = AnthropicOkHttpClient.fromEnv();

      var spendLimit = client.beta().organization().spendLimits()
          .retrieve("spl_01AbCdEfGhIjKlMnOpQrSt");

      var amount = spendLimit.amount().orElse("none");
      IO.println("id: " + spendLimit.id());
      IO.println("amount: " + amount);
  }
  ```

  ```php PHP
  use Anthropic\Client;

  $client = new Client();

  $spendLimit = $client->beta->organization->spendLimits->retrieve('spl_01AbCdEfGhIjKlMnOpQrSt');

  $amount = $spendLimit->amount ?? 'none';
  echo "id: {$spendLimit->id}\n";
  echo "amount: {$amount}\n";
  ```

  ```ruby Ruby
  require "anthropic"

  client = Anthropic::Client.new

  spend_limit = client.beta.organization.spend_limits.retrieve("spl_01AbCdEfGhIjKlMnOpQrSt")

  amount = spend_limit.amount || "none"
  puts "id: #{spend_limit.id}"
  puts "amount: #{amount}"
  ```

  ```rust Rust
  let client = Client::from_env()?;

  let spend_limit = client
      .beta()
      .organization()
      .spend_limits()
      .retrieve("spl_01AbCdEfGhIjKlMnOpQrSt")
      .await?;

  let amount = spend_limit.amount.as_deref().unwrap_or("none");
  println!("id: {}", spend_limit.id);
  println!("amount: {amount}");
  ```
</CodeGroup>

### Set a per-user override

`POST /v1/organizations/spend_limits` sets a per-user spend limit override. This is an upsert keyed on `(scope, period)`: setting a limit for a user and period that already has one overwrites it in place. This endpoint accepts only `scope.type: "user"`; seat-tier, group, and organization-level defaults are configured in claude.ai settings. Requires the `write:spend_limits` scope.

For complete parameter details and response schemas, see [Create a spend limit](https://platform.claude.com/docs/en/api/beta/organization/spend_limits/set) in the API reference.

<CodeGroup>
  ```bash cURL
  curl -X POST "https://api.anthropic.com/v1/organizations/spend_limits" \
    -H "content-type: application/json" \
    -H "x-api-key: $ANTHROPIC_API_KEY" \
    -H "anthropic-version: 2026-10-21" \
    -d '{
      "scope": {"type": "user", "user_id": "user_01AbCdEfGh"},
      "amount": "75000"
    }'
  ```

  ```bash CLI
  ant beta:organization:spend-limits set \
    --scope '{type: user, user_id: user_01AbCdEfGh}' \
    --amount 75000
  ```

  ```python Python
  import anthropic

  client = anthropic.Anthropic()

  spend_limit = client.beta.organization.spend_limits.set(
      scope={"type": "user", "user_id": "user_01AbCdEfGh"}, amount="75000"
  )

  print(f"id: {spend_limit.id}")
  print(f"amount: {spend_limit.amount}")
  ```

  ```typescript TypeScript
  import Anthropic from "@anthropic-ai/sdk";

  const client = new Anthropic();

  const spendLimit = await client.beta.organization.spendLimits.set({
    scope: { type: "user", user_id: "user_01AbCdEfGh" },
    amount: "75000"
  });

  console.log(`id: ${spendLimit.id}`);
  console.log(`amount: ${spendLimit.amount}`);
  ```

  ```csharp C#
  using Anthropic;
  using Anthropic.Models.Beta.Organization.SpendLimits;

  AnthropicClient client = new();

  var spendLimit = await client.Beta.Organization.SpendLimits.Set(
      new()
      {
          Scope = new BetaSpendLimitUserScope("user_01AbCdEfGh"),
          Amount = "75000",
      }
  );

  Console.WriteLine($"id: {spendLimit.ID}");
  Console.WriteLine($"amount: {spendLimit.Amount}");
  ```

  ```go Go
  client := anthropic.NewClient()

  spendLimit, err := client.Beta.Organization.SpendLimits.Set(context.Background(), anthropic.BetaOrganizationSpendLimitSetParams{
  	Scope: anthropic.BetaOrganizationSpendLimitSetParamsScopeUnion{
  		OfUser: &anthropic.BetaSpendLimitUserScopeParam{UserID: "user_01AbCdEfGh"},
  	},
  	Amount: anthropic.String("75000"),
  })
  if err != nil {
  	log.Fatal(err)
  }

  fmt.Printf("id: %s\n", spendLimit.ID)
  fmt.Printf("amount: %s\n", spendLimit.Amount)
  ```

  ```java Java
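  import com.anthropic.client.AnthropicClient;
  import com.anthropic.client.okhttp.AnthropicOkHttpClient;
  import com.anthropic.models.beta.organization.spendlimits.SpendLimitSetParams;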

  void main() {
      AnthropicClient client = AnthropicOkHttpClient.fromEnv();

      var params = SpendLimitSetParams.builder()
          .userScope("user_01AbCdEfGh")
          .amount("75000")
          .build();
      var spendLimit = client.beta().organization().spendLimits().set(params);

      IO.println("id: " + spendLimit.id());
      IO.println("amount: " + spendLimit.amount().orElseThrow());
  }
  ```

  ```php PHP
  use Anthropic\Beta\Organization\SpendLimits\SpendLimitUserScope;
  use Anthropic\Client;
  // ...

  $client = new Client();

  $spendLimit = $client->beta->organization->spendLimits->set(
      scope: SpendLimitUserScope::with(userID: 'user_01AbCdEfGh'),
      amount: '75000',
  );

  echo "id: {$spendLimit->id}\n";
  echo "amount: {$spendLimit->amount}\n";
  ```

  ```ruby Ruby
  require "anthropic"

  client = Anthropic::Client.new

  spend_limit = client.beta.organization.spend_limits.set(
    scope: { type: :user, user_id: "user_01AbCdEfGh" },
    amount: "75000"
  )

  puts "id: #{spend_limit.id}"
  puts "amount: #{spend_limit.amount}"
  ```

  ```rust Rust
  use anthropic::{
      Client,
      types::beta::organization::spend_limits::{SpendLimitSetParams, SpendLimitSetScope},
  };

  #[tokio::main]
  async fn main() -> anthropic::Result<()> {
      let client = Client::from_env()?;

      let params = SpendLimitSetParams::builder()
          .scope(SpendLimitSetScope::user("user_01AbCdEfGh"))
          .amount("75000")
          .build();
      let spend_limit = client
          .beta()
          .organization()
          .spend_limits()
          .set(params)
          .await?;

      println!("id: {}", spend_limit.id);
      println!(
          "amount: {}",
          spend_limit.amount.as_deref().unwrap_or("none")
      );
      Ok(())
  }
  ```
</CodeGroup>

```json
{
  "type": "spend_limit",
  "id": "spl_01RsTuVwXyZaBcDeFgHiJk",
  "created_at": "2026-05-11T10:02:44Z",
  "updated_at": "2026-05-11T10:02:44Z",
  "scope": { "type": "user", "user_id": "user_01AbCdEfGh" },
  "amount": "75000",
  "currency": "USD",
  "period": "monthly"
}
```
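
If your admins enter limits in dollars, convert them to a minor-unit string before building the request body. A minimal sketch, assuming USD and whole-cent limits; `override_body` is a hypothetical helper.

```python
from decimal import Decimal


def override_body(user_id, dollars):
    """Hypothetical helper: build the JSON body for a per-user override."""
    cents = Decimal(dollars) * 100  # Assumption: USD, 100 cents per dollar.
    # Assumption: limits are non-negative, whole-cent values.
    if cents < 0 or cents != cents.to_integral_value():
        raise ValueError("limit must be a non-negative, whole number of cents")
    return {
        "scope": {"type": "user", "user_id": user_id},
        "amount": str(int(cents)),  # Amounts are strings, not numbers.
    }
```

For example, `override_body("user_01AbCdEfGh", "750")` produces an `amount` of `"75000"`.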

### Remove a per-user override

`DELETE /v1/organizations/spend_limits/{spend_limit_id}` removes a per-user override, after which the member falls back to any inherited seat-tier, group, or organization default. Seat-tier, group, and organization-level rows cannot be deleted through this endpoint. Requires the `write:spend_limits` scope.

For complete parameter details and response schemas, see [Delete a spend limit](https://platform.claude.com/docs/en/api/beta/organization/spend_limits/delete) in the API reference.

<CodeGroup>
  ```bash cURL
  curl -X DELETE "https://api.anthropic.com/v1/organizations/spend_limits/spl_01RsTuVwXyZaBcDeFgHiJk" \
    -H "x-api-key: $ANTHROPIC_API_KEY" \
    -H "anthropic-version: 2026-10-21"
  ```

  ```bash CLI
  ant beta:organization:spend-limits delete \
    --spend-limit-id spl_01RsTuVwXyZaBcDeFgHiJk
  ```

  ```python Python
  import anthropic

  client = anthropic.Anthropic()

  deleted_spend_limit = client.beta.organization.spend_limits.delete(
      "spl_01RsTuVwXyZaBcDeFgHiJk"
  )

  print(f"id: {deleted_spend_limit.id}")
  ```

  ```typescript TypeScript
  import Anthropic from "@anthropic-ai/sdk";

  const client = new Anthropic();

  const deletedSpendLimit = await client.beta.organization.spendLimits.delete(
    "spl_01RsTuVwXyZaBcDeFgHiJk"
  );

  console.log(`id: ${deletedSpendLimit.id}`);
  ```

  ```csharp C#
  using Anthropic;

  AnthropicClient client = new();

  var deletedSpendLimit = await client.Beta.Organization.SpendLimits.Delete(
      "spl_01RsTuVwXyZaBcDeFgHiJk"
  );

  Console.WriteLine($"id: {deletedSpendLimit.ID}");
  ```

  ```go Go
  client := anthropic.NewClient()

  deletedSpendLimit, err := client.Beta.Organization.SpendLimits.Delete(context.Background(), "spl_01RsTuVwXyZaBcDeFgHiJk")
  if err != nil {
  	log.Fatal(err)
  }

  fmt.Printf("id: %s\n", deletedSpendLimit.ID)
  ```

  ```java Java
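  import com.anthropic.client.AnthropicClient;
  import com.anthropic.client.okhttp.AnthropicOkHttpClient;

  void main() {
      AnthropicClient client = AnthropicOkHttpClient.fromEnv();

      var deletedSpendLimit = client.beta().organization().spendLimits()
          .delete("spl_01RsTuVwXyZaBcDeFgHiJk");

      IO.println("id: " + deletedSpendLimit.id());
  }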
  ```

  ```php PHP
  use Anthropic\Client;

  $client = new Client();

  $deletedSpendLimit = $client->beta->organization->spendLimits->delete('spl_01RsTuVwXyZaBcDeFgHiJk');

  echo "id: {$deletedSpendLimit->id}\n";
  ```

  ```ruby Ruby
  require "anthropic"

  client = Anthropic::Client.new

  deleted_spend_limit = client.beta.organization.spend_limits.delete("spl_01RsTuVwXyZaBcDeFgHiJk")

  puts "id: #{deleted_spend_limit.id}"
  ```

  ```rust Rust
  let client = Client::from_env()?;

  let deleted_spend_limit = client
      .beta()
      .organization()
      .spend_limits()
      .delete("spl_01RsTuVwXyZaBcDeFgHiJk")
      .await?;

  println!("id: {}", deleted_spend_limit.spend_limit_id);
  ```
</CodeGroup>
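
Because only per-user overrides can be deleted, a cleanup job would first need to find them. A minimal sketch over effective rows, assuming that a row with `source.type` of `user` carries the override’s ID in `spend_limit_id`; `removable_override_ids` is a hypothetical helper.

```python
def removable_override_ids(rows):
    """Hypothetical helper: IDs of per-user overrides among effective rows."""
    ids = []
    for row in rows:
        source = row.get("source") or {}
        # Inherited rows (seat tier, group, organization) cannot be deleted here.
        if source.get("type") != "user":
            continue
        # Assumption: spend_limit_id points at the override itself.
        if row.get("spend_limit_id"):
            ids.append(row["spend_limit_id"])
    return ids
```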

## Spend limit increase requests

### List increase requests

`GET /v1/organizations/spend_limit_increase_requests` lists requests, most recent first. Filter by `status[]` (`pending`, `approved`, `denied`) and `actor_ids[]`. The list excludes requests whose requester is no longer a member of the organization. Requires the `read:spend_limits` scope.

For complete parameter details and response schemas, see [List spend limit increase requests](https://platform.claude.com/docs/en/api/beta/organization/spend_limits/increase_requests/list) in the API reference.

<CodeGroup>
  ```bash cURL
  curl -g "https://api.anthropic.com/v1/organizations/spend_limit_increase_requests?status[]=pending&limit=50" \
    -H "x-api-key: $ANTHROPIC_API_KEY" \
    -H "anthropic-version: 2026-10-21"
  ```

  ```bash CLI
  ant beta:organization:spend-limits:increase-requests list \
    --status pending \
    --limit 50
  ```

  ```python Python
  import anthropic

  client = anthropic.Anthropic()

  increase_requests = client.beta.organization.spend_limits.increase_requests.list(
      status=["pending"], limit=50
  )

  for increase_request in increase_requests:
      print(f"{increase_request.id}: {increase_request.status}")
  ```

  ```typescript TypeScript
  import Anthropic from "@anthropic-ai/sdk";

  const client = new Anthropic();

  const increaseRequests = await client.beta.organization.spendLimits.increaseRequests.list({
    status: ["pending"],
    limit: 50
  });

  for await (const increaseRequest of increaseRequests) {
    console.log(`${increaseRequest.id}: ${increaseRequest.status}`);
  }
  ```

  ```csharp C#
  using Anthropic.Models.Beta.Organization.SpendLimits.IncreaseRequests;

  AnthropicClient client = new();

  var page = await client.Beta.Organization.SpendLimits.IncreaseRequests.List(
      new() { Status = [BetaSpendLimitIncreaseRequestStatus.Pending], Limit = 50 }
  );

  await foreach (var increaseRequest in page.Paginate())
  {
      Console.WriteLine($"{increaseRequest.ID}: {increaseRequest.Status.Raw()}");
  }
  ```

  ```go Go
  client := anthropic.NewClient()

  increaseRequests := client.Beta.Organization.SpendLimits.IncreaseRequests.ListAutoPaging(context.Background(), anthropic.BetaOrganizationSpendLimitIncreaseRequestListParams{
  	Status: []anthropic.BetaSpendLimitIncreaseRequestStatus{anthropic.BetaSpendLimitIncreaseRequestStatusPending},
  	Limit:  anthropic.Int(50),
  })

  for increaseRequests.Next() {
  	increaseRequest := increaseRequests.Current()
  	fmt.Printf("%s: %s\n", increaseRequest.ID, increaseRequest.Status)
  }
  if err := increaseRequests.Err(); err != nil {
  	log.Fatal(err)
  }
  ```

  ```java Java
  import com.anthropic.models.beta.organization.spendlimits.increaserequests.BetaSpendLimitIncreaseRequestStatus;
  import com.anthropic.models.beta.organization.spendlimits.increaserequests.IncreaseRequestListParams;

  void main() {
      AnthropicClient client = AnthropicOkHttpClient.fromEnv();

      var params = IncreaseRequestListParams.builder()
          .addStatus(BetaSpendLimitIncreaseRequestStatus.PENDING)
          .limit(50)
          .build();
      var increaseRequests = client.beta().organization().spendLimits().increaseRequests().list(params);

      for (var increaseRequest : increaseRequests.autoPager()) {
          IO.println(increaseRequest.id() + ": " + increaseRequest.status().asString());
      }
  }
  ```

  ```php PHP
  $client = new Client();

  $increaseRequests = $client->beta->organization->spendLimits->increaseRequests->list(
      status: ['pending'],
      limit: 50,
  );

  foreach ($increaseRequests->pagingEachItem() as $increaseRequest) {
      echo "{$increaseRequest->id}: {$increaseRequest->status}\n";
  }
  ```

  ```ruby Ruby
  require "anthropic"

  client = Anthropic::Client.new

  page = client.beta.organization.spend_limits.increase_requests.list(status: [:pending], limit: 50)

  page.auto_paging_each do |increase_request|
    puts "#{increase_request.id}: #{increase_request.status}"
  end
  ```

  ```rust Rust
  use anthropic::{
      Client,
      types::beta::organization::spend_limits::increase_requests::{
          BetaSpendLimitIncreaseRequestStatus, IncreaseRequestListParams,
      },
  };

  #[tokio::main]
  async fn main() -> anthropic::Result<()> {
      let client = Client::from_env()?;

      let params = IncreaseRequestListParams::new()
          .status([BetaSpendLimitIncreaseRequestStatus::Pending])
          .limit(50);
      let mut increase_requests = client
          .beta()
          .organization()
          .spend_limits()
          .increase_requests()
          .list(params)
          .auto_pager();

      while let Some(increase_request) = increase_requests.try_next().await? {
          println!("{}: {}", increase_request.id, increase_request.status);
      }
      Ok(())
  }
  ```
</CodeGroup>

Each pending request carries a live `spend_summary` with the requester’s current effective spend limit and period-to-date spend, so you can approve or deny it without a separate lookup.
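
If you call the endpoint without an SDK, you need to build the array filters yourself. This minimal sketch repeats each `[]` parameter once per value, following the `user_ids[]` pattern used elsewhere on this page. The `list_url` helper is hypothetical, and it assumes `actor_ids[]` accepts member user IDs.

```python
from urllib.parse import urlencode

BASE_URL = "https://api.anthropic.com/v1/organizations/spend_limit_increase_requests"


def list_url(statuses, actor_ids=(), limit=50):
    """Hypothetical helper: build the list URL with repeated array filters."""
    params = [("status[]", status) for status in statuses]
    # Assumption: actor_ids[] takes member user IDs.
    params += [("actor_ids[]", actor_id) for actor_id in actor_ids]
    params.append(("limit", limit))
    # safe="[]" leaves the brackets unescaped, as in the cURL example.
    query = urlencode(params, safe="[]")
    return f"{BASE_URL}?{query}"


url = list_url(["pending", "denied"], actor_ids=["user_01AbCdEfGh"])
print(url)
```

The cURL example passes `-g` for a related reason: it stops cURL from treating the brackets as a URL glob pattern.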

### Get a single increase request

`GET /v1/organizations/spend_limit_increase_requests/{id}` returns one request by ID. Requires the `read:spend_limits` scope.

For complete parameter details and response schemas, see [Retrieve a spend limit increase request](https://platform.claude.com/docs/en/api/beta/organization/spend_limits/increase_requests/retrieve) in the API reference.

<CodeGroup>
  ```bash cURL
  curl "https://api.anthropic.com/v1/organizations/spend_limit_increase_requests/slir_01AbCdEfGhIjKlMnOpQrSt" \
    -H "x-api-key: $ANTHROPIC_API_KEY" \
    -H "anthropic-version: 2026-10-21"
  ```

  ```bash CLI
  ant beta:organization:spend-limits:increase-requests retrieve \
    --spend-limit-increase-request-id slir_01AbCdEfGhIjKlMnOpQrSt
  ```

  ```python Python
  import anthropic

  client = anthropic.Anthropic()

  increase_request = client.beta.organization.spend_limits.increase_requests.retrieve(
      "slir_01AbCdEfGhIjKlMnOpQrSt"
  )

  print(f"id: {increase_request.id}")
  print(f"status: {increase_request.status}")
  ```

  ```typescript TypeScript
  import Anthropic from "@anthropic-ai/sdk";

  const client = new Anthropic();

  const increaseRequest = await client.beta.organization.spendLimits.increaseRequests.retrieve(
    "slir_01AbCdEfGhIjKlMnOpQrSt"
  );

  console.log(`id: ${increaseRequest.id}`);
  console.log(`status: ${increaseRequest.status}`);
  ```

  ```csharp C#
  AnthropicClient client = new();

  var increaseRequest = await client.Beta.Organization.SpendLimits.IncreaseRequests.Retrieve(
      "slir_01AbCdEfGhIjKlMnOpQrSt"
  );

  Console.WriteLine($"id: {increaseRequest.ID}");
  Console.WriteLine($"status: {increaseRequest.Status.Raw()}");
  ```

  ```go Go
  client := anthropic.NewClient()

  increaseRequest, err := client.Beta.Organization.SpendLimits.IncreaseRequests.Get(context.Background(), "slir_01AbCdEfGhIjKlMnOpQrSt")
  if err != nil {
  	log.Fatal(err)
  }

  fmt.Printf("id: %s\n", increaseRequest.ID)
  fmt.Printf("status: %s\n", increaseRequest.Status)
  ```

  ```java Java
  AnthropicClient client = AnthropicOkHttpClient.fromEnv();

  var increaseRequest = client.beta().organization().spendLimits().increaseRequests()
      .retrieve("slir_01AbCdEfGhIjKlMnOpQrSt");

  IO.println("id: " + increaseRequest.id());
  IO.println("status: " + increaseRequest.status().asString());
  ```

  ```php PHP
  $client = new Client();

  $increaseRequest = $client->beta->organization->spendLimits->increaseRequests->retrieve(
      'slir_01AbCdEfGhIjKlMnOpQrSt',
  );

  echo "id: {$increaseRequest->id}\n";
  echo "status: {$increaseRequest->status}\n";
  ```

  ```ruby Ruby
  require "anthropic"

  client = Anthropic::Client.new

  increase_request = client.beta.organization.spend_limits.increase_requests.retrieve(
    "slir_01AbCdEfGhIjKlMnOpQrSt"
  )

  puts "id: #{increase_request.id}"
  puts "status: #{increase_request.status}"
  ```

  ```rust Rust
  let client = Client::from_env()?;

  let increase_request = client
      .beta()
      .organization()
      .spend_limits()
      .increase_requests()
      .retrieve("slir_01AbCdEfGhIjKlMnOpQrSt")
      .await?;

  println!("id: {}", increase_request.id);
  println!("status: {}", increase_request.status);
  ```
</CodeGroup>

### Approve an increase request

`POST /v1/organizations/spend_limit_increase_requests/{id}/approve` approves a pending request: it sets a per-user spend limit of `amount` for the requester and moves the request to `approved`. The request does not carry a requested amount, so you supply the new spend limit on approval as a decimal string in minor units, such as cents. Requires the `write:spend_limits` scope.

For complete parameter details and response schemas, see [Approve a spend limit increase request](https://platform.claude.com/docs/en/api/beta/organization/spend_limits/increase_requests/approve) in the API reference.

<CodeGroup>
  ```bash cURL
  curl -X POST "https://api.anthropic.com/v1/organizations/spend_limit_increase_requests/slir_01AbCdEfGhIjKlMnOpQrSt/approve" \
    -H "content-type: application/json" \
    -H "x-api-key: $ANTHROPIC_API_KEY" \
    -H "anthropic-version: 2026-10-21" \
    -d '{"amount": "75000", "suppress_notification": true}'
  ```

  ```bash CLI
  ant beta:organization:spend-limits:increase-requests approve \
    --spend-limit-increase-request-id slir_01AbCdEfGhIjKlMnOpQrSt \
    --amount 75000 \
    --suppress-notification
  ```

  ```python Python
  import anthropic

  client = anthropic.Anthropic()

  increase_request = client.beta.organization.spend_limits.increase_requests.approve(
      "slir_01AbCdEfGhIjKlMnOpQrSt", amount="75000", suppress_notification=True
  )

  print(f"id: {increase_request.id}")
  print(f"status: {increase_request.status}")
  ```

  ```typescript TypeScript
  import Anthropic from "@anthropic-ai/sdk";

  const client = new Anthropic();

  const increaseRequest = await client.beta.organization.spendLimits.increaseRequests.approve(
    "slir_01AbCdEfGhIjKlMnOpQrSt",
    {
      amount: "75000",
      suppress_notification: true
    }
  );

  console.log(`id: ${increaseRequest.id}`);
  console.log(`status: ${increaseRequest.status}`);
  ```

  ```csharp C#
  AnthropicClient client = new();

  var increaseRequest = await client.Beta.Organization.SpendLimits.IncreaseRequests.Approve(
      "slir_01AbCdEfGhIjKlMnOpQrSt",
      new() { Amount = "75000", SuppressNotification = true }
  );

  Console.WriteLine($"id: {increaseRequest.ID}");
  Console.WriteLine($"status: {increaseRequest.Status.Raw()}");
  ```

  ```go Go
  client := anthropic.NewClient()

  increaseRequest, err := client.Beta.Organization.SpendLimits.IncreaseRequests.Approve(
  	context.Background(),
  	"slir_01AbCdEfGhIjKlMnOpQrSt",
  	anthropic.BetaOrganizationSpendLimitIncreaseRequestApproveParams{
  		Amount:               "75000",
  		SuppressNotification: anthropic.Bool(true),
  	},
  )
  if err != nil {
  	log.Fatal(err)
  }

  fmt.Printf("id: %s\n", increaseRequest.ID)
  fmt.Printf("status: %s\n", increaseRequest.Status)
  ```

  ```java Java
  import com.anthropic.models.beta.organization.spendlimits.increaserequests.IncreaseRequestApproveParams;

  void main() {
      AnthropicClient client = AnthropicOkHttpClient.fromEnv();

      var params = IncreaseRequestApproveParams.builder()
          .amount("75000")
          .suppressNotification(true)
          .build();
      var increaseRequest = client.beta().organization().spendLimits().increaseRequests()
          .approve("slir_01AbCdEfGhIjKlMnOpQrSt", params);

      IO.println("id: " + increaseRequest.id());
      IO.println("status: " + increaseRequest.status().asString());
  }
  ```

  ```php PHP
  $client = new Client();

  $increaseRequest = $client->beta->organization->spendLimits->increaseRequests->approve(
      'slir_01AbCdEfGhIjKlMnOpQrSt',
      amount: '75000',
      suppressNotification: true,
  );

  echo "id: {$increaseRequest->id}\n";
  echo "status: {$increaseRequest->status}\n";
  ```

  ```ruby Ruby
  require "anthropic"

  client = Anthropic::Client.new

  increase_request = client.beta.organization.spend_limits.increase_requests.approve(
    "slir_01AbCdEfGhIjKlMnOpQrSt",
    amount: "75000",
    suppress_notification: true
  )

  puts "id: #{increase_request.id}"
  puts "status: #{increase_request.status}"
  ```

  ```rust Rust
  let client = Client::from_env()?;

  let params = IncreaseRequestApproveParams::builder()
      .spend_limit_increase_request_id("slir_01AbCdEfGhIjKlMnOpQrSt")
      .amount("75000")
      .suppress_notification(true)
      .build();
  let increase_request = client
      .beta()
      .organization()
      .spend_limits()
      .increase_requests()
      .approve(params)
      .await?;

  println!("id: {}", increase_request.id);
  println!("status: {}", increase_request.status);
  ```
</CodeGroup>
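
Because `amount` is in minor units, a limit entered in major units needs converting before you approve. This minimal sketch builds the request body used in the cURL example. The `approve_body` helper is hypothetical, the two-digit exponent assumes a currency with cents, and fractional minor units are rejected because `amount` is a non-negative integer decimal string.

```python
import json
from decimal import Decimal


def approve_body(new_limit: str, suppress_notification: bool = False, exponent: int = 2) -> str:
    """Hypothetical helper: turn a major-unit limit into an approve request body."""
    # Assumption: exponent=2, meaning 100 minor units per major unit.
    minor = Decimal(new_limit).scaleb(exponent)
    # `amount` is an integer string: refuse values that are not a whole number of minor units.
    if minor != minor.to_integral_value():
        raise ValueError(f"{new_limit} is not a whole number of minor units")
    return json.dumps(
        {"amount": str(int(minor)), "suppress_notification": suppress_notification}
    )


body = approve_body("750.00", suppress_notification=True)
print(body)  # {"amount": "75000", "suppress_notification": true}
```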

### Deny an increase request

`POST /v1/organizations/spend_limit_increase_requests/{id}/deny` denies a pending request. The call is idempotent for denied requests: denying an already-denied request returns 200 with the existing resource. The endpoint rejects an attempt to deny an already-approved request, so automation can distinguish a retry from a conflicting decision. Requires the `write:spend_limits` scope.

For complete parameter details and response schemas, see [Deny a spend limit increase request](https://platform.claude.com/docs/en/api/beta/organization/spend_limits/increase_requests/deny) in the API reference.

<CodeGroup>
  ```bash cURL
  curl -X POST "https://api.anthropic.com/v1/organizations/spend_limit_increase_requests/slir_01AbCdEfGhIjKlMnOpQrSt/deny" \
    -H "content-type: application/json" \
    -H "x-api-key: $ANTHROPIC_API_KEY" \
    -H "anthropic-version: 2026-10-21" \
    -d '{"suppress_notification": true}'
  ```

  ```bash CLI
  ant beta:organization:spend-limits:increase-requests deny \
    --spend-limit-increase-request-id slir_01AbCdEfGhIjKlMnOpQrSt \
    --suppress-notification
  ```

  ```python Python
  import anthropic

  client = anthropic.Anthropic()

  increase_request = client.beta.organization.spend_limits.increase_requests.deny(
      "slir_01AbCdEfGhIjKlMnOpQrSt", suppress_notification=True
  )

  print(f"id: {increase_request.id}")
  print(f"status: {increase_request.status}")
  ```

  ```typescript TypeScript
  import Anthropic from "@anthropic-ai/sdk";

  const client = new Anthropic();

  const increaseRequest = await client.beta.organization.spendLimits.increaseRequests.deny(
    "slir_01AbCdEfGhIjKlMnOpQrSt",
    {
      suppress_notification: true
    }
  );

  console.log(`id: ${increaseRequest.id}`);
  console.log(`status: ${increaseRequest.status}`);
  ```

  ```csharp C#
  AnthropicClient client = new();

  var increaseRequest = await client.Beta.Organization.SpendLimits.IncreaseRequests.Deny(
      "slir_01AbCdEfGhIjKlMnOpQrSt",
      new() { SuppressNotification = true }
  );

  Console.WriteLine($"id: {increaseRequest.ID}");
  Console.WriteLine($"status: {increaseRequest.Status.Raw()}");
  ```

  ```go Go
  client := anthropic.NewClient()

  increaseRequest, err := client.Beta.Organization.SpendLimits.IncreaseRequests.Deny(
  	context.Background(),
  	"slir_01AbCdEfGhIjKlMnOpQrSt",
  	anthropic.BetaOrganizationSpendLimitIncreaseRequestDenyParams{
  		SuppressNotification: anthropic.Bool(true),
  	},
  )
  if err != nil {
  	log.Fatal(err)
  }

  fmt.Printf("id: %s\n", increaseRequest.ID)
  fmt.Printf("status: %s\n", increaseRequest.Status)
  ```

  ```java Java
  import com.anthropic.models.beta.organization.spendlimits.increaserequests.IncreaseRequestDenyParams;

  void main() {
      AnthropicClient client = AnthropicOkHttpClient.fromEnv();

      var params = IncreaseRequestDenyParams.builder()
          .suppressNotification(true)
          .build();
      var increaseRequest = client.beta().organization().spendLimits().increaseRequests()
          .deny("slir_01AbCdEfGhIjKlMnOpQrSt", params);

      IO.println("id: " + increaseRequest.id());
      IO.println("status: " + increaseRequest.status().asString());
  }
  ```

  ```php PHP
  $client = new Client();

  $increaseRequest = $client->beta->organization->spendLimits->increaseRequests->deny(
      'slir_01AbCdEfGhIjKlMnOpQrSt',
      suppressNotification: true,
  );

  echo "id: {$increaseRequest->id}\n";
  echo "status: {$increaseRequest->status}\n";
  ```

  ```ruby Ruby
  require "anthropic"

  client = Anthropic::Client.new

  increase_request = client.beta.organization.spend_limits.increase_requests.deny(
    "slir_01AbCdEfGhIjKlMnOpQrSt",
    suppress_notification: true
  )

  puts "id: #{increase_request.id}"
  puts "status: #{increase_request.status}"
  ```

  ```rust Rust
  let client = Client::from_env()?;

  let params =
      IncreaseRequestDenyParams::new("slir_01AbCdEfGhIjKlMnOpQrSt").suppress_notification(true);
  let increase_request = client
      .beta()
      .organization()
      .spend_limits()
      .increase_requests()
      .deny(params)
      .await?;

  println!("id: {}", increase_request.id);
  println!("status: {}", increase_request.status);
  ```
</CodeGroup>
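
One way automation might tell a retry from a conflict is to treat a successful response as a denial and, on a failed one, retrieve the request and check whether it was approved. This minimal sketch runs that logic against an in-memory stand-in for the API. The function names and request IDs are hypothetical.

```python
from typing import Callable


def deny_outcome(
    request_id: str,
    post_deny: Callable[[str], bool],
    get_status: Callable[[str], str],
) -> str:
    """Hypothetical helper: deny a request and classify the result."""
    if post_deny(request_id):
        return "denied"  # First denial or a safe retry.
    # Re-read the request instead of relying on a specific error code.
    if get_status(request_id) == "approved":
        return "conflict"
    return "error"


# Hypothetical in-memory stand-in for the deny and retrieve endpoints.
store = {"slir_pending": "pending", "slir_approved": "approved"}


def fake_deny(request_id: str) -> bool:
    if store[request_id] == "approved":
        return False  # Denying an already-approved request is rejected.
    store[request_id] = "denied"
    return True


first = deny_outcome("slir_pending", fake_deny, store.__getitem__)
retry = deny_outcome("slir_pending", fake_deny, store.__getitem__)
conflict = deny_outcome("slir_approved", fake_deny, store.__getitem__)
print(first, retry, conflict)  # denied denied conflict
```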

## Example workflows

Some of these workflows combine the Spend Limits API with the cost endpoint of the [Usage and Cost Analytics API](https://platform.claude.com/docs/en/manage-claude/usage-cost-analytics-api). The cost endpoint reports your organization’s spend across a date range and can group it by member. Start there to find which members to look at. Then, read the spend limit that applies to each of them with `GET /v1/organizations/spend_limits/effective`.

The cost endpoint requires the `read:analytics` scope. The examples use one Admin API key that has the scopes of every API they call. The primary owner [selects these scopes when creating the key](https://platform.claude.com/docs/en/manage-claude/enterprise-admin-api-key-scopes#choose-scopes-for-a-claude-enterprise-key).

All monetary values on both APIs are decimal strings in minor units, such as cents. See [Amounts and currency](https://platform.claude.com/docs/en/manage-claude/spend-limits-api#amounts-and-currency).
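
Parsing these strings as decimals rather than floats keeps the arithmetic exact. This minimal sketch computes remaining headroom in minor units and converts it for display. The helper name and sample values are hypothetical, and the two-digit exponent assumes a currency with cents.

```python
from decimal import Decimal


def to_major_units(minor: Decimal, exponent: int = 2) -> Decimal:
    """Hypothetical helper: shift minor units to major units for display."""
    # Assumption: exponent=2, meaning 100 minor units per major unit.
    return minor.scaleb(-exponent)


# Hypothetical values, shaped like the API's decimal strings.
limit = Decimal("75000")
spend = Decimal("61250")

headroom = limit - spend  # Stay in minor units for comparisons and math.
print(to_major_units(headroom))  # 137.50
```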

Both APIs paginate with an opaque cursor. Set an explicit `limit` and go through every page to cover the whole organization. For the Spend Limits endpoints, see [Pagination](https://platform.claude.com/docs/en/manage-claude/spend-limits-api#pagination).
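
The SDK examples on this page follow the cursor for you. For direct HTTP calls, the loop might look like this minimal sketch, which passes the cursor back unchanged until none is returned. The `iter_all` and `fetch_page` names are hypothetical; `data` and `next_page` are the response fields shown on this page.

```python
def iter_all(fetch_page, limit=100):
    """Hypothetical helper: yield every item across all pages."""
    cursor = None
    while True:
        page = fetch_page(limit=limit, cursor=cursor)
        yield from page["data"]
        cursor = page.get("next_page")  # Treat as opaque.
        if cursor is None:
            return


# Hypothetical in-memory pages, keyed by the cursor that requests them.
PAGES = {
    None: {"data": ["a", "b"], "next_page": "cursor-1"},
    "cursor-1": {"data": ["c"], "next_page": None},
}


def fake_fetch(limit, cursor):
    return PAGES[cursor]


items = list(iter_all(fake_fetch, limit=2))
print(items)  # ['a', 'b', 'c']
```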

### Automate the increase-request review flow

Run a scheduled job that fetches pending requests, applies your organization’s approval policy, and resolves each one.

1. List pending requests:

   <CodeGroup>
     ```bash cURL
     curl -g "https://api.anthropic.com/v1/organizations/spend_limit_increase_requests?status[]=pending&limit=100" \
       -H "x-api-key: $ANTHROPIC_API_KEY" \
       -H "anthropic-version: 2026-10-21"
     ```

     ```bash CLI
     ant beta:organization:spend-limits:increase-requests list \
       --status pending \
       --limit 100
     ```

     ```python Python
     import anthropic

     client = anthropic.Anthropic()

     increase_requests = client.beta.organization.spend_limits.increase_requests.list(
         status=["pending"], limit=100
     )

     for increase_request in increase_requests:
         print(f"{increase_request.id}: {increase_request.status}")
     ```

     ```typescript TypeScript
     import Anthropic from "@anthropic-ai/sdk";

     const client = new Anthropic();

     const increaseRequests = await client.beta.organization.spendLimits.increaseRequests.list({
       status: ["pending"],
       limit: 100
     });

     for await (const increaseRequest of increaseRequests) {
       console.log(`${increaseRequest.id}: ${increaseRequest.status}`);
     }
     ```

     ```csharp C#
     using Anthropic.Models.Beta.Organization.SpendLimits.IncreaseRequests;

     AnthropicClient client = new();

     var page = await client.Beta.Organization.SpendLimits.IncreaseRequests.List(
         new() { Status = [BetaSpendLimitIncreaseRequestStatus.Pending], Limit = 100 }
     );

     await foreach (var increaseRequest in page.Paginate())
     {
         Console.WriteLine($"{increaseRequest.ID}: {increaseRequest.Status.Raw()}");
     }
     ```

     ```go Go
     client := anthropic.NewClient()

     increaseRequests := client.Beta.Organization.SpendLimits.IncreaseRequests.ListAutoPaging(context.Background(), anthropic.BetaOrganizationSpendLimitIncreaseRequestListParams{
     	Status: []anthropic.BetaSpendLimitIncreaseRequestStatus{anthropic.BetaSpendLimitIncreaseRequestStatusPending},
     	Limit:  anthropic.Int(100),
     })

     for increaseRequests.Next() {
     	increaseRequest := increaseRequests.Current()
     	fmt.Printf("%s: %s\n", increaseRequest.ID, increaseRequest.Status)
     }
     if err := increaseRequests.Err(); err != nil {
     	log.Fatal(err)
     }
     ```

     ```java Java
     import com.anthropic.models.beta.organization.spendlimits.increaserequests.BetaSpendLimitIncreaseRequestStatus;
     import com.anthropic.models.beta.organization.spendlimits.increaserequests.IncreaseRequestListParams;

     void main() {
         AnthropicClient client = AnthropicOkHttpClient.fromEnv();

         var params = IncreaseRequestListParams.builder()
             .addStatus(BetaSpendLimitIncreaseRequestStatus.PENDING)
             .limit(100)
             .build();
         var increaseRequests = client.beta().organization().spendLimits().increaseRequests().list(params);

         for (var increaseRequest : increaseRequests.autoPager()) {
             IO.println(increaseRequest.id() + ": " + increaseRequest.status().asString());
         }
     }
     ```

     ```php PHP
     $client = new Client();

     $increaseRequests = $client->beta->organization->spendLimits->increaseRequests->list(
         status: ['pending'],
         limit: 100,
     );

     foreach ($increaseRequests->pagingEachItem() as $increaseRequest) {
         echo "{$increaseRequest->id}: {$increaseRequest->status}\n";
     }
     ```

     ```ruby Ruby
     require "anthropic"

     client = Anthropic::Client.new

     page = client.beta.organization.spend_limits.increase_requests.list(status: [:pending], limit: 100)

     page.auto_paging_each do |increase_request|
       puts "#{increase_request.id}: #{increase_request.status}"
     end
     ```

     ```rust Rust
     use anthropic::{
         Client,
         types::beta::organization::spend_limits::increase_requests::{
             BetaSpendLimitIncreaseRequestStatus, IncreaseRequestListParams,
         },
     };

     #[tokio::main]
     async fn main() -> anthropic::Result<()> {
         let client = Client::from_env()?;

         let params = IncreaseRequestListParams::new()
             .status([BetaSpendLimitIncreaseRequestStatus::Pending])
             .limit(100);
         let mut increase_requests = client
             .beta()
             .organization()
             .spend_limits()
             .increase_requests()
             .list(params)
             .auto_pager();

         while let Some(increase_request) = increase_requests.try_next().await? {
             println!("{}: {}", increase_request.id, increase_request.status);
         }
         Ok(())
     }
     ```
   </CodeGroup>

   Each pending request carries the requester’s `actor.user_id` and a live `spend_summary` with their current effective `amount` and `period_to_date_spend`, so you can decide without a separate lookup.

2. Apply your policy. For example, auto-approve when the member’s current `amount` is below a threshold, and route requests from members with larger caps to manual review.

3. Resolve each request. To approve, supply the new cap:

   <CodeGroup>
     ```bash cURL
     curl -X POST "https://api.anthropic.com/v1/organizations/spend_limit_increase_requests/slir_01AbCdEfGhIjKlMnOpQrSt/approve" \
       -H "content-type: application/json" \
       -H "x-api-key: $ANTHROPIC_API_KEY" \
       -H "anthropic-version: 2026-10-21" \
       -d '{"amount": "75000", "suppress_notification": true}'
     ```

     ```bash CLI
     ant beta:organization:spend-limits:increase-requests approve \
       --spend-limit-increase-request-id slir_01AbCdEfGhIjKlMnOpQrSt \
       --amount 75000 \
       --suppress-notification
     ```

     ```python Python
     import anthropic

     client = anthropic.Anthropic()

     increase_request = client.beta.organization.spend_limits.increase_requests.approve(
         "slir_01AbCdEfGhIjKlMnOpQrSt", amount="75000", suppress_notification=True
     )

     print(f"id: {increase_request.id}")
     print(f"status: {increase_request.status}")
     ```

     ```typescript TypeScript
     import Anthropic from "@anthropic-ai/sdk";

     const client = new Anthropic();

     const increaseRequest = await client.beta.organization.spendLimits.increaseRequests.approve(
       "slir_01AbCdEfGhIjKlMnOpQrSt",
       {
         amount: "75000",
         suppress_notification: true
       }
     );

     console.log(`id: ${increaseRequest.id}`);
     console.log(`status: ${increaseRequest.status}`);
     ```

     ```csharp C#
     AnthropicClient client = new();

     var increaseRequest = await client.Beta.Organization.SpendLimits.IncreaseRequests.Approve(
         "slir_01AbCdEfGhIjKlMnOpQrSt",
         new() { Amount = "75000", SuppressNotification = true }
     );

     Console.WriteLine($"id: {increaseRequest.ID}");
     Console.WriteLine($"status: {increaseRequest.Status.Raw()}");
     ```

     ```go Go
     client := anthropic.NewClient()

     increaseRequest, err := client.Beta.Organization.SpendLimits.IncreaseRequests.Approve(
     	context.Background(),
     	"slir_01AbCdEfGhIjKlMnOpQrSt",
     	anthropic.BetaOrganizationSpendLimitIncreaseRequestApproveParams{
     		Amount:               "75000",
     		SuppressNotification: anthropic.Bool(true),
     	},
     )
     if err != nil {
     	log.Fatal(err)
     }

     fmt.Printf("id: %s\n", increaseRequest.ID)
     fmt.Printf("status: %s\n", increaseRequest.Status)
     ```

     ```java Java
     import com.anthropic.models.beta.organization.spendlimits.increaserequests.IncreaseRequestApproveParams;

     void main() {
         AnthropicClient client = AnthropicOkHttpClient.fromEnv();

         var params = IncreaseRequestApproveParams.builder()
             .amount("75000")
             .suppressNotification(true)
             .build();
         var increaseRequest = client.beta().organization().spendLimits().increaseRequests()
             .approve("slir_01AbCdEfGhIjKlMnOpQrSt", params);

         IO.println("id: " + increaseRequest.id());
         IO.println("status: " + increaseRequest.status().asString());
     }
     ```

     ```php PHP
     $client = new Client();

     $increaseRequest = $client->beta->organization->spendLimits->increaseRequests->approve(
         'slir_01AbCdEfGhIjKlMnOpQrSt',
         amount: '75000',
         suppressNotification: true,
     );

     echo "id: {$increaseRequest->id}\n";
     echo "status: {$increaseRequest->status}\n";
     ```

     ```ruby Ruby
     require "anthropic"

     client = Anthropic::Client.new

     increase_request = client.beta.organization.spend_limits.increase_requests.approve(
       "slir_01AbCdEfGhIjKlMnOpQrSt",
       amount: "75000",
       suppress_notification: true
     )

     puts "id: #{increase_request.id}"
     puts "status: #{increase_request.status}"
     ```

     ```rust Rust
     let client = Client::from_env()?;

     let params = IncreaseRequestApproveParams::builder()
         .spend_limit_increase_request_id("slir_01AbCdEfGhIjKlMnOpQrSt")
         .amount("75000")
         .suppress_notification(true)
         .build();
     let increase_request = client
         .beta()
         .organization()
         .spend_limits()
         .increase_requests()
         .approve(params)
         .await?;

     println!("id: {}", increase_request.id);
     println!("status: {}", increase_request.status);
     ```
   </CodeGroup>

   To deny, call the [deny endpoint](https://platform.claude.com/docs/en/manage-claude/spend-limits-api#deny-an-increase-request) with the same ID instead. Pass `suppress_notification: true` when your own system notifies the requester.
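
The policy in step 2 can be sketched as a pure function that maps each pending request to an action. The threshold, the new cap, the `decide` helper, and the sample records are hypothetical. The record shape follows the `spend_summary` description above, and a `null` `spend_summary` (could not be computed) or a `null` `amount` (unlimited) goes to manual review.

```python
from decimal import Decimal

# Hypothetical policy values, in minor units.
AUTO_APPROVE_BELOW = Decimal("50000")
NEW_LIMIT = "75000"


def decide(request):
    """Hypothetical helper: return (action, amount) for one pending request."""
    summary = request["spend_summary"]
    current = summary["amount"] if summary is not None else None
    # A null summary or a null (unlimited) amount goes to a person.
    if current is not None and Decimal(current) < AUTO_APPROVE_BELOW:
        return ("approve", NEW_LIMIT)
    return ("manual_review", None)


# Hypothetical records, shaped like the fields described in step 1.
pending = [
    {"id": "slir_small", "spend_summary": {"amount": "25000"}},
    {"id": "slir_large", "spend_summary": {"amount": "200000"}},
]

decisions = {request["id"]: decide(request) for request in pending}
for request_id, (action, amount) in decisions.items():
    print(request_id, action, amount)
```

Keeping the decision separate from the API calls lets you test the policy, or run it as a dry run, before any spend limit changes.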

### Identify members close to their spend limit

Find members approaching their cap so you can raise it before they’re blocked.
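
The core check compares each member’s spend with their effective cap. This minimal sketch assumes both values are already collected per user ID, in the same currency and period. The `near_limit` helper, the 80% threshold, and the sample amounts are hypothetical.

```python
from decimal import Decimal


def near_limit(spend_by_user, cap_by_user, threshold=Decimal("0.8")):
    """Hypothetical helper: return user IDs at or above threshold * cap."""
    flagged = []
    for user_id, spend in spend_by_user.items():
        cap = cap_by_user.get(user_id)
        if cap is None:
            continue  # Assumption: skip members with no cap on record.
        # Multiply instead of dividing so a zero cap cannot raise an error.
        if Decimal(spend) >= Decimal(cap) * threshold:
            flagged.append(user_id)
    return flagged


# Hypothetical minor-unit amounts.
spend = {"user_01AbCdEfGh": "70000", "user_01JkLmNoPq": "10000"}
caps = {"user_01AbCdEfGh": "75000", "user_01JkLmNoPq": "75000"}

flagged = near_limit(spend, caps)
print(flagged)  # ['user_01AbCdEfGh']
```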

1. Pull each member’s month-to-date spend from the Usage and Cost Analytics API (one row for each member, highest spend first by default):

   <CodeGroup>
     ```bash cURL
     curl -g "https://api.anthropic.com/v1/organizations/analytics/cost?\
     starting_at=2026-06-01T00:00:00Z&\
     group_by[]=actor&\
     actor_types[]=user_actor&\
     limit=1000" \
       -H "anthropic-version: 2026-10-21" \
       -H "anthropic-beta: analytics-usage-cost-2026-08-24" \
       -H "x-api-key: $ANTHROPIC_API_KEY"
     ```

     ```bash CLI
     ant beta:organization:analytics:cost list \
       --starting-at 2026-06-01T00:00:00Z \
       --actor-type user_actor \
       --group-by actor \
       --limit 1000
     ```

     ```python Python
     import anthropic

     client = anthropic.Anthropic()

     cost_rows = client.beta.organization.analytics.cost.list(
         starting_at="2026-06-01T00:00:00Z",
         actor_types=["user_actor"],
         group_by=["actor"],
         limit=1000,
     )

     for cost_row in cost_rows:
         actor = cost_row.group.actor
         if actor is not None and actor.type == "user_actor":
             print(f"{actor.user_id}: {cost_row.cost.amount}")
     ```

     ```typescript TypeScript
     import Anthropic from "@anthropic-ai/sdk";

     const client = new Anthropic();

     const costRows = await client.beta.organization.analytics.cost.list({
       starting_at: "2026-06-01T00:00:00Z",
       actor_types: ["user_actor"],
       group_by: ["actor"],
       limit: 1000
     });

     for await (const costRow of costRows) {
       const { actor } = costRow.group;
       if (actor?.type === "user_actor") {
         console.log(`${actor.user_id}: ${costRow.cost.amount}`);
       }
     }
     ```

     ```csharp C#
     using Anthropic.Models.Beta.Organization.Analytics;
     using Anthropic.Models.Beta.Organization.Analytics.Cost;

     AnthropicClient client = new();

     var page = await client.Beta.Organization.Analytics.Cost.List(
         new()
         {
             StartingAt = DateTimeOffset.Parse("2026-06-01T00:00:00Z"),
             ActorTypes = [BetaAnalyticsActorType.UserActor],
             GroupBy = [BetaAnalyticsCostGroupBy.Actor],
             Limit = 1000,
         }
     );

     await foreach (var costRow in page.Paginate())
     {
         if (costRow.Group.Actor is { } actor && actor.TryPickReportUser(out var user))
         {
             Console.WriteLine($"{user.UserID}: {costRow.Cost.Amount}");
         }
     }
     ```

     ```go Go
     client := anthropic.NewClient()

     costRows := client.Beta.Organization.Analytics.Cost.ListAutoPaging(context.Background(), anthropic.BetaOrganizationAnalyticsCostListParams{
     	StartingAt: time.Date(2026, time.June, 1, 0, 0, 0, 0, time.UTC),
     	ActorTypes: []anthropic.BetaAnalyticsActorType{anthropic.BetaAnalyticsActorTypeUserActor},
     	GroupBy:    []anthropic.BetaAnalyticsCostGroupBy{anthropic.BetaAnalyticsCostGroupByActor},
     	Limit:      anthropic.Int(1000),
     })

     for costRows.Next() {
     	costRow := costRows.Current()
     	if user, ok := costRow.Group.Actor.AsAny().(anthropic.BetaAnalyticsReportUserActor); ok {
     		fmt.Printf("%s: %s\n", user.UserID, costRow.Cost.Amount)
     	}
     }
     if err := costRows.Err(); err != nil {
     	log.Fatal(err)
     }
     ```

     ```java Java
     import com.anthropic.models.beta.organization.analytics.BetaAnalyticsActorType;
     import com.anthropic.models.beta.organization.analytics.cost.BetaAnalyticsCostGroupBy;
     import com.anthropic.models.beta.organization.analytics.cost.CostListParams;
     import java.time.OffsetDateTime;

     void main() {
         AnthropicClient client = AnthropicOkHttpClient.fromEnv();

         var params = CostListParams.builder()
             .startingAt(OffsetDateTime.parse("2026-06-01T00:00:00Z"))
             .addActorType(BetaAnalyticsActorType.USER_ACTOR)
             .addGroupBy(BetaAnalyticsCostGroupBy.ACTOR)
             .limit(1000)
             .build();
         var costRows = client.beta().organization().analytics().cost().list(params);

         for (var costRow : costRows.autoPager()) {
             costRow.group().actor().flatMap(actor -> actor.user()).ifPresent(user ->
                 IO.println(user.userId() + ": " + costRow.cost().amount())
             );
         }
     }
     ```

     ```php PHP
     use Anthropic\Beta\Organization\Analytics\AnalyticsReportUserActor;
     // ...

     $client = new Client();

     $costRows = $client->beta->organization->analytics->cost->list(
         startingAt: new \DateTimeImmutable('2026-06-01T00:00:00Z'),
         actorTypes: ['user_actor'],
         groupBy: ['actor'],
         limit: 1000,
     );

     foreach ($costRows->pagingEachItem() as $costRow) {
         $actor = $costRow->group->actor;
         if ($actor instanceof AnalyticsReportUserActor) {
             echo "{$actor->userID}: {$costRow->cost->amount}\n";
         }
     }
     ```

     ```ruby Ruby
     require "anthropic"

     client = Anthropic::Client.new

     page = client.beta.organization.analytics.cost.list(
       starting_at: Time.utc(2026, 6, 1),
       actor_types: [:user_actor],
       group_by: [:actor],
       limit: 1000
     )

     page.auto_paging_each do |cost_row|
       actor = cost_row.group.actor
       if actor.is_a?(Anthropic::Models::Beta::Organization::BetaAnalyticsReportUserActor)
         puts "#{actor.user_id}: #{cost_row.cost.amount}"
       end
     end
     ```

     ```rust Rust
     use anthropic::{
         Client, Timestamp,
         types::beta::organization::analytics::{
             BetaAnalyticsActor, BetaAnalyticsActorType,
             cost::{BetaAnalyticsCostGroupBy, CostListParams},
         },
     };

     #[tokio::main]
     async fn main() -> anthropic::Result<()> {
         let client = Client::from_env()?;

         let params = CostListParams::builder()
             .starting_at(Timestamp::try_from("2026-06-01T00:00:00Z")?)
             .actor_types([BetaAnalyticsActorType::UserActor])
             .group_by([BetaAnalyticsCostGroupBy::Actor])
             .limit(1000)
             .build();
         let mut cost_rows = client
             .beta()
             .organization()
             .analytics()
             .cost()
             .list(params)
             .auto_pager();

         while let Some(cost_row) = cost_rows.try_next().await? {
             if let Some(BetaAnalyticsActor::User(actor)) = cost_row.group.actor {
                 println!("{}: {}", actor.user_id, cost_row.cost.amount);
             }
         }
         Ok(())
     }
     ```
   </CodeGroup>

   Each row contains `group.actor.user_id`, `group.actor.email_address`, and `cost.amount` (the member’s spend in minor units of the row’s `cost.currency`, such as cents).

2. For the top spenders (or everyone above a spend threshold you choose), fetch effective caps in batches of user IDs:

   <CodeGroup>
     ```bash cURL
     curl -g "https://api.anthropic.com/v1/organizations/spend_limits/effective?user_ids[]=user_01AbCdEfGh&user_ids[]=user_01JkLmNoPq&limit=100" \
       -H "x-api-key: $ANTHROPIC_API_KEY" \
       -H "anthropic-version: 2026-10-21"
     ```

     ```bash CLI
     ant beta:organization:spend-limits:effective list \
       --user-id user_01AbCdEfGh \
       --user-id user_01JkLmNoPq \
       --limit 100
     ```

     ```python Python
     import anthropic

     client = anthropic.Anthropic()

     effective_limits = client.beta.organization.spend_limits.effective.list(
         user_ids=["user_01AbCdEfGh", "user_01JkLmNoPq"], limit=100
     )

     for effective_limit in effective_limits:
         scope = effective_limit.scope
         if scope.type == "user":
             amount = effective_limit.amount or "unlimited"
             print(f"{scope.user_id}: {effective_limit.period_to_date_spend} of {amount}")
     ```

     ```typescript TypeScript
     import Anthropic from "@anthropic-ai/sdk";

     const client = new Anthropic();

     const effectiveLimits = await client.beta.organization.spendLimits.effective.list({
       user_ids: ["user_01AbCdEfGh", "user_01JkLmNoPq"],
       limit: 100
     });

     for await (const effectiveLimit of effectiveLimits) {
       const { scope } = effectiveLimit;
       if (scope.type === "user") {
         const amount = effectiveLimit.amount ?? "unlimited";
         console.log(`${scope.user_id}: ${effectiveLimit.period_to_date_spend} of ${amount}`);
       }
     }
     ```

     ```csharp C#
     using Anthropic;

     AnthropicClient client = new();

     var page = await client.Beta.Organization.SpendLimits.Effective.List(
         new() { UserIds = ["user_01AbCdEfGh", "user_01JkLmNoPq"], Limit = 100 }
     );

     await foreach (var effectiveLimit in page.Paginate())
     {
         if (effectiveLimit.Scope.TryPickBetaSpendLimitUser(out var userScope))
         {
             var amount = effectiveLimit.Amount ?? "unlimited";
             Console.WriteLine($"{userScope.UserID}: {effectiveLimit.PeriodToDateSpend} of {amount}");
         }
     }
     ```

     ```go Go
     client := anthropic.NewClient()

     effectiveLimits := client.Beta.Organization.SpendLimits.Effective.ListAutoPaging(context.Background(), anthropic.BetaOrganizationSpendLimitEffectiveListParams{
     	UserIDs: []string{"user_01AbCdEfGh", "user_01JkLmNoPq"},
     	Limit:   anthropic.Int(100),
     })

     for effectiveLimits.Next() {
     	effectiveLimit := effectiveLimits.Current()
     	if userScope, ok := effectiveLimit.Scope.AsAny().(anthropic.BetaSpendLimitUserScope); ok {
     		amount := effectiveLimit.Amount
     		if !effectiveLimit.JSON.Amount.Valid() {
     			amount = "unlimited"
     		}
     		fmt.Printf("%s: %s of %s\n", userScope.UserID, effectiveLimit.PeriodToDateSpend, amount)
     	}
     }
     if err := effectiveLimits.Err(); err != nil {
     	log.Fatal(err)
     }
     ```

     ```java Java
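     import com.anthropic.client.AnthropicClient;
     import com.anthropic.client.okhttp.AnthropicOkHttpClient;
     import com.anthropic.models.beta.organization.spendlimits.effective.EffectiveListParams;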

     void main() {
         AnthropicClient client = AnthropicOkHttpClient.fromEnv();

         var params = EffectiveListParams.builder()
             .addUserId("user_01AbCdEfGh")
             .addUserId("user_01JkLmNoPq")
             .limit(100)
             .build();
         var effectiveLimits = client.beta().organization().spendLimits().effective().list(params);

         for (var effectiveLimit : effectiveLimits.autoPager()) {
             var amount = effectiveLimit.amount().orElse("unlimited");
             effectiveLimit.scope().user().ifPresent(userScope ->
                 IO.println(userScope.userId() + ": " + effectiveLimit.periodToDateSpend() + " of " + amount)
             );
         }
     }
     ```

     ```php PHP
     use Anthropic\Beta\Organization\SpendLimits\SpendLimitUserScope;
     // ...

     $client = new Client();

     $effectiveLimits = $client->beta->organization->spendLimits->effective->list(
         userIDs: ['user_01AbCdEfGh', 'user_01JkLmNoPq'],
         limit: 100,
     );

     foreach ($effectiveLimits->pagingEachItem() as $effectiveLimit) {
         $scope = $effectiveLimit->scope;
         if ($scope instanceof SpendLimitUserScope) {
             $amount = $effectiveLimit->amount ?? 'unlimited';
             echo "{$scope->userID}: {$effectiveLimit->periodToDateSpend} of {$amount}\n";
         }
     }
     ```

     ```ruby Ruby
     require "anthropic"

     client = Anthropic::Client.new

     page = client.beta.organization.spend_limits.effective.list(
       user_ids: ["user_01AbCdEfGh", "user_01JkLmNoPq"],
       limit: 100
     )

     page.auto_paging_each do |effective_limit|
       scope = effective_limit.scope
       if scope.is_a?(Anthropic::Models::Beta::Organization::BetaSpendLimitUserScope)
         amount = effective_limit.amount || "unlimited"
         puts "#{scope.user_id}: #{effective_limit.period_to_date_spend} of #{amount}"
       end
     end
     ```

     ```rust Rust
     let client = Client::from_env()?;

     let params = EffectiveListParams::new()
         .user_ids(["user_01AbCdEfGh", "user_01JkLmNoPq"])
         .limit(100);
     let mut effective_limits = client
         .beta()
         .organization()
         .spend_limits()
         .effective()
         .list(params)
         .auto_pager();

     while let Some(effective_limit) = effective_limits.try_next().await? {
         if let BetaSpendSummaryScope::User(scope) = effective_limit.scope {
             let spend = effective_limit.period_to_date_spend;
             let amount = effective_limit.amount.as_deref().unwrap_or("unlimited");
             println!("{}: {spend} of {amount}", scope.user_id);
         }
     }
     ```
   </CodeGroup>

   Each row returns the cap as `amount` alongside `period_to_date_spend`. An `amount` of `null` means unlimited, and `"0"` means included usage only.

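3. For each member with a positive cap, parse both string values as numbers, compute `period_to_date_spend / amount`, and flag members at or above your threshold (for example, 80 percent). Skip members with a `null` cap, and treat a `"0"` cap as already at the limit instead of dividing by zero. There is no server-side filter for this ratio, so compute it in your own code.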

4. Act on flagged members: raise the cap with `POST /v1/organizations/spend_limits`, approve a pending increase request if one exists, or contact the member.
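
The client-side parts of this workflow (picking top spenders, batching their IDs, and computing the ratio) can be sketched as follows. This is a minimal sketch that assumes the rows are already fetched as JSON dictionaries, that all cost rows share one currency, and that `amount` and `period_to_date_spend` use the same unit. The function names, the batch size, the `user_example_zero` ID, and the sample values are hypothetical.

```python
from decimal import Decimal


def top_spender_batches(cost_rows, min_amount, batch_size=100):
    """Hypothetical helper: batch user IDs whose spend is at least min_amount."""
    # Assumption: every row uses the same currency, so amounts are comparable.
    spend = [
        (Decimal(row["cost"]["amount"]), row["group"]["actor"]["user_id"])
        for row in cost_rows
    ]
    # Highest spenders first; batch_size is an illustrative choice.
    user_ids = [uid for amount, uid in sorted(spend, reverse=True) if amount >= min_amount]
    return [user_ids[i : i + batch_size] for i in range(0, len(user_ids), batch_size)]


def flag_near_limit(limit_rows, threshold=Decimal("0.8")):
    """Hypothetical helper: return user IDs at or above the threshold ratio."""
    flagged = []
    for row in limit_rows:
        if row["scope"]["type"] != "user" or row["amount"] is None:
            continue  # A null amount means unlimited, so there is no ratio.
        cap = Decimal(row["amount"])
        # A "0" cap counts as at the limit; checking it first avoids dividing by zero.
        if cap == 0 or Decimal(row["period_to_date_spend"]) / cap >= threshold:
            flagged.append(row["scope"]["user_id"])
    return flagged


# Hypothetical sample rows, trimmed to the fields used above.
limit_rows = [
    {"scope": {"type": "user", "user_id": "user_01AbCdEfGh"},
     "amount": "100000", "period_to_date_spend": "85000"},
    {"scope": {"type": "user", "user_id": "user_01JkLmNoPq"},
     "amount": None, "period_to_date_spend": "900000"},
    {"scope": {"type": "user", "user_id": "user_example_zero"},
     "amount": "0", "period_to_date_spend": "0"},
]
print(flag_near_limit(limit_rows))  # ['user_01AbCdEfGh', 'user_example_zero']
```

Parsing the strings with `Decimal` instead of `float` keeps a member who sits exactly on the threshold from slipping under it because of rounding.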

### Find members with rapidly changing usage

Surface members whose spend has jumped week over week.

1. Pull per-member daily cost for the trailing 2 weeks from the Usage and Cost Analytics API:

   <CodeGroup>
     ```bash cURL
     curl -g "https://api.anthropic.com/v1/organizations/analytics/cost?\
     starting_at=2026-06-09T00:00:00Z&\
     ending_at=2026-06-23T00:00:00Z&\
     time_bucket_width=1d&\
     group_by[]=actor&\
     actor_types[]=user_actor&\
     limit=1000" \
       -H "anthropic-version: 2026-10-21" \
       -H "anthropic-beta: analytics-usage-cost-2026-08-24" \
       -H "x-api-key: $ANTHROPIC_API_KEY"
     ```

     ```bash CLI
     ant beta:organization:analytics:cost list \
       --starting-at 2026-06-09T00:00:00Z \
       --ending-at 2026-06-23T00:00:00Z \
       --time-bucket-width 1d \
       --actor-type user_actor \
       --group-by actor \
       --limit 1000
     ```

     ```python Python
     import anthropic

     client = anthropic.Anthropic()

     cost_rows = client.beta.organization.analytics.cost.list(
         starting_at="2026-06-09T00:00:00Z",
         ending_at="2026-06-23T00:00:00Z",
         time_bucket_width="1d",
         actor_types=["user_actor"],
         group_by=["actor"],
         limit=1000,
     )

     for cost_row in cost_rows:
         actor = cost_row.group.actor
         if actor is not None and actor.type == "user_actor":
             print(f"{actor.user_id} {cost_row.starting_at}: {cost_row.cost.amount}")
     ```

     ```typescript TypeScript
     import Anthropic from "@anthropic-ai/sdk";

     const client = new Anthropic();

     const costRows = await client.beta.organization.analytics.cost.list({
       starting_at: "2026-06-09T00:00:00Z",
       ending_at: "2026-06-23T00:00:00Z",
       time_bucket_width: "1d",
       actor_types: ["user_actor"],
       group_by: ["actor"],
       limit: 1000
     });

     for await (const costRow of costRows) {
       const { actor } = costRow.group;
       if (actor?.type === "user_actor") {
         console.log(`${actor.user_id} ${costRow.starting_at}: ${costRow.cost.amount}`);
       }
     }
     ```

     ```csharp C#
     using Anthropic;
     using Anthropic.Models.Beta.Organization.Analytics;
     using Anthropic.Models.Beta.Organization.Analytics.Cost;

     AnthropicClient client = new();

     var page = await client.Beta.Organization.Analytics.Cost.List(
         new()
         {
             StartingAt = DateTimeOffset.Parse("2026-06-09T00:00:00Z"),
             EndingAt = DateTimeOffset.Parse("2026-06-23T00:00:00Z"),
             TimeBucketWidth = BetaAnalyticsTimeBucketWidth.Day,
             ActorTypes = [BetaAnalyticsActorType.UserActor],
             GroupBy = [BetaAnalyticsCostGroupBy.Actor],
             Limit = 1000,
         }
     );

     await foreach (var costRow in page.Paginate())
     {
         if (costRow.Group.Actor is { } actor && actor.TryPickReportUser(out var user))
         {
             Console.WriteLine($"{user.UserID} {costRow.StartingAt}: {costRow.Cost.Amount}");
         }
     }
     ```

     ```go Go
     client := anthropic.NewClient()

     costRows := client.Beta.Organization.Analytics.Cost.ListAutoPaging(context.Background(), anthropic.BetaOrganizationAnalyticsCostListParams{
     	StartingAt:      time.Date(2026, time.June, 9, 0, 0, 0, 0, time.UTC),
     	EndingAt:        anthropic.Time(time.Date(2026, time.June, 23, 0, 0, 0, 0, time.UTC)),
     	TimeBucketWidth: anthropic.BetaAnalyticsTimeBucketWidthDay,
     	ActorTypes:      []anthropic.BetaAnalyticsActorType{anthropic.BetaAnalyticsActorTypeUserActor},
     	GroupBy:         []anthropic.BetaAnalyticsCostGroupBy{anthropic.BetaAnalyticsCostGroupByActor},
     	Limit:           anthropic.Int(1000),
     })

     for costRows.Next() {
     	costRow := costRows.Current()
     	if user, ok := costRow.Group.Actor.AsAny().(anthropic.BetaAnalyticsReportUserActor); ok {
     		fmt.Printf("%s %s: %s\n", user.UserID, costRow.StartingAt.Format(time.RFC3339), costRow.Cost.Amount)
     	}
     }
     if err := costRows.Err(); err != nil {
     	log.Fatal(err)
     }
     ```

     ```java Java
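     import com.anthropic.client.AnthropicClient;
     import com.anthropic.client.okhttp.AnthropicOkHttpClient;
     import com.anthropic.models.beta.organization.analytics.BetaAnalyticsActorType;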
     import com.anthropic.models.beta.organization.analytics.BetaAnalyticsTimeBucketWidth;
     import com.anthropic.models.beta.organization.analytics.cost.BetaAnalyticsCostGroupBy;
     import com.anthropic.models.beta.organization.analytics.cost.CostListParams;
     import java.time.OffsetDateTime;

     void main() {
         AnthropicClient client = AnthropicOkHttpClient.fromEnv();

         var params = CostListParams.builder()
             .startingAt(OffsetDateTime.parse("2026-06-09T00:00:00Z"))
             .endingAt(OffsetDateTime.parse("2026-06-23T00:00:00Z"))
             .timeBucketWidth(BetaAnalyticsTimeBucketWidth.DAY)
             .addActorType(BetaAnalyticsActorType.USER_ACTOR)
             .addGroupBy(BetaAnalyticsCostGroupBy.ACTOR)
             .limit(1000)
             .build();
         var costRows = client.beta().organization().analytics().cost().list(params);

         for (var costRow : costRows.autoPager()) {
             costRow.group().actor().flatMap(actor -> actor.user()).ifPresent(user ->
                 IO.println(user.userId() + " " + costRow.startingAt() + ": " + costRow.cost().amount())
             );
         }
     }
     ```

     ```php PHP
     use Anthropic\Beta\Organization\Analytics\AnalyticsReportUserActor;
     // ...

     $client = new Client();

     $costRows = $client->beta->organization->analytics->cost->list(
         startingAt: new \DateTimeImmutable('2026-06-09T00:00:00Z'),
         endingAt: new \DateTimeImmutable('2026-06-23T00:00:00Z'),
         timeBucketWidth: '1d',
         actorTypes: ['user_actor'],
         groupBy: ['actor'],
         limit: 1000,
     );

     foreach ($costRows->pagingEachItem() as $costRow) {
         $actor = $costRow->group->actor;
         if ($actor instanceof AnalyticsReportUserActor) {
             $startingAt = $costRow->startingAt->format(\DateTimeInterface::ATOM);
             echo "{$actor->userID} {$startingAt}: {$costRow->cost->amount}\n";
         }
     }
     ```

     ```ruby Ruby
     require "anthropic"

     client = Anthropic::Client.new

     page = client.beta.organization.analytics.cost.list(
       starting_at: Time.utc(2026, 6, 9),
       ending_at: Time.utc(2026, 6, 23),
       time_bucket_width: :"1d",
       actor_types: [:user_actor],
       group_by: [:actor],
       limit: 1000
     )

     page.auto_paging_each do |cost_row|
       actor = cost_row.group.actor
       if actor.is_a?(Anthropic::Models::Beta::Organization::BetaAnalyticsReportUserActor)
         puts "#{actor.user_id} #{cost_row.starting_at}: #{cost_row.cost.amount}"
       end
     end
     ```

     ```rust Rust
     use anthropic::{
         Client, Timestamp,
         types::beta::organization::analytics::{
             BetaAnalyticsActor, BetaAnalyticsActorType, BetaAnalyticsTimeBucketWidth,
             cost::{BetaAnalyticsCostGroupBy, CostListParams},
         },
     };

     #[tokio::main]
     async fn main() -> anthropic::Result<()> {
         let client = Client::from_env()?;

         let params = CostListParams::builder()
             .starting_at(Timestamp::try_from("2026-06-09T00:00:00Z")?)
             .ending_at(Timestamp::try_from("2026-06-23T00:00:00Z")?)
             .time_bucket_width(BetaAnalyticsTimeBucketWidth::Day)
             .actor_types([BetaAnalyticsActorType::UserActor])
             .group_by([BetaAnalyticsCostGroupBy::Actor])
             .limit(1000)
             .build();
         let mut cost_rows = client
             .beta()
             .organization()
             .analytics()
             .cost()
             .list(params)
             .auto_pager();

         while let Some(cost_row) = cost_rows.try_next().await? {
             if let Some(BetaAnalyticsActor::User(actor)) = cost_row.group.actor {
                 println!(
                     "{} {}: {}",
                     actor.user_id, cost_row.starting_at, cost_row.cost.amount
                 );
             }
         }
         Ok(())
     }
     ```
   </CodeGroup>

   With `time_bucket_width` set to `1d`, each member has one row for each day with usage. Page through all results to collect each member’s full series.

2. Group rows by `group.actor.user_id`. For each member, sum the most recent 7 days and the prior 7 days. Flag members whose recent total is more than your chosen multiple of the prior total (for example, more than three times). Cost for recent days can still change, and the last day might be partial (see [Data freshness](https://platform.claude.com/docs/en/manage-claude/usage-cost-analytics-api#data-freshness)). To leave that day out, set both `starting_at` and `ending_at` 1 day earlier in step 1.

3. Act on flagged members: adjust the cap with `POST /v1/organizations/spend_limits`, or contact the member.
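
The week-over-week comparison in step 2 can be sketched as follows. This is a minimal sketch that assumes the rows are already fetched as JSON dictionaries, that `starting_at` is a UTC timestamp string like the ones in the request, and that all rows share one currency. The function names, the `min_recent` floor, and the sample values are hypothetical.

```python
from collections import defaultdict
from datetime import datetime, timedelta, timezone
from decimal import Decimal


def flag_spend_jumps(cost_rows, ending_at, multiple=3, min_recent=Decimal("0")):
    """Hypothetical helper: return user IDs whose recent week jumped."""
    midpoint = ending_at - timedelta(days=7)
    start = ending_at - timedelta(days=14)
    recent, prior = defaultdict(Decimal), defaultdict(Decimal)

    for row in cost_rows:
        user_id = row["group"]["actor"]["user_id"]
        # Assumption: starting_at looks like "2026-06-09T00:00:00Z".
        day = datetime.fromisoformat(row["starting_at"].replace("Z", "+00:00"))
        amount = Decimal(row["cost"]["amount"])
        if midpoint <= day < ending_at:
            recent[user_id] += amount
        elif start <= day < midpoint:
            prior[user_id] += amount

    # Days without usage have no row, so a missing prior week sums to zero.
    return sorted(
        user_id
        for user_id, total in recent.items()
        if total > multiple * prior[user_id] and total >= min_recent
    )


def sample_row(user_id, day, amount):
    """Build a hypothetical row with only the fields used above."""
    return {
        "group": {"actor": {"user_id": user_id}},
        "starting_at": f"2026-06-{day:02d}T00:00:00Z",
        "cost": {"amount": amount},
    }


rows = [
    sample_row("user_01AbCdEfGh", 10, "1000"),
    sample_row("user_01AbCdEfGh", 20, "4000"),
    sample_row("user_01JkLmNoPq", 12, "2000"),
    sample_row("user_01JkLmNoPq", 18, "2500"),
]
ending_at = datetime(2026, 6, 23, tzinfo=timezone.utc)
print(flag_spend_jumps(rows, ending_at))  # ['user_01AbCdEfGh']
```

Comparing with multiplication avoids dividing by a zero prior week, but it also flags any member who had no spend the week before. Raise `min_recent` to filter out small amounts from newly active members.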

### Temporarily raise a member’s spend limit during an incident

Give an incident responder room to work: raise their spend cap when the incident starts, and roll it back after the incident closes. Gate the raise on your incident management system, for example, by requiring a live incident ID with the member assigned to it.

1. Read the member’s current cap. For the rollback, record both the cap and whether it is a per-user override or an inherited default:

   <CodeGroup>
     ```bash cURL
     curl -g "https://api.anthropic.com/v1/organizations/spend_limits/effective?user_ids[]=user_01AbCdEfGh&period[]=monthly" \
       -H "x-api-key: $ANTHROPIC_API_KEY" \
       -H "anthropic-version: 2026-10-21"
     ```

     ```bash CLI
     ant beta:organization:spend-limits:effective list \
       --user-id user_01AbCdEfGh \
       --period monthly
     ```

     ```python Python
     import anthropic

     client = anthropic.Anthropic()

     effective_limits = client.beta.organization.spend_limits.effective.list(
         user_ids=["user_01AbCdEfGh"], period=["monthly"]
     )

     for effective_limit in effective_limits:
         scope = effective_limit.scope
         if scope.type == "user":
             amount = effective_limit.amount or "unlimited"
             print(f"{scope.user_id}: {effective_limit.period_to_date_spend} of {amount}")
     ```

     ```typescript TypeScript
     import Anthropic from "@anthropic-ai/sdk";

     const client = new Anthropic();

     const effectiveLimits = await client.beta.organization.spendLimits.effective.list({
       user_ids: ["user_01AbCdEfGh"],
       period: ["monthly"]
     });

     for await (const effectiveLimit of effectiveLimits) {
       const { scope } = effectiveLimit;
       if (scope.type === "user") {
         const amount = effectiveLimit.amount ?? "unlimited";
         console.log(`${scope.user_id}: ${effectiveLimit.period_to_date_spend} of ${amount}`);
       }
     }
     ```

     ```csharp C#
     using Anthropic;
     using Anthropic.Models.Beta.Organization.SpendLimits;

     AnthropicClient client = new();

     var page = await client.Beta.Organization.SpendLimits.Effective.List(
         new() { UserIds = ["user_01AbCdEfGh"], Period = [BetaSpendLimitPeriod.Monthly] }
     );

     await foreach (var effectiveLimit in page.Paginate())
     {
         if (effectiveLimit.Scope.TryPickBetaSpendLimitUser(out var userScope))
         {
             var amount = effectiveLimit.Amount ?? "unlimited";
             Console.WriteLine($"{userScope.UserID}: {effectiveLimit.PeriodToDateSpend} of {amount}");
         }
     }
     ```

     ```go Go
     client := anthropic.NewClient()

     effectiveLimits := client.Beta.Organization.SpendLimits.Effective.ListAutoPaging(context.Background(), anthropic.BetaOrganizationSpendLimitEffectiveListParams{
     	UserIDs: []string{"user_01AbCdEfGh"},
     	Period:  []anthropic.BetaSpendLimitPeriod{anthropic.BetaSpendLimitPeriodMonthly},
     })

     for effectiveLimits.Next() {
     	effectiveLimit := effectiveLimits.Current()
     	if userScope, ok := effectiveLimit.Scope.AsAny().(anthropic.BetaSpendLimitUserScope); ok {
     		amount := effectiveLimit.Amount
     		if !effectiveLimit.JSON.Amount.Valid() {
     			amount = "unlimited"
     		}
     		fmt.Printf("%s: %s of %s\n", userScope.UserID, effectiveLimit.PeriodToDateSpend, amount)
     	}
     }
     if err := effectiveLimits.Err(); err != nil {
     	log.Fatal(err)
     }
     ```

     ```java Java
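     import com.anthropic.client.AnthropicClient;
     import com.anthropic.client.okhttp.AnthropicOkHttpClient;
     import com.anthropic.models.beta.organization.spendlimits.BetaSpendLimitPeriod;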
     import com.anthropic.models.beta.organization.spendlimits.effective.EffectiveListParams;

     void main() {
         AnthropicClient client = AnthropicOkHttpClient.fromEnv();

         var params = EffectiveListParams.builder()
             .addUserId("user_01AbCdEfGh")
             .addPeriod(BetaSpendLimitPeriod.MONTHLY)
             .build();
         var effectiveLimits = client.beta().organization().spendLimits().effective().list(params);

         for (var effectiveLimit : effectiveLimits.autoPager()) {
             var amount = effectiveLimit.amount().orElse("unlimited");
             effectiveLimit.scope().user().ifPresent(userScope ->
                 IO.println(userScope.userId() + ": " + effectiveLimit.periodToDateSpend() + " of " + amount)
             );
         }
     }
     ```

     ```php PHP
     use Anthropic\Beta\Organization\SpendLimits\SpendLimitUserScope;
     // ...

     $client = new Client();

     $effectiveLimits = $client->beta->organization->spendLimits->effective->list(
         userIDs: ['user_01AbCdEfGh'],
         period: ['monthly'],
     );

     foreach ($effectiveLimits->pagingEachItem() as $effectiveLimit) {
         $scope = $effectiveLimit->scope;
         if ($scope instanceof SpendLimitUserScope) {
             $amount = $effectiveLimit->amount ?? 'unlimited';
             echo "{$scope->userID}: {$effectiveLimit->periodToDateSpend} of {$amount}\n";
         }
     }
     ```

     ```ruby Ruby
     require "anthropic"

     client = Anthropic::Client.new

     page = client.beta.organization.spend_limits.effective.list(
       user_ids: ["user_01AbCdEfGh"],
       period: [:monthly]
     )

     page.auto_paging_each do |effective_limit|
       scope = effective_limit.scope
       if scope.is_a?(Anthropic::Models::Beta::Organization::BetaSpendLimitUserScope)
         amount = effective_limit.amount || "unlimited"
         puts "#{scope.user_id}: #{effective_limit.period_to_date_spend} of #{amount}"
       end
     end
     ```

     ```rust Rust
     use anthropic::{
         Client,
         types::beta::organization::spend_limits::{
             BetaSpendLimitPeriod, BetaSpendSummaryScope, effective::EffectiveListParams,
         },
     };

     #[tokio::main]
     async fn main() -> anthropic::Result<()> {
         let client = Client::from_env()?;

         let params = EffectiveListParams::new()
             .user_ids(["user_01AbCdEfGh"])
             .period([BetaSpendLimitPeriod::Monthly]);
         let mut effective_limits = client
             .beta()
             .organization()
             .spend_limits()
             .effective()
             .list(params)
             .auto_pager();

         while let Some(effective_limit) = effective_limits.try_next().await? {
             if let BetaSpendSummaryScope::User(scope) = effective_limit.scope {
                 let spend = effective_limit.period_to_date_spend;
                 let amount = effective_limit.amount.as_deref().unwrap_or("unlimited");
                 println!("{}: {spend} of {amount}", scope.user_id);
             }
         }
         Ok(())
     }
     ```
   </CodeGroup>

2. Raise the cap, and keep the returned `id` for the rollback:

   <CodeGroup>
     ```bash cURL
     curl -X POST "https://api.anthropic.com/v1/organizations/spend_limits" \
       -H "content-type: application/json" \
       -H "x-api-key: $ANTHROPIC_API_KEY" \
       -H "anthropic-version: 2026-10-21" \
       -d '{
         "scope": {"type": "user", "user_id": "user_01AbCdEfGh"},
         "amount": "500000",
         "period": "monthly"
       }'
     ```

     ```bash CLI
     ant beta:organization:spend-limits set \
       --scope '{type: user, user_id: user_01AbCdEfGh}' \
       --amount 500000 \
       --period monthly
     ```

     ```python Python
     import anthropic

     client = anthropic.Anthropic()

     spend_limit = client.beta.organization.spend_limits.set(
         scope={"type": "user", "user_id": "user_01AbCdEfGh"},
         amount="500000",
         period="monthly",
     )

     print(f"id: {spend_limit.id}")
     print(f"amount: {spend_limit.amount}")
     ```

     ```typescript TypeScript
     import Anthropic from "@anthropic-ai/sdk";

     const client = new Anthropic();

     const spendLimit = await client.beta.organization.spendLimits.set({
       scope: { type: "user", user_id: "user_01AbCdEfGh" },
       amount: "500000",
       period: "monthly"
     });

     console.log(`id: ${spendLimit.id}`);
     console.log(`amount: ${spendLimit.amount}`);
     ```

     ```csharp C#
     using Anthropic;
     using Anthropic.Models.Beta.Organization.SpendLimits;

     AnthropicClient client = new();

     var spendLimit = await client.Beta.Organization.SpendLimits.Set(
         new()
         {
             Scope = new BetaSpendLimitUserScope("user_01AbCdEfGh"),
             Amount = "500000",
             Period = BetaSpendLimitPeriod.Monthly,
         }
     );

     Console.WriteLine($"id: {spendLimit.ID}");
     Console.WriteLine($"amount: {spendLimit.Amount}");
     ```

     ```go Go
     client := anthropic.NewClient()

     spendLimit, err := client.Beta.Organization.SpendLimits.Set(context.Background(), anthropic.BetaOrganizationSpendLimitSetParams{
     	Scope: anthropic.BetaOrganizationSpendLimitSetParamsScopeUnion{
     		OfUser: &anthropic.BetaSpendLimitUserScopeParam{UserID: "user_01AbCdEfGh"},
     	},
     	Amount: anthropic.String("500000"),
     	Period: anthropic.BetaSpendLimitPeriodMonthly,
     })
     if err != nil {
     	log.Fatal(err)
     }

     fmt.Printf("id: %s\n", spendLimit.ID)
     fmt.Printf("amount: %s\n", spendLimit.Amount)
     ```

     ```java Java
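     import com.anthropic.client.AnthropicClient;
     import com.anthropic.client.okhttp.AnthropicOkHttpClient;
     import com.anthropic.models.beta.organization.spendlimits.BetaSpendLimitPeriod;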
     import com.anthropic.models.beta.organization.spendlimits.SpendLimitSetParams;

     void main() {
         AnthropicClient client = AnthropicOkHttpClient.fromEnv();

         var params = SpendLimitSetParams.builder()
             .userScope("user_01AbCdEfGh")
             .amount("500000")
             .period(BetaSpendLimitPeriod.MONTHLY)
             .build();
         var spendLimit = client.beta().organization().spendLimits().set(params);

         IO.println("id: " + spendLimit.id());
         IO.println("amount: " + spendLimit.amount().orElseThrow());
     }
     ```

     ```php PHP
     use Anthropic\Beta\Organization\SpendLimits\SpendLimitUserScope;
     // ...

     $client = new Client();

     $spendLimit = $client->beta->organization->spendLimits->set(
         scope: SpendLimitUserScope::with(userID: 'user_01AbCdEfGh'),
         amount: '500000',
         period: 'monthly',
     );

     echo "id: {$spendLimit->id}\n";
     echo "amount: {$spendLimit->amount}\n";
     ```

     ```ruby Ruby
     require "anthropic"

     client = Anthropic::Client.new

     spend_limit = client.beta.organization.spend_limits.set(
       scope: { type: :user, user_id: "user_01AbCdEfGh" },
       amount: "500000",
       period: :monthly
     )

     puts "id: #{spend_limit.id}"
     puts "amount: #{spend_limit.amount}"
     ```

     ```rust Rust
     use anthropic::{
         Client,
         types::beta::organization::spend_limits::{
             BetaSpendLimitPeriod, SpendLimitSetParams, SpendLimitSetScope,
         },
     };

     #[tokio::main]
     async fn main() -> anthropic::Result<()> {
         let client = Client::from_env()?;

         let params = SpendLimitSetParams::builder()
             .scope(SpendLimitSetScope::user("user_01AbCdEfGh"))
             .amount("500000")
             .period(BetaSpendLimitPeriod::Monthly)
             .build();
         let spend_limit = client
             .beta()
             .organization()
             .spend_limits()
             .set(params)
             .await?;

         println!("id: {}", spend_limit.id);
         println!(
             "amount: {}",
             spend_limit.amount.as_deref().unwrap_or("none")
         );
         Ok(())
     }
     ```
   </CodeGroup>

3. If responders need broader access during an incident, pre-provision an incident-responders group whose [custom role](https://platform.claude.com/docs/en/manage-claude/user-management#custom-roles) grants that access, and add the member to the group while the incident is open:

   <CodeGroup>
     ```bash cURL
     curl -X POST "https://api.anthropic.com/v1/organizations/rbac_groups/rbac_group_01UvWxYzAbCdEfGhIjKlMn/members" \
       -H "content-type: application/json" \
       -H "x-api-key: $ANTHROPIC_API_KEY" \
       -H "anthropic-version: 2026-10-21" \
       -d '{"user_id": "user_01AbCdEfGh"}'
     ```

     ```bash CLI
     ant beta:organization:rbac-groups:members add \
       --rbac-group-id rbac_group_01UvWxYzAbCdEfGhIjKlMn \
       --user-id user_01AbCdEfGh
     ```

     ```python Python
     import anthropic

     client = anthropic.Anthropic()

     member = client.beta.organization.rbac_groups.members.add(
         "rbac_group_01UvWxYzAbCdEfGhIjKlMn", user_id="user_01AbCdEfGh"
     )

     print(f"user_id: {member.user_id}")
     print(f"rbac_group_id: {member.rbac_group_id}")
     ```

     ```typescript TypeScript
     import Anthropic from "@anthropic-ai/sdk";

     const client = new Anthropic();

     const member = await client.beta.organization.rbacGroups.members.add(
       "rbac_group_01UvWxYzAbCdEfGhIjKlMn",
       {
         user_id: "user_01AbCdEfGh"
       }
     );

     console.log(`user_id: ${member.user_id}`);
     console.log(`rbac_group_id: ${member.rbac_group_id}`);
     ```

     ```csharp C#
     using Anthropic;

     AnthropicClient client = new();

     var member = await client.Beta.Organization.RbacGroups.Members.Add(
         "rbac_group_01UvWxYzAbCdEfGhIjKlMn",
         new() { UserID = "user_01AbCdEfGh" }
     );

     Console.WriteLine($"user_id: {member.UserID}");
     Console.WriteLine($"rbac_group_id: {member.RbacGroupID}");
     ```

     ```go Go
     client := anthropic.NewClient()

     member, err := client.Beta.Organization.RBACGroups.Members.Add(
     	context.Background(),
     	"rbac_group_01UvWxYzAbCdEfGhIjKlMn",
     	anthropic.BetaOrganizationRBACGroupMemberAddParams{
     		UserID: "user_01AbCdEfGh",
     	},
     )
     if err != nil {
     	log.Fatal(err)
     }

     fmt.Printf("user_id: %s\n", member.UserID)
     fmt.Printf("rbac_group_id: %s\n", member.RBACGroupID)
     ```

     ```java Java
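     import com.anthropic.client.AnthropicClient;
     import com.anthropic.client.okhttp.AnthropicOkHttpClient;
     import com.anthropic.models.beta.organization.rbacgroups.members.MemberAddParams;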

     void main() {
         AnthropicClient client = AnthropicOkHttpClient.fromEnv();

         var params = MemberAddParams.builder()
             .userId("user_01AbCdEfGh")
             .build();
         var member = client.beta().organization().rbacGroups().members()
             .add("rbac_group_01UvWxYzAbCdEfGhIjKlMn", params);

         IO.println("user_id: " + member.userId());
         IO.println("rbac_group_id: " + member.rbacGroupId());
     }
     ```

     ```php PHP
     use Anthropic\Client;

     $client = new Client();

     $member = $client->beta->organization->rbacGroups->members->add(
         'rbac_group_01UvWxYzAbCdEfGhIjKlMn',
         userID: 'user_01AbCdEfGh',
     );

     echo "user_id: {$member->userID}\n";
     echo "rbac_group_id: {$member->rbacGroupID}\n";
     ```

     ```ruby Ruby
     require "anthropic"

     client = Anthropic::Client.new

     member = client.beta.organization.rbac_groups.members.add(
       "rbac_group_01UvWxYzAbCdEfGhIjKlMn",
       user_id: "user_01AbCdEfGh"
     )

     puts "user_id: #{member.user_id}"
     puts "rbac_group_id: #{member.rbac_group_id}"
     ```

     ```rust Rust
     let client = Client::from_env()?;

     let params = MemberAddParams::builder()
         .rbac_group_id("rbac_group_01UvWxYzAbCdEfGhIjKlMn")
         .user_id("user_01AbCdEfGh")
         .build();
     let member = client
         .beta()
         .organization()
         .rbac_groups()
         .members()
         .add(params)
         .await?;

     println!("user_id: {}", member.user_id);
     println!("rbac_group_id: {}", member.rbac_group_id);
     ```
   </CodeGroup>

   See [User management](https://platform.claude.com/docs/en/manage-claude/user-management#groups) for the group endpoints.

4. When your incident system marks the incident closed, roll both changes back. If the member had a per-user override before step 2, restore the spend limit you recorded in step 1. If they had none, delete the override with `DELETE /v1/organizations/spend_limits/{spend_limit_id}`, using the `id` returned in step 2. Then remove the member from the group with `DELETE /v1/organizations/rbac_groups/{rbac_group_id}/members/{user_id}`.
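
The rollback branch in step 4 can be sketched as a function that builds the two requests without sending them. This is a minimal sketch: the paths and request body come from the steps above, while the function name, its parameters, the `example_limit_id` placeholder, and the convention that `previous_override` is `None` when the member had no override are hypothetical.

```python
BASE = "/v1/organizations"


def rollback_requests(user_id, rbac_group_id, incident_limit_id, previous_override):
    """Hypothetical helper: return (method, path, body) tuples for the rollback."""
    if previous_override is None:
        # No earlier override: delete the incident override so defaults apply again.
        restore = ("DELETE", f"{BASE}/spend_limits/{incident_limit_id}", None)
    else:
        # Earlier override: write the recorded amount back for the same period.
        body = {
            "scope": {"type": "user", "user_id": user_id},
            "amount": previous_override,
            "period": "monthly",
        }
        restore = ("POST", f"{BASE}/spend_limits", body)

    leave_group = ("DELETE", f"{BASE}/rbac_groups/{rbac_group_id}/members/{user_id}", None)
    return [restore, leave_group]


# "example_limit_id" is a placeholder for the id returned when the cap was raised.
plan = rollback_requests(
    "user_01AbCdEfGh", "rbac_group_01UvWxYzAbCdEfGhIjKlMn", "example_limit_id", None
)
for method, path, body in plan:
    print(method, path, body)
```

Deleting the override matters when the original cap was inherited: writing that value back with `POST` would leave a per-user override in place instead of returning the member to the inherited default.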

## Frequently asked questions

### Does setting a spend limit directly resolve a member’s pending increase request?

No. `POST /v1/organizations/spend_limits` writes the override but leaves the pending request untouched. Use `POST /v1/organizations/spend_limit_increase_requests/{id}/approve` to resolve the request and write the override in one call.
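
Automation that raises caps can therefore check for a pending request before choosing an endpoint. This is a minimal sketch that only selects the path; the function name, the mapping of user IDs to pending request IDs, and the `example_request_id` placeholder are hypothetical.

```python
def raise_cap_path(user_id, pending_requests):
    """Hypothetical helper: pick the POST path for raising a member's cap."""
    # Assumption: pending_requests maps user IDs to pending request IDs.
    request_id = pending_requests.get(user_id)
    if request_id is not None:
        # Approving resolves the request and writes the override in one call.
        return f"/v1/organizations/spend_limit_increase_requests/{request_id}/approve"
    # Nothing pending, so write the override directly.
    return "/v1/organizations/spend_limits"


pending = {"user_01AbCdEfGh": "example_request_id"}
print(raise_cap_path("user_01AbCdEfGh", pending))
print(raise_cap_path("user_01JkLmNoPq", pending))
```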

### What happens when you delete a per-user override?

The member falls back to the limit they inherit from the hierarchy: their group, seat-tier, or organization default. If no default exists at any level, the member’s spend is unlimited.

### Can you set a seat-tier or organization-wide default through this API?

No. This API writes only per-user overrides. Configure seat-tier, group, and organization-level defaults in claude.ai Organization settings.

### Why does `period_to_date_spend` sometimes read as `"0"` for an active member?

The spend reading can be temporarily unavailable. In that case, the field reads `"0"` instead of the request returning an error. Treat the field as informational, because `"0"` does not always mean the member has no spend.
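
One way to guard a dashboard or alert against this is to keep the last positive reading and mark a sudden `"0"` as stale. This is a minimal sketch that assumes spend does not drop to zero within a period and that you clear the stored value when a new period starts; the function name and sample values are hypothetical.

```python
from decimal import Decimal


def reconcile_spend(reading, last_known):
    """Hypothetical helper: return (spend, is_stale) for a period_to_date_spend value."""
    current = Decimal(reading)
    # Assumption: last_known belongs to the same period, or is None after a reset.
    if current == 0 and last_known is not None and last_known > 0:
        return last_known, True  # Likely unavailable: reuse the earlier reading.
    return current, False


print(reconcile_spend("0", Decimal("4200")))     # (Decimal('4200'), True)
print(reconcile_spend("4500", Decimal("4200")))  # (Decimal('4500'), False)
```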

## See also

<CardGroup cols={2}>
  <Card title="Spend Limits API reference" href="https://platform.claude.com/docs/en/api/beta/organization/spend_limits">
    Generated request and response schemas for every Spend Limits API endpoint.
  </Card>

  <Card title="Spend Limit Increase Requests API reference" href="https://platform.claude.com/docs/en/api/beta/organization/spend_limits/increase_requests">
    Generated request and response schemas for the increase-request endpoints.
  </Card>

  <Card title="Usage and Cost Analytics API" href="https://platform.claude.com/docs/en/manage-claude/usage-cost-analytics-api">
    Track token usage and costs for your organization.
  </Card>
</CardGroup>