---
title: Usage and Cost Analytics API
url: https://platform.claude.com/docs/en/manage-claude/usage-cost-analytics-api
description: Query token usage and cost for your Claude Console or Claude Enterprise organization by model, workspace, API key, actor, and more.
---

<Tip>
  The Admin API isn’t available to organizations on the claude.ai Team plan, and an individual Claude Console account can’t create an Admin API key.
</Tip>

If your company has a Claude Console organization, you can use the Admin API with that organization; see [Admin API keys and tokens](https://platform.claude.com/docs/en/manage-claude/admin-api-keys). An individual Console account must first set up an organization on the [Organization settings](https://platform.claude.com/settings/organization) page of the Claude Console.

The Usage and Cost Analytics API reports historical token usage and cost for your organization, broken down by the dimensions you choose, such as model, workspace, API key, or the user or service account behind each request. For Claude Console organizations, this data is similar to what the [Usage](https://platform.claude.com/spending/api-usage) and [Cost](https://platform.claude.com/spending/cost) pages of the Claude Console show.

The API has two endpoints:

* `GET /v1/organizations/analytics/usage` reports token counts and request counts.
* `GET /v1/organizations/analytics/cost` reports cost in USD.

The Usage and Cost Analytics API is in beta. Send the `anthropic-beta: analytics-usage-cost-2026-08-24` header and an [`anthropic-version`](https://platform.claude.com/docs/en/api/versioning) header on every request. The SDKs and the `ant` CLI send both headers for you. They also fetch the remaining pages as you read the results, so with these tools `limit` sets only the page size, not the total number of rows.

Use this API to:

* **Attribute spend:** Break down cost and token usage by workspace, API key, model, service tier, or the identity that made each request.
* **Charge back by project:** In a Claude Enterprise organization, break down cost and token usage by [claude.ai project and project tag](https://platform.claude.com/docs/en/manage-claude/usage-cost-analytics-api/projects-and-project-tags).
* **Find top consumers:** Rank results by tokens, requests, or cost to answer questions such as “which API keys spend the most this month?”
* **Build time series:** Split results into daily, hourly, or per-minute buckets for dashboards and finance reports.
* **Integrate once:** The same endpoints, parameters, and response fields serve Claude Console and Claude Enterprise organizations.

The credential you send depends on your organization type. Claude Console organizations use a [Console Admin API key](https://platform.claude.com/docs/en/manage-claude/admin-api-keys#create-a-key-for-a-claude-console-organization) or another [Admin API credential](https://platform.claude.com/docs/en/manage-claude/admin-api#authentication), such as an access token with the `org:admin` scope. To get such a token, see the Admin API page’s [Access token](https://platform.claude.com/docs/en/manage-claude/admin-api#oauth-bearer-token) section.

Claude Enterprise organizations use a key with the `read:analytics` scope. The primary owner turns on the Analytics API in claude.ai, then creates the key there. See the Analytics APIs page’s [Get access to the Claude Enterprise Analytics API](https://platform.claude.com/docs/en/manage-claude/analytics-api#get-access-to-the-claude-enterprise-analytics-api) section.

To report across a parent organization’s child organizations, use a `read:analytics` key created at the parent organization level. See the [Report across a parent organization](https://platform.claude.com/docs/en/manage-claude/usage-cost-analytics-api#report-across-a-parent-organization) section.

On Claude Models on Google Cloud (Anthropic managed) and Claude Platform on AWS, requests use the platform’s own credentials instead. See [On a cloud platform](https://platform.claude.com/docs/en/manage-claude/usage-cost-analytics-api#on-a-cloud-platform).

The examples on this page read a key from the `ANTHROPIC_API_KEY` environment variable, so set it to your key before you run them. To use an access token, set `ANTHROPIC_AUTH_TOKEN` instead and unset `ANTHROPIC_API_KEY`, because the SDKs and the `ant` CLI use the key when both are set. In a direct HTTP request, send the token in an `authorization: Bearer` header in place of the `x-api-key` header.
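
If you call the endpoints over plain HTTP, you assemble these headers yourself. The following minimal sketch mirrors the precedence just described: the key wins when both variables are set. `build_headers` is a hypothetical helper, not part of any SDK, and the version values are the ones used in this page’s cURL examples.

```python
import os
from collections.abc import Mapping


def build_headers(env: Mapping[str, str] = os.environ) -> dict[str, str]:
    """Hypothetical helper: headers for a direct HTTP request to the API."""
    headers = {
        "anthropic-version": "2026-10-21",
        "anthropic-beta": "analytics-usage-cost-2026-08-24",
    }
    if env.get("ANTHROPIC_API_KEY"):
        # Prefer the key when both credentials are set.
        headers["x-api-key"] = env["ANTHROPIC_API_KEY"]
    elif env.get("ANTHROPIC_AUTH_TOKEN"):
        # A token replaces the x-api-key header rather than joining it.
        headers["authorization"] = f"Bearer {env['ANTHROPIC_AUTH_TOKEN']}"
    else:
        raise RuntimeError("Set ANTHROPIC_API_KEY or ANTHROPIC_AUTH_TOKEN")
    return headers


# Placeholder token, for illustration only.
print(build_headers({"ANTHROPIC_AUTH_TOKEN": "example-token"})["authorization"])
# Bearer example-token
```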

## Quick start

Get daily token usage for the first week of September, one row for each model and day:

<CodeGroup>
  ```bash cURL
  curl --globoff "https://api.anthropic.com/v1/organizations/analytics/usage?\
  starting_at=2026-09-01T00:00:00Z&\
  ending_at=2026-09-08T00:00:00Z&\
  time_bucket_width=1d&\
  group_by[]=model&\
  limit=10" \
    -H "anthropic-version: 2026-10-21" \
    -H "anthropic-beta: analytics-usage-cost-2026-08-24" \
    -H "x-api-key: $ANTHROPIC_API_KEY"
  ```

  ```bash CLI
  ant beta:organization:analytics:usage list \
    --starting-at 2026-09-01T00:00:00Z \
    --ending-at 2026-09-08T00:00:00Z \
    --time-bucket-width 1d \
    --group-by model \
    --limit 10
  ```

  ```python Python
  import anthropic

  client = anthropic.Anthropic()

  rows = client.beta.organization.analytics.usage.list(
      starting_at="2026-09-01T00:00:00Z",
      ending_at="2026-09-08T00:00:00Z",
      time_bucket_width="1d",
      group_by=["model"],
      limit=10,
  )

  for row in rows:
      print(f"{row.starting_at} {row.group.model}: {row.usage.total_tokens}")
  ```

  ```typescript TypeScript
  import Anthropic from "@anthropic-ai/sdk";

  const client = new Anthropic();

  const rows = await client.beta.organization.analytics.usage.list({
    starting_at: "2026-09-01T00:00:00Z",
    ending_at: "2026-09-08T00:00:00Z",
    time_bucket_width: "1d",
    group_by: ["model"],
    limit: 10
  });

  for await (const row of rows) {
    console.log(`${row.starting_at} ${row.group.model}: ${row.usage.total_tokens}`);
  }
  ```

  ```csharp C#
  using Anthropic;
  using Anthropic.Models.Beta.Organization.Analytics;
  using Anthropic.Models.Beta.Organization.Analytics.Usage;

  AnthropicClient client = new();

  var page = await client.Beta.Organization.Analytics.Usage.List(
      new()
      {
          StartingAt = DateTimeOffset.Parse("2026-09-01T00:00:00Z"),
          EndingAt = DateTimeOffset.Parse("2026-09-08T00:00:00Z"),
          TimeBucketWidth = BetaAnalyticsTimeBucketWidth.Day,
          GroupBy = [BetaAnalyticsUsageGroupBy.Model],
          Limit = 10,
      }
  );

  await foreach (var row in page.Paginate())
  {
      Console.WriteLine($"{row.StartingAt} {row.Group.Model}: {row.Usage.TotalTokens}");
  }
  ```

  ```go Go
  package main

  import (
  	"context"
  	"fmt"
  	"log"
  	"time"

  	"github.com/anthropics/anthropic-sdk-go/v2"
  )

  func main() {
  	client := anthropic.NewClient()

  	rows := client.Beta.Organization.Analytics.Usage.ListAutoPaging(context.Background(), anthropic.BetaOrganizationAnalyticsUsageListParams{
  		StartingAt:      time.Date(2026, time.September, 1, 0, 0, 0, 0, time.UTC),
  		EndingAt:        anthropic.Time(time.Date(2026, time.September, 8, 0, 0, 0, 0, time.UTC)),
  		TimeBucketWidth: anthropic.BetaAnalyticsTimeBucketWidthDay,
  		GroupBy:         []anthropic.BetaAnalyticsUsageGroupBy{anthropic.BetaAnalyticsUsageGroupByModel},
  		Limit:           anthropic.Int(10),
  	})

  	for rows.Next() {
  		row := rows.Current()
  		fmt.Printf("%s %s: %d\n", row.StartingAt.Format(time.RFC3339), row.Group.Model, row.Usage.TotalTokens)
  	}
  	if err := rows.Err(); err != nil {
  		log.Fatal(err)
  	}
  }
  ```

  ```java Java
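  import com.anthropic.client.AnthropicClient;
  import com.anthropic.client.okhttp.AnthropicOkHttpClient;
  import com.anthropic.models.beta.organization.analytics.BetaAnalyticsTimeBucketWidth;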
  import com.anthropic.models.beta.organization.analytics.usage.BetaAnalyticsUsageGroupBy;
  import com.anthropic.models.beta.organization.analytics.usage.UsageListParams;
  import java.time.OffsetDateTime;

  void main() {
      AnthropicClient client = AnthropicOkHttpClient.fromEnv();

      var params = UsageListParams.builder()
          .startingAt(OffsetDateTime.parse("2026-09-01T00:00:00Z"))
          .endingAt(OffsetDateTime.parse("2026-09-08T00:00:00Z"))
          .timeBucketWidth(BetaAnalyticsTimeBucketWidth.DAY)
          .addGroupBy(BetaAnalyticsUsageGroupBy.MODEL)
          .limit(10)
          .build();
      var rows = client.beta().organization().analytics().usage().list(params);

      for (var row : rows.autoPager()) {
          IO.println(row.startingAt() + " " + row.group().model().orElse(null) + ": " + row.usage().totalTokens());
      }
  }
  ```

  ```php PHP
  <?php

  require_once __DIR__ . '/vendor/autoload.php';

  use Anthropic\Client;

  $client = new Client();

  $rows = $client->beta->organization->analytics->usage->list(
      startingAt: new \DateTimeImmutable('2026-09-01T00:00:00Z'),
      endingAt: new \DateTimeImmutable('2026-09-08T00:00:00Z'),
      timeBucketWidth: '1d',
      groupBy: ['model'],
      limit: 10,
  );

  foreach ($rows->pagingEachItem() as $row) {
      $startingAt = $row->startingAt->format(\DateTimeInterface::ATOM);
      echo "{$startingAt} {$row->group->model}: {$row->usage->totalTokens}\n";
  }
  ```

  ```ruby Ruby
  require "anthropic"

  client = Anthropic::Client.new

  page = client.beta.organization.analytics.usage.list(
    starting_at: Time.utc(2026, 9, 1),
    ending_at: Time.utc(2026, 9, 8),
    time_bucket_width: :"1d",
    group_by: [:model],
    limit: 10
  )

  page.auto_paging_each do |row|
    puts "#{row.starting_at} #{row.group.model}: #{row.usage.total_tokens}"
  end
  ```

  ```rust Rust
  // cargo add anthropic --features admin
  use anthropic::{
      Client, Timestamp,
      types::beta::organization::analytics::{
          BetaAnalyticsTimeBucketWidth,
          usage::{BetaAnalyticsUsageGroupBy, UsageListParams},
      },
  };

  #[tokio::main]
  async fn main() -> anthropic::Result<()> {
      let client = Client::from_env()?;

      let params = UsageListParams::builder()
          .starting_at(Timestamp::try_from("2026-09-01T00:00:00Z")?)
          .ending_at(Timestamp::try_from("2026-09-08T00:00:00Z")?)
          .time_bucket_width(BetaAnalyticsTimeBucketWidth::Day)
          .group_by([BetaAnalyticsUsageGroupBy::Model])
          .limit(10)
          .build();
      let mut rows = client
          .beta()
          .organization()
          .analytics()
          .usage()
          .list(params)
          .auto_pager();

      while let Some(row) = rows.try_next().await? {
          println!(
              "{} {}: {}",
              row.starting_at,
              row.group.model.as_deref().unwrap_or("none"),
              row.usage.total_tokens
          );
      }
      Ok(())
  }
  ```
</CodeGroup>

The response has one row for each model and day that has usage, largest `total_tokens` first. This example shows a single row:

```json
{
  "data": [
    {
      "starting_at": "2026-09-03T00:00:00Z",
      "ending_at": "2026-09-04T00:00:00Z",
      "group": {
        "product": null,
        "model": "claude-sonnet-5",
        "context_window": null,
        "inference_geo": null,
        "speed": null,
        "slack_channel_id": null,
        "claude_tag_category": null,
        "claude_tag_user_id": null,
        "rbac_group_id": null,
        "workspace_id": null,
        "service_tier": null,
        "user_profile_id": null,
        "agent_id": null,
        "environment_id": null,
        "deployment_id": null,
        "session_id": null,
        "actor": null,
        "actor_type": null,
        "api_key_id": null
      },
      "usage": {
        "uncached_input_tokens": 1284500,
        "cache_creation": {
          "ephemeral_1h_input_tokens": 0,
          "ephemeral_5m_input_tokens": 215300
        },
        "cache_read_input_tokens": 3200000,
        "output_tokens": 891000,
        "total_tokens": 5590800,
        "server_tool_use": {
          "web_search_requests": 12
        },
        "requests": 4210
      }
    }
  ],
  "has_more": true,
  "next_page": "page_V2mQ4dkt9HcbX3pLr...",
  "data_refreshed_at": "2026-09-18T16:02:11Z"
}
```
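
The token fields in this sample row add up to its `total_tokens`. The following sketch checks that arithmetic and derives the share of input tokens read from the cache. `input_tokens` and the cache read share are hypothetical names, not API fields.

```python
# The usage object from the sample response.
usage = {
    "uncached_input_tokens": 1284500,
    "cache_creation": {
        "ephemeral_1h_input_tokens": 0,
        "ephemeral_5m_input_tokens": 215300,
    },
    "cache_read_input_tokens": 3200000,
    "output_tokens": 891000,
    "total_tokens": 5590800,
}


def input_tokens(usage: dict) -> int:
    """Hypothetical helper: uncached, cache-written, and cache-read input."""
    return (
        usage["uncached_input_tokens"]
        + sum(usage["cache_creation"].values())
        + usage["cache_read_input_tokens"]
    )


# In the sample row, total_tokens is all input plus output.
total = input_tokens(usage) + usage["output_tokens"]
print(total == usage["total_tokens"])  # True

# Hypothetical derived metric, not returned by the API.
cache_read_share = usage["cache_read_input_tokens"] / input_tokens(usage)
print(f"{cache_read_share:.1%}")  # 68.1%
```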

If you call these endpoints with an Admin API key, give the service that collects this data its own key. Store the key in a secrets manager and rotate it regularly. For a Console Admin API key, setting a [key expiration](https://platform.claude.com/docs/en/manage-claude/api-keys#key-expiration) when you create the key enforces the rotation.

For a Console organization, you can use a [Workload Identity Federation](https://platform.claude.com/docs/en/manage-claude/workload-identity-federation) rule with the [`org:admin` scope](https://platform.claude.com/docs/en/manage-claude/wif-reference#oauth-scopes) instead. The service then gets short-lived tokens, and there’s no long-lived key to leak.

<Tip>
  **Set a User-Agent header for integrations**

  If you’re building an integration, set your User-Agent header to help Anthropic understand usage patterns:

  ```text wrap
  User-Agent: YourApp/1.0.0 (https://yourapp.com)
  ```
</Tip>
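
As a minimal sketch, here is one way to attach that header to a direct HTTP request with Python’s standard library. It assumes you authenticate with `ANTHROPIC_API_KEY`, and the application name and URL are the placeholders from the tip. The code builds the request without sending it.

```python
import os
import urllib.request

request = urllib.request.Request(
    "https://api.anthropic.com/v1/organizations/analytics/usage"
    "?starting_at=2026-09-01T00:00:00Z&ending_at=2026-09-08T00:00:00Z",
    headers={
        "anthropic-version": "2026-10-21",
        "anthropic-beta": "analytics-usage-cost-2026-08-24",
        # Assumption: key-based authentication.
        "x-api-key": os.environ.get("ANTHROPIC_API_KEY", ""),
        # Placeholder: replace with your integration's name, version, and URL.
        "User-Agent": "YourApp/1.0.0 (https://yourapp.com)",
    },
)

# urllib stores header names with only the first letter capitalized.
print(request.get_header("User-agent"))
# YourApp/1.0.0 (https://yourapp.com)
```

Pass `request` to `urllib.request.urlopen` to send it.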

## How results are shaped

* **Every row has three parts:** `starting_at` and `ending_at` give the period the row covers, `group` holds every dimension, and `usage` (or `cost` on the cost endpoint) holds the metrics.
* **Dimensions are null unless grouped:** A dimension in `group` is `null` unless you list it in `group_by[]`. A grouped dimension is also `null` on rows that have no value for it, such as `model` on code execution usage. `group_by[]` takes up to five dimensions.
* **Rows are combinations:** Each row is one combination of the grouped dimensions. With no `group_by[]` and no `time_bucket_width`, the response is a single row that totals the whole range.
* **Time buckets are optional:** Set `time_bucket_width` to `1m`, `1h`, or `1d` to split each combination by UTC bucket; each row’s `starting_at` and `ending_at` are then its bucket’s bounds. Buckets with no usage or cost produce no rows. A recent bucket might also have no rows because its data hasn’t arrived yet (see [Data freshness](https://platform.claude.com/docs/en/manage-claude/usage-cost-analytics-api#data-freshness)).
* **Ranked by default:** The `order_by` metric ranks rows across the whole range, largest first; `order=asc` reverses the order. To build a time series, set `time_bucket_width` and `order_by=time`. Rows then come back one time bucket after another, newest bucket first; `order=asc` puts the oldest bucket first. Within each bucket, the largest rows come first.
* **Filters work with or without grouping:** Most dimensions you can group by have a matching list filter. A misspelled model name matches nothing and returns no error.
* **Filters combine:** Each filter takes up to 100 values. In a query string, use bracket notation, such as `models[]=claude-opus-5-6`, and repeat the filter for each value. The API combines one filter’s values with OR, and it combines different filters with AND.
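
The bracket notation and the two limits in this list can be sketched as a small query builder. `build_query` is a hypothetical helper for the usage endpoint, and its client-side limit checks are an optional convenience rather than something the API requires.

```python
from urllib.parse import urlencode


def build_query(scalars: dict[str, str], lists: dict[str, list[str]]) -> str:
    """Hypothetical helper: encode usage endpoint parameters."""
    pairs = list(scalars.items())
    for name, values in lists.items():
        # group_by[] takes up to five dimensions; each filter up to 100 values.
        maximum = 5 if name == "group_by" else 100
        if len(values) > maximum:
            raise ValueError(f"{name} accepts at most {maximum} values")
        # Repeat the bracketed name once for each value.
        pairs.extend((f"{name}[]", value) for value in values)
    # Leave brackets and colons unescaped, as in the cURL examples.
    return urlencode(pairs, safe="[]:")


# Matches (either model) AND (this workspace).
query = build_query(
    {"starting_at": "2026-09-01T00:00:00Z"},
    {
        "models": ["claude-opus-5-6", "claude-sonnet-5"],
        "workspace_ids": ["wrkspc_01JwQvzr7rXLA5AGx3HKfFUJ"],
        "group_by": ["model"],
    },
)
print(query)
```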

Dimensions such as `model` and `actor` apply to every organization. Some, such as `api_key_id`, apply only to Claude Console organizations, and others, such as `slack_channel_id`, apply only to Claude Enterprise organizations. A dimension that doesn’t apply to your organization is `null` on every row, and its filter matches nothing. The following dimensions are exceptions and return an error instead:

* **`rbac_group_id`:** The dimension returns an error when teams aren’t available to your organization.
* **`organization_id`:** The dimension and its `organization_ids` filter return an error for any caller except a parent organization’s key. The filter is named `organization_ids[]` in cURL, `organizationIds` in Java, `organizationIDs` in PHP, `OrganizationIds` in C#, and `OrganizationIDs` in Go. See [Report across a parent organization](https://platform.claude.com/docs/en/manage-claude/usage-cost-analytics-api#report-across-a-parent-organization).
* **`claude_project_id` and project tags:** Grouping or filtering by either returns a `400` error except for Claude Enterprise organizations with [access to project tags](https://platform.claude.com/docs/en/manage-claude/usage-cost-analytics-api/projects-and-project-tags#before-you-begin). Separate [rules for parent organization keys](https://platform.claude.com/docs/en/manage-claude/usage-cost-analytics-api/projects-and-project-tags/rules-and-limits#if-you-use-a-parent-organizations-key) apply.
* **Chat and session tags:** The rules for project tags also apply when you [include chat and session tags](https://platform.claude.com/docs/en/manage-claude/usage-cost-analytics-api/projects-and-project-tags/chat-and-session-tags).

The API reference for the [usage endpoint](https://platform.claude.com/docs/en/api/beta/organization/analytics/usage/list) and the [cost endpoint](https://platform.claude.com/docs/en/api/beta/organization/analytics/cost/list) lists every dimension, filter, and value.
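
Because empty buckets produce no rows, a chart built straight from a bucketed response skips days. The following sketch fills those gaps for `time_bucket_width=1d`. It assumes the range starts at midnight UTC, that its end is exclusive, and that rows in the same bucket don’t overlap. `fill_daily_gaps` is a hypothetical helper and the sample rows are made up.

```python
from datetime import datetime, timedelta, timezone


def fill_daily_gaps(rows: list[dict], start: datetime, end: datetime) -> list[tuple]:
    """Hypothetical helper: one (date, total_tokens) entry for every UTC day."""
    totals: dict[datetime, int] = {}
    for row in rows:
        day = datetime.fromisoformat(row["starting_at"].replace("Z", "+00:00"))
        # Assumption: rows within a bucket don't overlap, so they can be summed.
        totals[day] = totals.get(day, 0) + row["usage"]["total_tokens"]

    series = []
    day = start  # Assumption: midnight UTC, aligned with the 1d buckets.
    while day < end:  # Assumption: the end of the range is exclusive.
        series.append((day.date().isoformat(), totals.get(day)))
        day += timedelta(days=1)
    return series


# Made-up rows, trimmed to the fields this helper reads.
rows = [
    {"starting_at": "2026-09-03T00:00:00Z", "usage": {"total_tokens": 300}},
    {"starting_at": "2026-09-01T00:00:00Z", "usage": {"total_tokens": 200}},
    {"starting_at": "2026-09-01T00:00:00Z", "usage": {"total_tokens": 50}},
]
series = fill_daily_gaps(
    rows,
    datetime(2026, 9, 1, tzinfo=timezone.utc),
    datetime(2026, 9, 4, tzinfo=timezone.utc),
)
print(series)
# [('2026-09-01', 250), ('2026-09-02', None), ('2026-09-03', 300)]
```

The sketch marks a missing day as `None` rather than `0`, because a recent day might be missing only because its data hasn’t arrived.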

### Actors

The `actor` dimension identifies who a request is attributed to: a user, a service account, or a federated cloud identity (an AWS or Google Cloud principal, for organizations that access Claude through their cloud platform). When none of those is behind the request, the actor is the API key itself. When you group by `actor`, each row’s `actor` is an object whose `type` says which kind it is. Usage that can’t be attributed to any identity has `actor: null`.

[Personal keys and service account keys](https://platform.claude.com/docs/en/manage-claude/api-keys#key-types) act as the user or service account they’re linked to. Their requests show that identity as the `actor` and the key’s ID in `api_key_id`. Workspace keys (legacy) aren’t linked to an identity, so the `actor` is the key itself, and `api_key_id` holds its ID.

Requests made without an API key, such as from the Claude Console or with a [Workload Identity Federation](https://platform.claude.com/docs/en/manage-claude/workload-identity-federation) token, have `api_key_id: null`. With a Workload Identity Federation token, the `actor` is the service account the token acts as.

Whichever way a member signs in to Claude Code with their Claude Console account, the `actor` is that member. If Claude Code creates an API key at sign-in, `api_key_id` holds that key’s ID. The key lives in the [Claude Code workspace](https://platform.claude.com/docs/en/manage-claude/workspaces#claude-code-workspace). After a [sign-in without an API key](https://code.claude.com/docs/en/authentication#sign-in-without-an-api-key), `api_key_id` is `null`.

Token usage from some [Claude Managed Agents](https://platform.claude.com/docs/en/managed-agents/overview) sessions is attributed to an Anthropic-managed service account (`svac_...`). For this usage, `api_key_id` is `null`. The account isn’t listed with the service accounts that you create. See [Find session usage across your organization](https://platform.claude.com/docs/en/managed-agents/session-observability#find-session-usage-across-your-organization).

The `api_key_ids[]` and `actor_ids[]` filters answer different questions. `api_key_ids[]=apikey_...` matches every request the key authenticated, regardless of which actor the request is attributed to. `actor_ids[]=apikey_...` matches only requests attributed to the key itself. To include usage with no API key in an `api_key_ids[]` filter, add an empty entry: `api_key_ids[]=`.
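
The difference is easier to see against a few concrete requests. The following sketch models the two filters locally to illustrate the rules in this section; it isn’t how the API implements them. The `Request` class, the `select` helper, and all IDs are hypothetical.

```python
from dataclasses import dataclass
from typing import Optional


@dataclass(frozen=True)
class Request:
    """Hypothetical model of one request's attribution."""

    label: str
    actor_id: Optional[str]
    api_key_id: Optional[str]


# Made-up IDs, one request for each way of authenticating.
requests = [
    Request("personal key", actor_id="user_a", api_key_id="apikey_personal"),
    Request("workspace key", actor_id="apikey_legacy", api_key_id="apikey_legacy"),
    Request("federation token", actor_id="svac_a", api_key_id=None),
]


def select(field: str, values: list[str]) -> list[str]:
    """Labels of requests whose field matches any value (OR within a filter)."""
    matched = []
    for request in requests:
        value = getattr(request, field)
        # An empty api_key_ids[] entry stands for "no API key".
        if field == "api_key_id" and value is None:
            value = ""
        if value in values:
            matched.append(request.label)
    return matched


print(select("api_key_id", ["apikey_personal"]))  # ['personal key']
print(select("actor_id", ["apikey_personal"]))  # []
print(select("actor_id", ["apikey_legacy"]))  # ['workspace key']
print(select("api_key_id", ["apikey_personal", ""]))  # ['personal key', 'federation token']
```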

## Usage endpoint

`GET /v1/organizations/analytics/usage` returns token counts by type. `order_by` accepts `total_tokens` (the default), `output_tokens`, `uncached_input_tokens`, `requests`, or `time`.

For example, to see a week of usage for one workspace and one API key, broken down by service tier (one row for each tier, covering the whole week):

<CodeGroup>
  ```bash cURL
  curl --globoff "https://api.anthropic.com/v1/organizations/analytics/usage?\
  starting_at=2026-09-01T00:00:00Z&\
  ending_at=2026-09-08T00:00:00Z&\
  workspace_ids[]=wrkspc_01JwQvzr7rXLA5AGx3HKfFUJ&\
  api_key_ids[]=apikey_01Rj2N8SVvo6BePZj99NhmiT&\
  group_by[]=service_tier" \
    -H "anthropic-version: 2026-10-21" \
    -H "anthropic-beta: analytics-usage-cost-2026-08-24" \
    -H "x-api-key: $ANTHROPIC_API_KEY"
  ```

  ```bash CLI
  ant beta:organization:analytics:usage list \
    --starting-at 2026-09-01T00:00:00Z \
    --ending-at 2026-09-08T00:00:00Z \
    --workspace-id wrkspc_01JwQvzr7rXLA5AGx3HKfFUJ \
    --api-key-id apikey_01Rj2N8SVvo6BePZj99NhmiT \
    --group-by service_tier
  ```

  ```python Python
  import anthropic

  client = anthropic.Anthropic()

  rows = client.beta.organization.analytics.usage.list(
      starting_at="2026-09-01T00:00:00Z",
      ending_at="2026-09-08T00:00:00Z",
      workspace_ids=["wrkspc_01JwQvzr7rXLA5AGx3HKfFUJ"],
      api_key_ids=["apikey_01Rj2N8SVvo6BePZj99NhmiT"],
      group_by=["service_tier"],
  )

  for row in rows:
      print(f"{row.group.service_tier}: {row.usage.total_tokens}")
  ```

  ```typescript TypeScript
  import Anthropic from "@anthropic-ai/sdk";

  const client = new Anthropic();

  const rows = await client.beta.organization.analytics.usage.list({
    starting_at: "2026-09-01T00:00:00Z",
    ending_at: "2026-09-08T00:00:00Z",
    workspace_ids: ["wrkspc_01JwQvzr7rXLA5AGx3HKfFUJ"],
    api_key_ids: ["apikey_01Rj2N8SVvo6BePZj99NhmiT"],
    group_by: ["service_tier"]
  });

  for await (const row of rows) {
    console.log(`${row.group.service_tier}: ${row.usage.total_tokens}`);
  }
  ```

  ```csharp C#
  using Anthropic;
  using Anthropic.Models.Beta.Organization.Analytics.Usage;

  AnthropicClient client = new();

  var page = await client.Beta.Organization.Analytics.Usage.List(
      new()
      {
          StartingAt = DateTimeOffset.Parse("2026-09-01T00:00:00Z"),
          EndingAt = DateTimeOffset.Parse("2026-09-08T00:00:00Z"),
          WorkspaceIds = ["wrkspc_01JwQvzr7rXLA5AGx3HKfFUJ"],
          ApiKeyIds = ["apikey_01Rj2N8SVvo6BePZj99NhmiT"],
          GroupBy = [BetaAnalyticsUsageGroupBy.ServiceTier],
      }
  );

  await foreach (var row in page.Paginate())
  {
      Console.WriteLine($"{row.Group.ServiceTier?.Raw()}: {row.Usage.TotalTokens}");
  }
  ```

  ```go Go
  package main

  import (
  	"context"
  	"fmt"
  	"log"
  	"time"

  	"github.com/anthropics/anthropic-sdk-go/v2"
  )

  func main() {
  	client := anthropic.NewClient()

  	rows := client.Beta.Organization.Analytics.Usage.ListAutoPaging(context.Background(), anthropic.BetaOrganizationAnalyticsUsageListParams{
  		StartingAt:   time.Date(2026, time.September, 1, 0, 0, 0, 0, time.UTC),
  		EndingAt:     anthropic.Time(time.Date(2026, time.September, 8, 0, 0, 0, 0, time.UTC)),
  		WorkspaceIDs: []string{"wrkspc_01JwQvzr7rXLA5AGx3HKfFUJ"},
  		APIKeyIDs:    []string{"apikey_01Rj2N8SVvo6BePZj99NhmiT"},
  		GroupBy:      []anthropic.BetaAnalyticsUsageGroupBy{anthropic.BetaAnalyticsUsageGroupByServiceTier},
  	})

  	for rows.Next() {
  		row := rows.Current()
  		fmt.Printf("%s: %d\n", row.Group.ServiceTier, row.Usage.TotalTokens)
  	}
  	if err := rows.Err(); err != nil {
  		log.Fatal(err)
  	}
  }
  ```

  ```java Java
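  import com.anthropic.client.AnthropicClient;
  import com.anthropic.client.okhttp.AnthropicOkHttpClient;
  import com.anthropic.models.beta.organization.analytics.usage.BetaAnalyticsUsageGroupBy;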
  import com.anthropic.models.beta.organization.analytics.usage.UsageListParams;
  import java.time.OffsetDateTime;

  void main() {
      AnthropicClient client = AnthropicOkHttpClient.fromEnv();

      var params = UsageListParams.builder()
          .startingAt(OffsetDateTime.parse("2026-09-01T00:00:00Z"))
          .endingAt(OffsetDateTime.parse("2026-09-08T00:00:00Z"))
          .addWorkspaceId("wrkspc_01JwQvzr7rXLA5AGx3HKfFUJ")
          .addApiKeyId("apikey_01Rj2N8SVvo6BePZj99NhmiT")
          .addGroupBy(BetaAnalyticsUsageGroupBy.SERVICE_TIER)
          .build();
      var rows = client.beta().organization().analytics().usage().list(params);

      for (var row : rows.autoPager()) {
          IO.println(row.group().serviceTier().orElse(null) + ": " + row.usage().totalTokens());
      }
  }
  ```

  ```php PHP
  <?php

  require_once __DIR__ . '/vendor/autoload.php';

  use Anthropic\Client;

  $client = new Client();

  $rows = $client->beta->organization->analytics->usage->list(
      startingAt: new \DateTimeImmutable('2026-09-01T00:00:00Z'),
      endingAt: new \DateTimeImmutable('2026-09-08T00:00:00Z'),
      workspaceIDs: ['wrkspc_01JwQvzr7rXLA5AGx3HKfFUJ'],
      apiKeyIDs: ['apikey_01Rj2N8SVvo6BePZj99NhmiT'],
      groupBy: ['service_tier'],
  );

  foreach ($rows->pagingEachItem() as $row) {
      echo "{$row->group->serviceTier}: {$row->usage->totalTokens}\n";
  }
  ```

  ```ruby Ruby
  require "anthropic"

  client = Anthropic::Client.new

  page = client.beta.organization.analytics.usage.list(
    starting_at: Time.utc(2026, 9, 1),
    ending_at: Time.utc(2026, 9, 8),
    workspace_ids: ["wrkspc_01JwQvzr7rXLA5AGx3HKfFUJ"],
    api_key_ids: ["apikey_01Rj2N8SVvo6BePZj99NhmiT"],
    group_by: [:service_tier]
  )

  page.auto_paging_each do |row|
    puts "#{row.group.service_tier}: #{row.usage.total_tokens}"
  end
  ```

  ```rust Rust
  use anthropic::{
      Client, Timestamp,
      types::beta::organization::analytics::usage::{BetaAnalyticsUsageGroupBy, UsageListParams},
  };

  #[tokio::main]
  async fn main() -> anthropic::Result<()> {
      let client = Client::from_env()?;

      let params = UsageListParams::builder()
          .starting_at(Timestamp::try_from("2026-09-01T00:00:00Z")?)
          .ending_at(Timestamp::try_from("2026-09-08T00:00:00Z")?)
          .workspace_ids(["wrkspc_01JwQvzr7rXLA5AGx3HKfFUJ"])
          .api_key_ids(["apikey_01Rj2N8SVvo6BePZj99NhmiT"])
          .group_by([BetaAnalyticsUsageGroupBy::ServiceTier])
          .build();
      let mut rows = client
          .beta()
          .organization()
          .analytics()
          .usage()
          .list(params)
          .auto_pager();

      while let Some(row) = rows.try_next().await? {
          let tier = row.group.service_tier.as_ref();
          let tier = tier.map_or("none", |tier| tier.as_str());
          println!("{tier}: {}", row.usage.total_tokens);
      }
      Ok(())
  }
  ```
</CodeGroup>

To look up API key and workspace IDs, use the [List API Keys](https://platform.claude.com/docs/en/api/organization/api_keys/list) and [List Workspaces](https://platform.claude.com/docs/en/api/organization/workspaces/list) endpoints or the Claude Console.

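To find which users, service accounts, and API keys made the most requests in a month, group by `actor` and order by `requests`. The cURL request returns the top 25 rows; the CLI and SDK examples page through every actor, 25 rows at a time: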

<CodeGroup>
  ```bash cURL
  curl --globoff "https://api.anthropic.com/v1/organizations/analytics/usage?\
  starting_at=2026-09-01T00:00:00Z&\
  ending_at=2026-10-01T00:00:00Z&\
  group_by[]=actor&\
  order_by=requests&\
  limit=25" \
    -H "anthropic-version: 2026-10-21" \
    -H "anthropic-beta: analytics-usage-cost-2026-08-24" \
    -H "x-api-key: $ANTHROPIC_API_KEY"
  ```

  ```bash CLI
  ant beta:organization:analytics:usage list \
    --starting-at 2026-09-01T00:00:00Z \
    --ending-at 2026-10-01T00:00:00Z \
    --group-by actor \
    --order-by requests \
    --limit 25
  ```

  ```python Python
  import anthropic

  client = anthropic.Anthropic()

  rows = client.beta.organization.analytics.usage.list(
      starting_at="2026-09-01T00:00:00Z",
      ending_at="2026-10-01T00:00:00Z",
      group_by=["actor"],
      order_by="requests",
      limit=25,
  )

  for row in rows:
      print(f"{row.group.actor}: {row.usage.requests}")
  ```

  ```typescript TypeScript
  import Anthropic from "@anthropic-ai/sdk";

  const client = new Anthropic();

  const rows = await client.beta.organization.analytics.usage.list({
    starting_at: "2026-09-01T00:00:00Z",
    ending_at: "2026-10-01T00:00:00Z",
    group_by: ["actor"],
    order_by: "requests",
    limit: 25
  });

  for await (const row of rows) {
    console.log(`${JSON.stringify(row.group.actor)}: ${row.usage.requests}`);
  }
  ```

  ```csharp C#
  using Anthropic;
  using Anthropic.Models.Beta.Organization.Analytics.Usage;

  AnthropicClient client = new();

  var page = await client.Beta.Organization.Analytics.Usage.List(
      new()
      {
          StartingAt = DateTimeOffset.Parse("2026-09-01T00:00:00Z"),
          EndingAt = DateTimeOffset.Parse("2026-10-01T00:00:00Z"),
          GroupBy = [BetaAnalyticsUsageGroupBy.Actor],
          OrderBy = BetaAnalyticsUsageOrderBy.Requests,
          Limit = 25,
      }
  );

  await foreach (var row in page.Paginate())
  {
      Console.WriteLine($"{row.Group.Actor?.Json}: {row.Usage.Requests}");
  }
  ```

  ```go Go
  package main

  import (
  	"context"
  	"fmt"
  	"log"
  	"time"

  	"github.com/anthropics/anthropic-sdk-go/v2"
  )

  func main() {
  	client := anthropic.NewClient()

  	rows := client.Beta.Organization.Analytics.Usage.ListAutoPaging(context.Background(), anthropic.BetaOrganizationAnalyticsUsageListParams{
  		StartingAt: time.Date(2026, time.September, 1, 0, 0, 0, 0, time.UTC),
  		EndingAt:   anthropic.Time(time.Date(2026, time.October, 1, 0, 0, 0, 0, time.UTC)),
  		GroupBy:    []anthropic.BetaAnalyticsUsageGroupBy{anthropic.BetaAnalyticsUsageGroupByActor},
  		OrderBy:    anthropic.BetaAnalyticsUsageOrderByRequests,
  		Limit:      anthropic.Int(25),
  	})

  	for rows.Next() {
  		row := rows.Current()
  		fmt.Printf("%s: %d\n", row.Group.Actor.RawJSON(), row.Usage.Requests)
  	}
  	if err := rows.Err(); err != nil {
  		log.Fatal(err)
  	}
  }
  ```

  ```java Java
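  import com.anthropic.client.AnthropicClient;
  import com.anthropic.client.okhttp.AnthropicOkHttpClient;
  import com.anthropic.models.beta.organization.analytics.usage.BetaAnalyticsUsageGroupBy;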
  import com.anthropic.models.beta.organization.analytics.usage.BetaAnalyticsUsageOrderBy;
  import com.anthropic.models.beta.organization.analytics.usage.UsageListParams;
  import java.time.OffsetDateTime;

  void main() {
      AnthropicClient client = AnthropicOkHttpClient.fromEnv();

      var params = UsageListParams.builder()
          .startingAt(OffsetDateTime.parse("2026-09-01T00:00:00Z"))
          .endingAt(OffsetDateTime.parse("2026-10-01T00:00:00Z"))
          .addGroupBy(BetaAnalyticsUsageGroupBy.ACTOR)
          .orderBy(BetaAnalyticsUsageOrderBy.REQUESTS)
          .limit(25)
          .build();
      var rows = client.beta().organization().analytics().usage().list(params);

      for (var row : rows.autoPager()) {
          IO.println(row.group().actor().orElse(null) + ": " + row.usage().requests().orElse(null));
      }
  }
  ```

  ```php PHP
  <?php

  require_once __DIR__ . '/vendor/autoload.php';

  use Anthropic\Client;

  $client = new Client();

  $rows = $client->beta->organization->analytics->usage->list(
      startingAt: new \DateTimeImmutable('2026-09-01T00:00:00Z'),
      endingAt: new \DateTimeImmutable('2026-10-01T00:00:00Z'),
      groupBy: ['actor'],
      orderBy: 'requests',
      limit: 25,
  );

  foreach ($rows->pagingEachItem() as $row) {
      $actor = json_encode($row->group->actor);
      echo "{$actor}: {$row->usage->requests}\n";
  }
  ```

  ```ruby Ruby
  require "anthropic"

  client = Anthropic::Client.new

  page = client.beta.organization.analytics.usage.list(
    starting_at: Time.utc(2026, 9, 1),
    ending_at: Time.utc(2026, 10, 1),
    group_by: [:actor],
    order_by: :requests,
    limit: 25
  )

  page.auto_paging_each do |row|
    puts "#{row.group.actor}: #{row.usage.requests}"
  end
  ```

  ```rust Rust
  use anthropic::{
      Client, Timestamp,
      types::beta::organization::analytics::usage::{
          BetaAnalyticsUsageGroupBy, BetaAnalyticsUsageOrderBy, UsageListParams,
      },
  };

  #[tokio::main]
  async fn main() -> anthropic::Result<()> {
      let client = Client::from_env()?;

      let params = UsageListParams::builder()
          .starting_at(Timestamp::try_from("2026-09-01T00:00:00Z")?)
          .ending_at(Timestamp::try_from("2026-10-01T00:00:00Z")?)
          .group_by([BetaAnalyticsUsageGroupBy::Actor])
          .order_by(BetaAnalyticsUsageOrderBy::Requests)
          .limit(25)
          .build();
      let mut rows = client
          .beta()
          .organization()
          .analytics()
          .usage()
          .list(params)
          .auto_pager();

      while let Some(row) = rows.try_next().await? {
          println!("{:?}: {:?}", row.group.actor, row.usage.requests);
      }
      Ok(())
  }
  ```
</CodeGroup>
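
When a client pages automatically, `limit` doesn’t cap the total, so a top-N report has to stop reading on its own. The following sketch pages lazily with the response’s `has_more` and `next_page` fields and stops after N rows. The `next_page` cursor goes back in the `page` query parameter, and `iter_rows`, `fake_fetch`, and the sample pages are hypothetical stand-ins for your HTTP code.

```python
from collections.abc import Callable, Iterator
from itertools import islice


def iter_rows(fetch: Callable[[dict], dict], params: dict) -> Iterator[dict]:
    """Hypothetical helper: yield rows, requesting each page only when needed."""
    params = dict(params)  # Don't modify the caller's parameters.
    while True:
        body = fetch(params)
        yield from body["data"]
        if not body["has_more"]:
            return
        # Send the cursor back in the "page" parameter.
        params["page"] = body["next_page"]


# Made-up responses, keyed by cursor and already ranked by requests.
PAGES = {
    None: {
        "data": [{"usage": {"requests": 90}}, {"usage": {"requests": 40}}],
        "has_more": True,
        "next_page": "cursor-2",
    },
    "cursor-2": {
        "data": [{"usage": {"requests": 10}}],
        "has_more": False,
        "next_page": None,
    },
}
calls = []


def fake_fetch(params: dict) -> dict:
    """Stand-in for an HTTP GET; records which cursor was requested."""
    calls.append(params.get("page"))
    return PAGES[params.get("page")]


top = list(islice(iter_rows(fake_fetch, {"limit": 2}), 2))
print([row["usage"]["requests"] for row in top], len(calls))  # [90, 40] 1
```

Setting `limit` to the number of rows you want lets the first page satisfy the report, so no second request is made.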

## Cost endpoint

`GET /v1/organizations/analytics/cost` accepts the same filters, dimensions, and time buckets as the `/usage` endpoint. Each row’s `cost` object holds `amount` (the cost after discounts and before any credits are applied), `list_amount` (the cost at list prices), `currency` (always `"USD"`), and `requests`. Amounts are decimal strings in cents with six decimal places: `"41280.000000"` is $412.80 USD. `order_by` accepts `amount` (the default), `list_amount`, or `time`.
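
Because amounts are decimal strings in fractional cents, parsing them as exact decimals avoids floating-point error. The following sketch converts amounts to dollars and rounds only after summing. `total_usd` is a hypothetical helper, half-up rounding is an assumption about your reporting rules, and the two small amounts are made up.

```python
from decimal import ROUND_HALF_UP, Decimal


def total_usd(amounts_in_cents: list[str]) -> Decimal:
    """Hypothetical helper: sum cent strings, then round to whole cents in USD."""
    cents = sum((Decimal(amount) for amount in amounts_in_cents), Decimal(0))
    # Assumption: half-up rounding suits your reports.
    return (cents / 100).quantize(Decimal("0.01"), rounding=ROUND_HALF_UP)


print(total_usd(["41280.000000"]))  # 412.80

# Each made-up 0.4-cent row rounds to $0.00 alone, but together they add a cent.
print(total_usd(["41280.000000", "0.400000", "0.400000"]))  # 412.81
```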

Two extra dimensions exist only on this endpoint and don’t count toward the five-dimension limit: `group_by[]=cost_type` splits each row into one row for every cost type, and `group_by[]=token_type` splits token cost into one row for every token type. `limit` doesn’t apply to these two dimensions either, so a page can hold more than `limit` rows. For example, to get a month of cost by model, cost type, and token type:

<CodeGroup>
  ```bash cURL
  curl --globoff "https://api.anthropic.com/v1/organizations/analytics/cost?\
  starting_at=2026-09-01T00:00:00Z&\
  ending_at=2026-10-01T00:00:00Z&\
  group_by[]=model&\
  group_by[]=cost_type&\
  group_by[]=token_type" \
    -H "anthropic-version: 2026-10-21" \
    -H "anthropic-beta: analytics-usage-cost-2026-08-24" \
    -H "x-api-key: $ANTHROPIC_API_KEY"
  ```

  ```bash CLI
  ant beta:organization:analytics:cost list \
    --starting-at 2026-09-01T00:00:00Z \
    --ending-at 2026-10-01T00:00:00Z \
    --group-by model \
    --group-by cost_type \
    --group-by token_type
  ```

  ```python Python
  import anthropic

  client = anthropic.Anthropic()

  rows = client.beta.organization.analytics.cost.list(
      starting_at="2026-09-01T00:00:00Z",
      ending_at="2026-10-01T00:00:00Z",
      group_by=["model", "cost_type", "token_type"],
  )

  for row in rows:
      print(
          f"{row.group.model} {row.group.cost_type} {row.group.token_type}: {row.cost.amount}"
      )
  ```

  ```typescript TypeScript
  import Anthropic from "@anthropic-ai/sdk";

  const client = new Anthropic();

  const rows = await client.beta.organization.analytics.cost.list({
    starting_at: "2026-09-01T00:00:00Z",
    ending_at: "2026-10-01T00:00:00Z",
    group_by: ["model", "cost_type", "token_type"]
  });

  for await (const row of rows) {
    console.log(
      `${row.group.model} ${row.group.cost_type} ${row.group.token_type}: ${row.cost.amount}`
    );
  }
  ```

  ```csharp C#
  using Anthropic;
  using Anthropic.Models.Beta.Organization.Analytics.Cost;

  AnthropicClient client = new();

  var page = await client.Beta.Organization.Analytics.Cost.List(
      new()
      {
          StartingAt = DateTimeOffset.Parse("2026-09-01T00:00:00Z"),
          EndingAt = DateTimeOffset.Parse("2026-10-01T00:00:00Z"),
          GroupBy = [BetaAnalyticsCostGroupBy.Model, BetaAnalyticsCostGroupBy.CostType, BetaAnalyticsCostGroupBy.TokenType],
      }
  );

  await foreach (var row in page.Paginate())
  {
      Console.WriteLine(
          $"{row.Group.Model} {row.Group.CostType?.Raw()} {row.Group.TokenType?.Raw()}: {row.Cost.Amount}"
      );
  }
  ```

  ```go Go
  client := anthropic.NewClient()

  rows := client.Beta.Organization.Analytics.Cost.ListAutoPaging(context.Background(), anthropic.BetaOrganizationAnalyticsCostListParams{
  	StartingAt: time.Date(2026, time.September, 1, 0, 0, 0, 0, time.UTC),
  	EndingAt:   anthropic.Time(time.Date(2026, time.October, 1, 0, 0, 0, 0, time.UTC)),
  	GroupBy:    []anthropic.BetaAnalyticsCostGroupBy{anthropic.BetaAnalyticsCostGroupByModel, anthropic.BetaAnalyticsCostGroupByCostType, anthropic.BetaAnalyticsCostGroupByTokenType},
  })

  for rows.Next() {
  	row := rows.Current()
  	fmt.Printf("%s %s %s: %s\n", row.Group.Model, row.Group.CostType, row.Group.TokenType, row.Cost.Amount)
  }
  if err := rows.Err(); err != nil {
  	log.Fatal(err)
  }
  ```

  ```java Java
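  import com.anthropic.client.AnthropicClient;
  import com.anthropic.client.okhttp.AnthropicOkHttpClient;
  import com.anthropic.models.beta.organization.analytics.cost.BetaAnalyticsCostGroupBy;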
  import com.anthropic.models.beta.organization.analytics.cost.CostListParams;
  import java.time.OffsetDateTime;

  void main() {
      AnthropicClient client = AnthropicOkHttpClient.fromEnv();

      var params = CostListParams.builder()
          .startingAt(OffsetDateTime.parse("2026-09-01T00:00:00Z"))
          .endingAt(OffsetDateTime.parse("2026-10-01T00:00:00Z"))
          .addGroupBy(BetaAnalyticsCostGroupBy.MODEL)
          .addGroupBy(BetaAnalyticsCostGroupBy.COST_TYPE)
          .addGroupBy(BetaAnalyticsCostGroupBy.TOKEN_TYPE)
          .build();
      var rows = client.beta().organization().analytics().cost().list(params);

      for (var row : rows.autoPager()) {
          var group = row.group();
          IO.println(
              group.model().orElse(null) + " " + group.costType().orElse(null) + " "
                  + group.tokenType().orElse(null) + ": " + row.cost().amount()
          );
      }
  }
  ```

  ```php PHP
  use Anthropic\Client;

  $client = new Client();

  $rows = $client->beta->organization->analytics->cost->list(
      startingAt: new \DateTimeImmutable('2026-09-01T00:00:00Z'),
      endingAt: new \DateTimeImmutable('2026-10-01T00:00:00Z'),
      groupBy: ['model', 'cost_type', 'token_type'],
  );

  foreach ($rows->pagingEachItem() as $row) {
      $group = $row->group;
      echo "{$group->model} {$group->costType} {$group->tokenType}: {$row->cost->amount}\n";
  }
  ```

  ```ruby Ruby
  require "anthropic"

  client = Anthropic::Client.new

  page = client.beta.organization.analytics.cost.list(
    starting_at: Time.utc(2026, 9, 1),
    ending_at: Time.utc(2026, 10, 1),
    group_by: [:model, :cost_type, :token_type]
  )

  page.auto_paging_each do |row|
    group = row.group
    puts "#{group.model} #{group.cost_type} #{group.token_type}: #{row.cost.amount}"
  end
  ```

  ```rust Rust
  use anthropic::{
      Client, Timestamp,
      types::beta::organization::analytics::cost::{BetaAnalyticsCostGroupBy, CostListParams},
  };

  #[tokio::main]
  async fn main() -> anthropic::Result<()> {
      let client = Client::from_env()?;

      let params = CostListParams::builder()
          .starting_at(Timestamp::try_from("2026-09-01T00:00:00Z")?)
          .ending_at(Timestamp::try_from("2026-10-01T00:00:00Z")?)
          .group_by([
              BetaAnalyticsCostGroupBy::Model,
              BetaAnalyticsCostGroupBy::CostType,
              BetaAnalyticsCostGroupBy::TokenType,
          ])
          .build();
      let mut rows = client
          .beta()
          .organization()
          .analytics()
          .cost()
          .list(params)
          .auto_pager();

      while let Some(row) = rows.try_next().await? {
          println!(
              "{:?} {:?} {:?}: {}",
              row.group.model, row.group.cost_type, row.group.token_type, row.cost.amount
          );
      }
      Ok(())
  }
  ```
</CodeGroup>

For each model, the response has five `tokens` rows (one per token type) plus one row each for `web_search`, `code_execution`, and `session_usage`. One of the `tokens` rows looks like this:

```json
{
  "starting_at": "2026-09-01T00:00:00Z",
  "ending_at": "2026-10-01T00:00:00Z",
  "group": {
    "model": "claude-opus-5",
    ...,
    "cost_type": "tokens",
    "token_type": "cache_read_input_tokens"
  },
  "cost": {
    "currency": "USD",
    "amount": "41280.000000",
    "list_amount": "51600.000000",
    "requests": null
  }
}
```

The `group` object carries every dimension and is abbreviated here. With `group_by[]=cost_type` or `token_type` specified, `requests` is `null` on every row.
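
To collapse the per-token-type rows back into one figure for each model and cost type, you can sum `amount` over the rows. This is a minimal sketch, assuming the split rows don’t overlap and that you have them as parsed JSON. The `cents_by_model_and_cost_type` helper is hypothetical, and the sample rows hold placeholder values trimmed to the fields it reads.

```python
from collections import defaultdict
from decimal import Decimal


def cents_by_model_and_cost_type(rows):
    """Hypothetical helper: sum amounts for each (model, cost_type) pair."""
    totals = defaultdict(Decimal)
    for row in rows:
        # Assumption: split rows partition the cost, so summing doesn't double count.
        key = (row["group"]["model"], row["group"]["cost_type"])
        totals[key] += Decimal(row["cost"]["amount"])
    return dict(totals)


# Placeholder rows: two token types and one web search row for one model.
rows = [
    {"group": {"model": "claude-opus-5", "cost_type": "tokens"}, "cost": {"amount": "41280.000000"}},
    {"group": {"model": "claude-opus-5", "cost_type": "tokens"}, "cost": {"amount": "720.000000"}},
    {"group": {"model": "claude-opus-5", "cost_type": "web_search"}, "cost": {"amount": "100.000000"}},
]

for (model, cost_type), cents in cents_by_model_and_cost_type(rows).items():
    print(f"{model} {cost_type}: {cents} cents")
```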

<Warning>
  Requests served under a Priority Tier commitment appear on the usage endpoint with `service_tier: "priority"`, but they add no token cost to `amount` or `list_amount` because your commitment covers them. The commitment fee is billed separately and isn’t in this data. Web search on those requests is billed at the standard rate. Requests beyond your committed capacity are served and priced at the standard tier.
</Warning>

## Date ranges and time buckets

* Timestamps are RFC 3339 with a UTC offset, for example `2026-09-01T00:00:00Z`. `starting_at` is inclusive and `ending_at` is exclusive.
* `starting_at` must be on or after January 1, 2026, and within the last 456 days. A request can span at most 31 days; `ending_at` defaults to 31 days after `starting_at` or the current time, whichever is earlier.
* `ending_at` is required whenever `time_bucket_width` is set. With `time_bucket_width=1m`, a request can span at most 24 hours.
* A request that groups by claude.ai project or project tag has its own limits on the range, the time bucket, and `ending_at`. See [Limits on grouping by project or project tag](https://platform.claude.com/docs/en/manage-claude/usage-cost-analytics-api/projects-and-project-tags/rules-and-limits#limits-on-grouping).
* Both ends of the range are rounded down to a UTC bucket boundary, or to the hour when `time_bucket_width` isn’t set. For example, with `time_bucket_width=1h`, a `starting_at` of `2026-09-01T10:43:00Z` is treated as `2026-09-01T10:00:00Z` and an `ending_at` of `2026-09-01T15:43:00Z` as `2026-09-01T15:00:00Z`, so the response covers 10:00 to 15:00 UTC.
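
The rounding rule and the span limits above can be sketched client-side to split a longer range into requests that fit. This is a minimal sketch, assuming timezone-aware inputs and no grouping by project or project tag. The `floor_to_bucket` and `split_range` helpers are hypothetical, and they don’t check the January 1, 2026 or 456-day limits.

```python
from datetime import datetime, timedelta, timezone


def floor_to_bucket(ts, width=None):
    """Hypothetical helper: round down to a UTC bucket boundary."""
    ts = ts.astimezone(timezone.utc)
    if width == "1m":
        return ts.replace(second=0, microsecond=0)
    if width == "1d":
        return ts.replace(hour=0, minute=0, second=0, microsecond=0)
    # "1h" and an unset width both round down to the hour.
    return ts.replace(minute=0, second=0, microsecond=0)


def split_range(start, end, width=None):
    """Hypothetical helper: yield (starting_at, ending_at) pairs within the span limit."""
    span = timedelta(hours=24) if width == "1m" else timedelta(days=31)
    cursor = floor_to_bucket(start, width)
    stop = floor_to_bucket(end, width)
    while cursor < stop:
        window_end = min(cursor + span, stop)
        yield cursor, window_end
        # ending_at is exclusive, so the next window can start at the same instant.
        cursor = window_end


start = datetime(2026, 7, 1, tzinfo=timezone.utc)
end = datetime(2026, 10, 1, tzinfo=timezone.utc)

for starting_at, ending_at in split_range(start, end, "1d"):
    print(f"{starting_at:%Y-%m-%dT%H:%M:%SZ} {ending_at:%Y-%m-%dT%H:%M:%SZ}")
# 2026-07-01T00:00:00Z 2026-08-01T00:00:00Z
# 2026-08-01T00:00:00Z 2026-09-01T00:00:00Z
# 2026-09-01T00:00:00Z 2026-10-01T00:00:00Z
```

Rounding the ends before splitting keeps every window on a bucket boundary, so adjacent requests neither overlap nor leave a gap.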

## Data freshness

Every response includes a `data_refreshed_at` timestamp. Usage after that time is missing or partial, and usage before it might also be incomplete. When no data is available for any part of the requested range, `data_refreshed_at` is `null` and `data` is empty. Data typically refreshes within 4 hours of the underlying usage but can take up to 24 hours. Values can change later, and there’s no fixed date after which a month’s values are final.
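
One way to act on this is to label each response before you store it. This is a minimal sketch, assuming `data_refreshed_at` uses the same RFC 3339 format as the request timestamps. The `freshness` helper and its labels are hypothetical, and no label means “final”.

```python
from datetime import datetime


def parse_timestamp(value):
    # Assumption: RFC 3339 with a "Z" suffix or an explicit UTC offset.
    return datetime.fromisoformat(value.replace("Z", "+00:00"))


def freshness(ending_at, data_refreshed_at):
    """Hypothetical helper: describe how far a response can be trusted."""
    if data_refreshed_at is None:
        return "no_data"
    if parse_timestamp(data_refreshed_at) < parse_timestamp(ending_at):
        # The end of the range falls after the last refresh.
        return "incomplete"
    # The range is covered, but values can still change later.
    return "provisional"


print(freshness("2026-10-01T00:00:00Z", None))  # no_data
print(freshness("2026-10-01T00:00:00Z", "2026-09-30T20:00:00Z"))  # incomplete
print(freshness("2026-10-01T00:00:00Z", "2026-10-02T06:00:00Z"))  # provisional
```

If you copy this data into your own store, overwriting rows on each fetch rather than appending them lets later revisions replace earlier values.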

## On a cloud platform

**Claude Platform on AWS:** Both endpoints are available. Requests use the Claude Platform on AWS base URL and its authentication, not an Admin API key (see [Making requests](https://platform.claude.com/docs/en/build-with-claude/claude-platform-on-aws#making-requests)). AWS IAM authorizes the requests through the [`ListAccountUsage` and `ListAccountCost` actions](https://platform.claude.com/docs/en/api/claude-platform-on-aws-iam-actions#usage-and-cost). Each request covers only the workspaces in the AWS region of the endpoint you call, so call each region’s endpoint to cover your whole organization.
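
Combining regions comes down to running the same query once per region and adding up matching rows. This is a minimal sketch, assuming a report grouped by `model`. The `merge_regions` helper, the `fetch_rows` callable (which stands in for your authenticated, fully paginated request), the region names, and the sample amounts are all placeholders.

```python
from collections import defaultdict
from decimal import Decimal


def merge_regions(regions, fetch_rows):
    """Hypothetical helper: sum cost for each (starting_at, model) across regions."""
    totals = defaultdict(Decimal)
    for region in regions:
        # Assumption: fetch_rows(region) returns every row for that region's endpoint.
        for row in fetch_rows(region):
            key = (row["starting_at"], row["group"]["model"])
            totals[key] += Decimal(row["cost"]["amount"])
    return dict(totals)


def sample_row(amount):
    # Placeholder row trimmed to the fields merge_regions reads.
    return {
        "starting_at": "2026-09-01T00:00:00Z",
        "group": {"model": "claude-opus-5"},
        "cost": {"amount": amount},
    }


# Placeholder responses keyed by made-up region names.
responses = {
    "region-a": [sample_row("300.000000")],
    "region-b": [sample_row("200.500000")],
}

totals = merge_regions(responses, lambda region: responses[region])
print(totals[("2026-09-01T00:00:00Z", "claude-opus-5")])  # 500.500000
```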

On Claude Platform on AWS, these dimensions are `null` on every row:

* `user_profile_id`, `claude_tag_category`, and `claude_tag_user_id`
* The Claude Managed Agents dimensions: `agent_id`, `environment_id`, `deployment_id`, and `session_id`

**Claude Models on Google Cloud (Anthropic managed):** Both endpoints are available. Call them through the [organization-level base URL](https://platform.claude.com/docs/en/build-with-claude/claude-models-on-google-cloud/anthropic-managed#making-requests) with Google Cloud credentials instead of an Admin API key. The `/usage` endpoint needs the `usageAnalytics.list` [IAM permission](https://platform.claude.com/docs/en/api/claude-models-on-google-cloud-anthropic-managed-iam-permissions#usage-reports), and the `/cost` endpoint needs `costAnalytics.list`.

## Report across a parent organization

Both endpoints can report across a parent organization’s child organizations (the organizations linked under it). Use a `read:analytics` [key created at the parent organization level](https://platform.claude.com/docs/en/manage-claude/admin-api-keys#create-a-key-for-a-parent-organization).

By default, each row sums usage or cost across the child organizations. Two parameters, which only a parent organization’s key can use, change that:

* **Split by organization:** `group_by[]=organization_id` gives each child organization its own rows.
* **Choose organizations:** `organization_ids[]` limits the report to the child organizations whose IDs you list. An ID that isn’t one of the parent’s child organizations matches nothing.

This request gets October’s cost for each child organization:

<CodeGroup>
  ```bash cURL
  curl --globoff "https://api.anthropic.com/v1/organizations/analytics/cost?\
  starting_at=2026-10-01T00:00:00Z&\
  ending_at=2026-11-01T00:00:00Z&\
  group_by[]=organization_id&\
  limit=100" \
    -H "anthropic-version: 2026-10-21" \
    -H "anthropic-beta: analytics-usage-cost-2026-08-24" \
    -H "x-api-key: $ANTHROPIC_API_KEY"
  ```

  ```bash CLI
  ant beta:organization:analytics:cost list \
    --starting-at 2026-10-01T00:00:00Z \
    --ending-at 2026-11-01T00:00:00Z \
    --group-by organization_id \
    --limit 100
  ```

  ```python Python
  import anthropic

  client = anthropic.Anthropic()

  rows = client.beta.organization.analytics.cost.list(
      starting_at="2026-10-01T00:00:00Z",
      ending_at="2026-11-01T00:00:00Z",
      group_by=["organization_id"],
      limit=100,
  )

  for row in rows:
      print(f"{row.group.organization_id}: {row.cost.amount} cents")
  ```

  ```typescript TypeScript
  import Anthropic from "@anthropic-ai/sdk";

  const client = new Anthropic();

  const rows = await client.beta.organization.analytics.cost.list({
    starting_at: "2026-10-01T00:00:00Z",
    ending_at: "2026-11-01T00:00:00Z",
    group_by: ["organization_id"],
    limit: 100
  });

  for await (const row of rows) {
    console.log(`${row.group.organization_id}: ${row.cost.amount} cents`);
  }
  ```

  ```csharp C#
  using Anthropic;
  using Anthropic.Models.Beta.Organization.Analytics.Cost;

  AnthropicClient client = new();

  var page = await client.Beta.Organization.Analytics.Cost.List(
      new()
      {
          StartingAt = DateTimeOffset.Parse("2026-10-01T00:00:00Z"),
          EndingAt = DateTimeOffset.Parse("2026-11-01T00:00:00Z"),
          GroupBy = [BetaAnalyticsCostGroupBy.OrganizationID],
          Limit = 100,
      }
  );

  await foreach (var row in page.Paginate())
  {
      Console.WriteLine($"{row.Group.OrganizationID}: {row.Cost.Amount} cents");
  }
  ```

  ```go Go
  client := anthropic.NewClient()

  rows := client.Beta.Organization.Analytics.Cost.ListAutoPaging(context.Background(), anthropic.BetaOrganizationAnalyticsCostListParams{
  	StartingAt: time.Date(2026, time.October, 1, 0, 0, 0, 0, time.UTC),
  	EndingAt:   anthropic.Time(time.Date(2026, time.November, 1, 0, 0, 0, 0, time.UTC)),
  	GroupBy:    []anthropic.BetaAnalyticsCostGroupBy{anthropic.BetaAnalyticsCostGroupByOrganizationID},
  	Limit:      anthropic.Int(100),
  })

  for rows.Next() {
  	row := rows.Current()
  	fmt.Printf("%s: %s cents\n", row.Group.OrganizationID, row.Cost.Amount)
  }
  if err := rows.Err(); err != nil {
  	log.Fatal(err)
  }
  ```

  ```java Java
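  import com.anthropic.client.AnthropicClient;
  import com.anthropic.client.okhttp.AnthropicOkHttpClient;
  import com.anthropic.models.beta.organization.analytics.cost.BetaAnalyticsCostGroupBy;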
  import com.anthropic.models.beta.organization.analytics.cost.CostListParams;
  import java.time.OffsetDateTime;

  void main() {
      AnthropicClient client = AnthropicOkHttpClient.fromEnv();

      var params = CostListParams.builder()
          .startingAt(OffsetDateTime.parse("2026-10-01T00:00:00Z"))
          .endingAt(OffsetDateTime.parse("2026-11-01T00:00:00Z"))
          .addGroupBy(BetaAnalyticsCostGroupBy.ORGANIZATION_ID)
          .limit(100)
          .build();
      var rows = client.beta().organization().analytics().cost().list(params);

      for (var row : rows.autoPager()) {
          IO.println(row.group().organizationId().orElse(null) + ": " + row.cost().amount() + " cents");
      }
  }
  ```

  ```php PHP
  use Anthropic\Client;

  $client = new Client();

  $rows = $client->beta->organization->analytics->cost->list(
      startingAt: new \DateTimeImmutable('2026-10-01T00:00:00Z'),
      endingAt: new \DateTimeImmutable('2026-11-01T00:00:00Z'),
      groupBy: ['organization_id'],
      limit: 100,
  );

  foreach ($rows->pagingEachItem() as $row) {
      echo "{$row->group->organizationID}: {$row->cost->amount} cents\n";
  }
  ```

  ```ruby Ruby
  require "anthropic"

  client = Anthropic::Client.new

  page = client.beta.organization.analytics.cost.list(
    starting_at: Time.utc(2026, 10, 1),
    ending_at: Time.utc(2026, 11, 1),
    group_by: [:organization_id],
    limit: 100
  )

  page.auto_paging_each do |row|
    puts "#{row.group.organization_id}: #{row.cost.amount} cents"
  end
  ```

  ```rust Rust
  use anthropic::{
      Client, Timestamp,
      types::beta::organization::analytics::cost::{BetaAnalyticsCostGroupBy, CostListParams},
  };

  #[tokio::main]
  async fn main() -> anthropic::Result<()> {
      let client = Client::from_env()?;

      let params = CostListParams::builder()
          .starting_at(Timestamp::try_from("2026-10-01T00:00:00Z")?)
          .ending_at(Timestamp::try_from("2026-11-01T00:00:00Z")?)
          .group_by([BetaAnalyticsCostGroupBy::OrganizationId])
          .limit(100)
          .build();
      let mut rows = client
          .beta()
          .organization()
          .analytics()
          .cost()
          .list(params)
          .auto_pager();

      while let Some(row) = rows.try_next().await? {
          println!(
              "{}: {} cents",
              row.group.organization_id.as_deref().unwrap_or("none"),
              row.cost.amount
          );
      }
      Ok(())
  }
  ```
</CodeGroup>

A report covers the organizations that are child organizations at the time of the request. It includes their usage from before they joined and leaves out all usage of organizations that have left. It also leaves out child organizations with [HIPAA readiness](https://platform.claude.com/docs/en/manage-claude/api-and-data-retention#hipaa-readiness) enabled, and the response doesn’t indicate that they were left out.
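
To notice such gaps, you can compare the report with a list of organizations you expect to see. This is a minimal sketch, assuming you keep that list yourself and grouped the report by `organization_id`. The `unreported_organizations` helper and the IDs are placeholders.

```python
def unreported_organizations(expected_ids, rows):
    """Hypothetical helper: return expected IDs that have no row in the report."""
    reported = {row["group"]["organization_id"] for row in rows}
    return sorted(set(expected_ids) - reported)


# Assumption: you maintain this list outside the API. The IDs are made up.
expected_ids = ["org-a", "org-b", "org-c"]
rows = [
    {"group": {"organization_id": "org-a"}},
    {"group": {"organization_id": "org-c"}},
]

print(unreported_organizations(expected_ids, rows))  # ['org-b']
```

A missing ID is only a prompt to check: an organization with no cost in the range has no row either.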

## Migrate from the Usage and Cost API

This section is for organizations that call the legacy [Usage and Cost API](https://platform.claude.com/docs/en/manage-claude/usage-cost-api) (`/v1/organizations/usage_report/messages` and `/v1/organizations/cost_report`). Your credential and the `anthropic-version` header carry over. So do the names `starting_at` and `ending_at`, the `[]` suffix on array parameters, the pagination field names, and the token and cost field names. The usage endpoint’s bucket widths (`1m`, `1h`, `1d`) carry over too. The following table lists what changes:

| Usage and Cost API | Usage and Cost Analytics API |
| ----- | ----- |
| No beta header | `anthropic-beta: analytics-usage-cost-2026-08-24` on every request |
| Usage data typically appears within about 30 minutes. Cost data is daily. | Data typically refreshes within 4 hours and can take up to 24 hours (see [Data freshness](https://platform.claude.com/docs/en/manage-claude/usage-cost-analytics-api#data-freshness)) |
| `data` is a list of time buckets, oldest first, including empty ones, each with a `results` list whose entries hold dimensions and metrics side by side | `data` is a list of rows ranked by `order_by`, each with its own `starting_at` and `ending_at`, dimensions in `group`, and metrics in `usage` or `cost`. Combinations with no usage or cost have no row. |
| `bucket_width`, default `1d` | `time_bucket_width`, no default. Pass `time_bucket_width=1d` to keep daily rows; omit it for whole-range totals. The cost endpoint also accepts every filter and `1m` and `1h` buckets. |
| `limit` counts time buckets per page | `limit` counts rows per page (1 to 1,000, default 20), so the number of pages depends on how many combinations have data |
| Any date range, paged forward by bucket | `starting_at` on or after January 1, 2026, and within the last 456 days, at most 31 days per request, `ending_at` required with `time_bucket_width`, and at most 24 hours with `1m` buckets (see [Date ranges and time buckets](https://platform.claude.com/docs/en/manage-claude/usage-cost-analytics-api#date-ranges-and-time-buckets)). Split longer ranges into several requests. |
| `account_ids[]`, `service_account_ids[]`, `group_by[]=account_id`, `group_by[]=service_account_id` | `actor_ids[]` with the same tagged IDs, and `group_by[]=actor` or `actor_type`; read `actor.user_id` or `actor.service_account_id`. See [Actors](https://platform.claude.com/docs/en/manage-claude/usage-cost-analytics-api#actors). |
| `context_window[]` | `context_windows[]` |
| `group_by[]=description` on the cost report, with a `description` string | No `description`. Group by the structured dimensions instead: any of `model`, `cost_type`, `token_type`, `context_window`, `service_tier`, `inference_geo`, and `speed`, all of which fit in one request. |
| An unknown API key or workspace ID returns an error | It matches nothing, including a misspelled `models[]` name. Each list takes up to 100 values. |
| `workspace_id: null` for the default workspace | The default workspace’s real `workspace_id` (see [How is the default workspace represented?](https://platform.claude.com/docs/en/manage-claude/usage-cost-analytics-api#how-is-the-default-workspace-represented)) |
| `inference_geo: "not_available"` and `service_tier: "standard"` on usage with no geo or tier | `null` for both. `inference_geos[]=not_available` still matches the rows with no inference geo. |
| Cost `service_tier` is `standard` or `batch`; `amount` such as `"123.45"` | The actual tier; `amount` with six decimal places, such as `"123.450000"`, plus `list_amount`. |
| Code execution not in the usage report; no request counts | Code execution appears as usage rows with `model: null`; adds `requests` on both endpoints and `total_tokens` on usage rows |
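
The parameter changes in the table can be sketched as a translation step. This is a minimal sketch, assuming the legacy query is a list of name and value pairs. The `migrate_params` helper is hypothetical: it covers only the renames listed above, and setting `limit=1000` is a choice, not a requirement.

```python
from urllib.parse import urlencode

RENAMED = {
    "bucket_width": "time_bucket_width",
    "account_ids[]": "actor_ids[]",
    "service_account_ids[]": "actor_ids[]",
    "context_window[]": "context_windows[]",
}
RENAMED_GROUPS = {"account_id": "actor", "service_account_id": "actor"}


def migrate_params(legacy):
    """Hypothetical helper: translate legacy query parameters."""
    migrated = []
    for name, value in legacy:
        if name == "limit":
            continue  # The legacy limit counts buckets, so it doesn't carry over.
        if name == "group_by[]":
            if value == "description":
                raise ValueError("Pick structured dimensions instead of description")
            value = RENAMED_GROUPS.get(value, value)
        pair = (RENAMED.get(name, name), value)
        if pair not in migrated:  # Two legacy groups can both map to actor.
            migrated.append(pair)

    names = {name for name, _ in migrated}
    if "time_bucket_width" not in names:
        migrated.append(("time_bucket_width", "1d"))  # Keep the legacy default.
    if "ending_at" not in names:
        raise ValueError("ending_at is required with time_bucket_width")
    migrated.append(("limit", "1000"))  # Assumption: you want the largest page size.
    return migrated


legacy = [
    ("starting_at", "2026-09-01T00:00:00Z"),
    ("ending_at", "2026-09-08T00:00:00Z"),
    ("group_by[]", "model"),
]
print(urlencode(migrate_params(legacy), safe="[]:"))
```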

`/v1/organizations/usage_report/messages` and `/v1/organizations/cost_report` aren’t available to Claude Enterprise organizations. To move an integration that called them with an [Analytics API key](https://platform.claude.com/docs/en/manage-claude/analytics-api#get-access-to-the-claude-enterprise-analytics-api), follow this section and note these differences:

* **Workspaces and API keys:** The Usage and Cost Analytics API returns `null` for `workspace_id` and `api_key_id` (see [How results are shaped](https://platform.claude.com/docs/en/manage-claude/usage-cost-analytics-api#how-results-are-shaped)), so the table’s row on the default workspace doesn’t apply.
* **Usage totals:** `/v1/organizations/usage_report/messages` leaves out usage from some Claude products, such as Cowork, text chats in Claude, and Claude Code in the terminal. The Usage and Cost Analytics API counts that usage, so its totals can be higher.

To reproduce the legacy daily report, request `time_bucket_width=1d` with the same `group_by[]` and page through with `limit=1000`. Then group rows by `starting_at` and fill in zeros for missing days. Don’t fill in recent days, because their data might not have arrived yet (see [Data freshness](https://platform.claude.com/docs/en/manage-claude/usage-cost-analytics-api#data-freshness)). To get the days in order, add `order_by=time&order=asc`, which the following samples leave out.

Compare a request for one week of daily usage by model before migrating:

```bash cURL
curl --globoff "https://api.anthropic.com/v1/organizations/usage_report/messages?\
starting_at=2026-09-01T00:00:00Z&\
ending_at=2026-09-08T00:00:00Z&\
group_by[]=model&\
bucket_width=1d" \
  -H "anthropic-version: 2026-10-21" \
  -H "x-api-key: $ANTHROPIC_API_KEY"
```

and after:

<CodeGroup>
  ```bash cURL
  curl --globoff "https://api.anthropic.com/v1/organizations/analytics/usage?\
  starting_at=2026-09-01T00:00:00Z&\
  ending_at=2026-09-08T00:00:00Z&\
  group_by[]=model&\
  time_bucket_width=1d&\
  limit=1000" \
    -H "anthropic-version: 2026-10-21" \
    -H "anthropic-beta: analytics-usage-cost-2026-08-24" \
    -H "x-api-key: $ANTHROPIC_API_KEY"
  ```

  ```bash CLI
  ant beta:organization:analytics:usage list \
    --starting-at 2026-09-01T00:00:00Z \
    --ending-at 2026-09-08T00:00:00Z \
    --time-bucket-width 1d \
    --group-by model \
    --limit 1000
  ```

  ```python Python
  import anthropic

  client = anthropic.Anthropic()

  rows = client.beta.organization.analytics.usage.list(
      starting_at="2026-09-01T00:00:00Z",
      ending_at="2026-09-08T00:00:00Z",
      time_bucket_width="1d",
      group_by=["model"],
      limit=1000,
  )

  for row in rows:
      print(f"{row.starting_at} {row.group.model}: {row.usage.total_tokens}")
  ```

  ```typescript TypeScript
  import Anthropic from "@anthropic-ai/sdk";

  const client = new Anthropic();

  const rows = await client.beta.organization.analytics.usage.list({
    starting_at: "2026-09-01T00:00:00Z",
    ending_at: "2026-09-08T00:00:00Z",
    time_bucket_width: "1d",
    group_by: ["model"],
    limit: 1000
  });

  for await (const row of rows) {
    console.log(`${row.starting_at} ${row.group.model}: ${row.usage.total_tokens}`);
  }
  ```

  ```csharp C#
  using Anthropic;
  using Anthropic.Models.Beta.Organization.Analytics;
  using Anthropic.Models.Beta.Organization.Analytics.Usage;

  AnthropicClient client = new();

  var page = await client.Beta.Organization.Analytics.Usage.List(
      new()
      {
          StartingAt = DateTimeOffset.Parse("2026-09-01T00:00:00Z"),
          EndingAt = DateTimeOffset.Parse("2026-09-08T00:00:00Z"),
          TimeBucketWidth = BetaAnalyticsTimeBucketWidth.Day,
          GroupBy = [BetaAnalyticsUsageGroupBy.Model],
          Limit = 1000,
      }
  );

  await foreach (var row in page.Paginate())
  {
      Console.WriteLine($"{row.StartingAt} {row.Group.Model}: {row.Usage.TotalTokens}");
  }
  ```

  ```go Go
  client := anthropic.NewClient()

  rows := client.Beta.Organization.Analytics.Usage.ListAutoPaging(context.Background(), anthropic.BetaOrganizationAnalyticsUsageListParams{
  	StartingAt:      time.Date(2026, time.September, 1, 0, 0, 0, 0, time.UTC),
  	EndingAt:        anthropic.Time(time.Date(2026, time.September, 8, 0, 0, 0, 0, time.UTC)),
  	TimeBucketWidth: anthropic.BetaAnalyticsTimeBucketWidthDay,
  	GroupBy:         []anthropic.BetaAnalyticsUsageGroupBy{anthropic.BetaAnalyticsUsageGroupByModel},
  	Limit:           anthropic.Int(1000),
  })

  for rows.Next() {
  	row := rows.Current()
  	fmt.Printf("%s %s: %d\n", row.StartingAt.Format(time.RFC3339), row.Group.Model, row.Usage.TotalTokens)
  }
  if err := rows.Err(); err != nil {
  	log.Fatal(err)
  }
  ```

  ```java Java
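  import com.anthropic.client.AnthropicClient;
  import com.anthropic.client.okhttp.AnthropicOkHttpClient;
  import com.anthropic.models.beta.organization.analytics.BetaAnalyticsTimeBucketWidth;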
  import com.anthropic.models.beta.organization.analytics.usage.BetaAnalyticsUsageGroupBy;
  import com.anthropic.models.beta.organization.analytics.usage.UsageListParams;
  import java.time.OffsetDateTime;

  void main() {
      AnthropicClient client = AnthropicOkHttpClient.fromEnv();

      var params = UsageListParams.builder()
          .startingAt(OffsetDateTime.parse("2026-09-01T00:00:00Z"))
          .endingAt(OffsetDateTime.parse("2026-09-08T00:00:00Z"))
          .timeBucketWidth(BetaAnalyticsTimeBucketWidth.DAY)
          .addGroupBy(BetaAnalyticsUsageGroupBy.MODEL)
          .limit(1000)
          .build();
      var rows = client.beta().organization().analytics().usage().list(params);

      for (var row : rows.autoPager()) {
          IO.println(row.startingAt() + " " + row.group().model().orElse(null) + ": " + row.usage().totalTokens());
      }
  }
  ```

  ```php PHP
  use Anthropic\Client;

  $client = new Client();

  $rows = $client->beta->organization->analytics->usage->list(
      startingAt: new \DateTimeImmutable('2026-09-01T00:00:00Z'),
      endingAt: new \DateTimeImmutable('2026-09-08T00:00:00Z'),
      timeBucketWidth: '1d',
      groupBy: ['model'],
      limit: 1000,
  );

  foreach ($rows->pagingEachItem() as $row) {
      $startingAt = $row->startingAt->format(\DateTimeInterface::ATOM);
      echo "{$startingAt} {$row->group->model}: {$row->usage->totalTokens}\n";
  }
  ```

  ```ruby Ruby
  require "anthropic"

  client = Anthropic::Client.new

  page = client.beta.organization.analytics.usage.list(
    starting_at: Time.utc(2026, 9, 1),
    ending_at: Time.utc(2026, 9, 8),
    time_bucket_width: :"1d",
    group_by: [:model],
    limit: 1000
  )

  page.auto_paging_each do |row|
    puts "#{row.starting_at} #{row.group.model}: #{row.usage.total_tokens}"
  end
  ```

  ```rust Rust
  use anthropic::{
      Client, Timestamp,
      types::beta::organization::analytics::{
          BetaAnalyticsTimeBucketWidth,
          usage::{BetaAnalyticsUsageGroupBy, UsageListParams},
      },
  };

  #[tokio::main]
  async fn main() -> anthropic::Result<()> {
      let client = Client::from_env()?;

      let params = UsageListParams::builder()
          .starting_at(Timestamp::try_from("2026-09-01T00:00:00Z")?)
          .ending_at(Timestamp::try_from("2026-09-08T00:00:00Z")?)
          .time_bucket_width(BetaAnalyticsTimeBucketWidth::Day)
          .group_by([BetaAnalyticsUsageGroupBy::Model])
          .limit(1000)
          .build();
      let mut rows = client
          .beta()
          .organization()
          .analytics()
          .usage()
          .list(params)
          .auto_pager();

      while let Some(row) = rows.try_next().await? {
          println!(
              "{} {}: {}",
              row.starting_at,
              row.group.model.as_deref().unwrap_or("none"),
              row.usage.total_tokens
          );
      }
      Ok(())
  }
  ```
</CodeGroup>
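
Once you have the daily rows, the grouping and zero-filling steps could look like this. It’s a minimal sketch, assuming the rows are parsed JSON with UTC `starting_at` values and that you want total tokens for each day. The `daily_totals` helper, the `settled_before` cutoff (a date you choose based on data freshness), and the sample counts are hypothetical.

```python
from collections import defaultdict
from datetime import date, timedelta


def daily_totals(rows, start, end, settled_before):
    """Hypothetical helper: one entry per day from start up to, but excluding, end."""
    by_day = defaultdict(int)
    for row in rows:
        # Assumption: starting_at is in UTC, so its first 10 characters are the day.
        day = date.fromisoformat(row["starting_at"][:10])
        by_day[day] += row["usage"]["total_tokens"]

    report = []
    day = start
    while day < end:
        if day in by_day:
            total = by_day[day]
        elif day < settled_before:
            total = 0  # Old enough to treat a missing row as no usage.
        else:
            total = None  # Recent: the data might not have arrived yet.
        report.append((day.isoformat(), total))
        day += timedelta(days=1)
    return report


# Placeholder rows in no particular order.
rows = [
    {"starting_at": "2026-09-03T00:00:00Z", "usage": {"total_tokens": 70}},
    {"starting_at": "2026-09-01T00:00:00Z", "usage": {"total_tokens": 100}},
    {"starting_at": "2026-09-01T00:00:00Z", "usage": {"total_tokens": 50}},
]

report = daily_totals(rows, date(2026, 9, 1), date(2026, 9, 5), date(2026, 9, 4))
print(report)
# [('2026-09-01', 150), ('2026-09-02', 0), ('2026-09-03', 70), ('2026-09-04', None)]
```

Walking the calendar puts the days in order regardless of how the rows were ranked.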

This request gets daily cost by workspace, model, service tier, context window, and inference geo, split by cost type and token type:

<CodeGroup>
  ```bash cURL
  curl --globoff "https://api.anthropic.com/v1/organizations/analytics/cost?\
  starting_at=2026-09-01T00:00:00Z&\
  ending_at=2026-09-08T00:00:00Z&\
  time_bucket_width=1d&\
  group_by[]=workspace_id&\
  group_by[]=model&\
  group_by[]=service_tier&\
  group_by[]=context_window&\
  group_by[]=inference_geo&\
  group_by[]=cost_type&\
  group_by[]=token_type&\
  limit=1000" \
    -H "anthropic-version: 2026-10-21" \
    -H "anthropic-beta: analytics-usage-cost-2026-08-24" \
    -H "x-api-key: $ANTHROPIC_API_KEY"
  ```

  ```bash CLI
  ant beta:organization:analytics:cost list \
    --starting-at 2026-09-01T00:00:00Z \
    --ending-at 2026-09-08T00:00:00Z \
    --time-bucket-width 1d \
    --group-by workspace_id \
    --group-by model \
    --group-by service_tier \
    --group-by context_window \
    --group-by inference_geo \
    --group-by cost_type \
    --group-by token_type \
    --limit 1000
  ```

  ```python Python
  import anthropic

  client = anthropic.Anthropic()

  rows = client.beta.organization.analytics.cost.list(
      starting_at="2026-09-01T00:00:00Z",
      ending_at="2026-09-08T00:00:00Z",
      time_bucket_width="1d",
      group_by=[
          "workspace_id",
          "model",
          "service_tier",
          "context_window",
          "inference_geo",
          "cost_type",
          "token_type",
      ],
      limit=1000,
  )

  for row in rows:
      group = row.group
      print(
          f"{row.starting_at} {group.workspace_id} {group.model} {group.service_tier} "
          f"{group.context_window} {group.inference_geo} {group.cost_type} {group.token_type}: "
          f"{row.cost.amount}"
      )
  ```

  ```typescript TypeScript
  import Anthropic from "@anthropic-ai/sdk";

  const client = new Anthropic();

  const rows = await client.beta.organization.analytics.cost.list({
    starting_at: "2026-09-01T00:00:00Z",
    ending_at: "2026-09-08T00:00:00Z",
    time_bucket_width: "1d",
    group_by: [
      "workspace_id",
      "model",
      "service_tier",
      "context_window",
      "inference_geo",
      "cost_type",
      "token_type"
    ],
    limit: 1000
  });

  for await (const row of rows) {
    const { group } = row;
    console.log(
      `${row.starting_at} ${group.workspace_id} ${group.model} ${group.service_tier} ` +
        `${group.context_window} ${group.inference_geo} ${group.cost_type} ${group.token_type}: ` +
        `${row.cost.amount}`
    );
  }
  ```

  ```csharp C#
  using Anthropic;
  using Anthropic.Models.Beta.Organization.Analytics;
  using Anthropic.Models.Beta.Organization.Analytics.Cost;

  AnthropicClient client = new();

  var page = await client.Beta.Organization.Analytics.Cost.List(
      new()
      {
          StartingAt = DateTimeOffset.Parse("2026-09-01T00:00:00Z"),
          EndingAt = DateTimeOffset.Parse("2026-09-08T00:00:00Z"),
          TimeBucketWidth = BetaAnalyticsTimeBucketWidth.Day,
          GroupBy =
          [
              BetaAnalyticsCostGroupBy.WorkspaceID,
              BetaAnalyticsCostGroupBy.Model,
              BetaAnalyticsCostGroupBy.ServiceTier,
              BetaAnalyticsCostGroupBy.ContextWindow,
              BetaAnalyticsCostGroupBy.InferenceGeo,
              BetaAnalyticsCostGroupBy.CostType,
              BetaAnalyticsCostGroupBy.TokenType,
          ],
          Limit = 1000,
      }
  );

  await foreach (var row in page.Paginate())
  {
      var group = row.Group;
      Console.WriteLine(
          $"{row.StartingAt} {group.WorkspaceID} {group.Model} {group.ServiceTier?.Raw()} "
              + $"{group.ContextWindow?.Raw()} {group.InferenceGeo?.Raw()} {group.CostType?.Raw()} "
              + $"{group.TokenType?.Raw()}: {row.Cost.Amount}"
      );
  }
  ```

  ```go Go
  client := anthropic.NewClient()

  rows := client.Beta.Organization.Analytics.Cost.ListAutoPaging(context.Background(), anthropic.BetaOrganizationAnalyticsCostListParams{
  	StartingAt:      time.Date(2026, time.September, 1, 0, 0, 0, 0, time.UTC),
  	EndingAt:        anthropic.Time(time.Date(2026, time.September, 8, 0, 0, 0, 0, time.UTC)),
  	TimeBucketWidth: anthropic.BetaAnalyticsTimeBucketWidthDay,
  	GroupBy: []anthropic.BetaAnalyticsCostGroupBy{
  		anthropic.BetaAnalyticsCostGroupByWorkspaceID,
  		anthropic.BetaAnalyticsCostGroupByModel,
  		anthropic.BetaAnalyticsCostGroupByServiceTier,
  		anthropic.BetaAnalyticsCostGroupByContextWindow,
  		anthropic.BetaAnalyticsCostGroupByInferenceGeo,
  		anthropic.BetaAnalyticsCostGroupByCostType,
  		anthropic.BetaAnalyticsCostGroupByTokenType,
  	},
  	Limit: anthropic.Int(1000),
  })

  for rows.Next() {
  	row := rows.Current()
  	group := row.Group
  	fmt.Printf("%s %s %s %s %s %s %s %s: %s\n",
  		row.StartingAt.Format(time.RFC3339), group.WorkspaceID, group.Model, group.ServiceTier,
  		group.ContextWindow, group.InferenceGeo, group.CostType, group.TokenType, row.Cost.Amount)
  }
  if err := rows.Err(); err != nil {
  	log.Fatal(err)
  }
  ```

  ```java Java
  import com.anthropic.models.beta.organization.analytics.BetaAnalyticsTimeBucketWidth;
  import com.anthropic.models.beta.organization.analytics.cost.BetaAnalyticsCostGroupBy;
  import com.anthropic.models.beta.organization.analytics.cost.CostListParams;
  import java.time.OffsetDateTime;

  void main() {
      AnthropicClient client = AnthropicOkHttpClient.fromEnv();

      var params = CostListParams.builder()
          .startingAt(OffsetDateTime.parse("2026-09-01T00:00:00Z"))
          .endingAt(OffsetDateTime.parse("2026-09-08T00:00:00Z"))
          .timeBucketWidth(BetaAnalyticsTimeBucketWidth.DAY)
          .addGroupBy(BetaAnalyticsCostGroupBy.WORKSPACE_ID)
          .addGroupBy(BetaAnalyticsCostGroupBy.MODEL)
          .addGroupBy(BetaAnalyticsCostGroupBy.SERVICE_TIER)
          .addGroupBy(BetaAnalyticsCostGroupBy.CONTEXT_WINDOW)
          .addGroupBy(BetaAnalyticsCostGroupBy.INFERENCE_GEO)
          .addGroupBy(BetaAnalyticsCostGroupBy.COST_TYPE)
          .addGroupBy(BetaAnalyticsCostGroupBy.TOKEN_TYPE)
          .limit(1000)
          .build();
      var rows = client.beta().organization().analytics().cost().list(params);

      for (var row : rows.autoPager()) {
          var group = row.group();
          IO.println(
              row.startingAt() + " " + group.workspaceId().orElse(null) + " " + group.model().orElse(null) + " "
                  + group.serviceTier().orElse(null) + " " + group.contextWindow().orElse(null) + " "
                  + group.inferenceGeo().orElse(null) + " " + group.costType().orElse(null) + " "
                  + group.tokenType().orElse(null) + ": " + row.cost().amount()
          );
      }
  }
  ```

  ```php PHP
  $client = new Client();

  $rows = $client->beta->organization->analytics->cost->list(
      startingAt: new \DateTimeImmutable('2026-09-01T00:00:00Z'),
      endingAt: new \DateTimeImmutable('2026-09-08T00:00:00Z'),
      timeBucketWidth: '1d',
      groupBy: [
          'workspace_id',
          'model',
          'service_tier',
          'context_window',
          'inference_geo',
          'cost_type',
          'token_type',
      ],
      limit: 1000,
  );

  foreach ($rows->pagingEachItem() as $row) {
      $startingAt = $row->startingAt->format(\DateTimeInterface::ATOM);
      $group = $row->group;
      echo "{$startingAt} {$group->workspaceID} {$group->model} {$group->serviceTier} "
          . "{$group->contextWindow} {$group->inferenceGeo} {$group->costType} {$group->tokenType}: "
          . "{$row->cost->amount}\n";
  }
  ```

  ```ruby Ruby
  client = Anthropic::Client.new

  page = client.beta.organization.analytics.cost.list(
    starting_at: Time.utc(2026, 9, 1),
    ending_at: Time.utc(2026, 9, 8),
    time_bucket_width: :"1d",
    group_by: [
      :workspace_id,
      :model,
      :service_tier,
      :context_window,
      :inference_geo,
      :cost_type,
      :token_type
    ],
    limit: 1000
  )

  page.auto_paging_each do |row|
    group = row.group
    puts "#{row.starting_at} #{group.workspace_id} #{group.model} #{group.service_tier} " \
      "#{group.context_window} #{group.inference_geo} #{group.cost_type} #{group.token_type}: " \
      "#{row.cost.amount}"
  end
  ```

  ```rust Rust
  use anthropic::{
      Client, Timestamp,
      types::beta::organization::analytics::{
          BetaAnalyticsTimeBucketWidth,
          cost::{BetaAnalyticsCostGroupBy, CostListParams},
      },
  };

  #[tokio::main]
  async fn main() -> anthropic::Result<()> {
      let client = Client::from_env()?;

      let params = CostListParams::builder()
          .starting_at(Timestamp::try_from("2026-09-01T00:00:00Z")?)
          .ending_at(Timestamp::try_from("2026-09-08T00:00:00Z")?)
          .time_bucket_width(BetaAnalyticsTimeBucketWidth::Day)
          .group_by([
              BetaAnalyticsCostGroupBy::WorkspaceId,
              BetaAnalyticsCostGroupBy::Model,
              BetaAnalyticsCostGroupBy::ServiceTier,
              BetaAnalyticsCostGroupBy::ContextWindow,
              BetaAnalyticsCostGroupBy::InferenceGeo,
              BetaAnalyticsCostGroupBy::CostType,
              BetaAnalyticsCostGroupBy::TokenType,
          ])
          .limit(1000)
          .build();
      let mut rows = client
          .beta()
          .organization()
          .analytics()
          .cost()
          .list(params)
          .auto_pager();

      while let Some(row) = rows.try_next().await? {
          let group = row.group;
          println!(
              "{} {:?} {:?} {:?} {:?} {:?} {:?} {:?}: {}",
              row.starting_at,
              group.workspace_id,
              group.model,
              group.service_tier,
              group.context_window,
              group.inference_geo,
              group.cost_type,
              group.token_type,
              row.cost.amount
          );
      }
      Ok(())
  }
  ```
</CodeGroup>
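
A breakdown this detailed returns many rows, and you may want to total them along a single dimension without making a second request. The following is a minimal sketch of that roll-up. The `roll_up` helper is hypothetical, and it assumes that `cost.amount` is a decimal string (or converts cleanly to one) and that the grouped rows don't overlap.

```python Python
from collections import defaultdict
from decimal import Decimal


def roll_up(rows, dimension):
    """Hypothetical helper: total cost per value of one group_by dimension."""
    totals = defaultdict(Decimal)
    for row in rows:
        key = getattr(row.group, dimension)
        # Assumption: the amount is a decimal string. Decimal avoids float rounding errors.
        totals[key] += Decimal(str(row.cost.amount))
    return dict(totals)
```

For example, `roll_up(rows, "workspace_id")` sums every day, model, and token type into one total per workspace, in the same unit as `cost.amount`.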

## Migrate from the Claude Enterprise usage and cost reports

This section is for Claude Enterprise organizations that call the [Claude Enterprise Analytics API](https://platform.claude.com/docs/en/manage-claude/analytics-api) report endpoints `usage_report`, `cost_report`, `user_usage_report`, and `user_cost_report` under `/v1/organizations/analytics/`. Those endpoints are legacy but remain supported. Move to the `usage` and `cost` endpoints under the same path when you want any of the following:

* Every group in every time bucket, rather than the top 100 groups in each bucket
* Grouping by `actor` or `actor_type` together with other dimensions, on both usage and cost
* Rows ranked by a metric of your choice across the whole range, or ordered by time bucket
* One integration that also serves Claude Console organizations
* [Usage and cost by claude.ai project and project tag](https://platform.claude.com/docs/en/manage-claude/usage-cost-analytics-api/projects-and-project-tags) if your organization has access to project tags
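
The new endpoints return flat rows, and only for combinations that have data. If your existing code expects the legacy layout of time buckets, oldest first and including empty ones, you can rebuild it on the client. This is a minimal sketch: `to_buckets` is a hypothetical helper, and it assumes that `row.starting_at` is a timezone-aware `datetime` and that your `starting_at` falls on a bucket boundary.

```python Python
from collections import defaultdict
from datetime import timedelta


def to_buckets(rows, starting_at, ending_at, width=timedelta(days=1)):
    """Hypothetical helper: return (bucket_start, rows) pairs, oldest first."""
    by_start = defaultdict(list)
    for row in rows:
        # Assumption: row.starting_at is a timezone-aware datetime.
        by_start[row.starting_at].append(row)

    buckets = []
    start = starting_at  # Assumption: aligned to a bucket boundary.
    while start < ending_at:
        # A bucket with no data gets an empty list.
        buckets.append((start, by_start.get(start, [])))
        start += width
    return buckets
```

Pass a `width` that matches the `time_bucket_width` you requested. Unlike a legacy bucket, a rebuilt bucket isn’t capped at 100 groups.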

The following carry over unchanged:

* Your API key
* The earliest date, the 456-day lookback, and the 31-day span
* The filter and dimension names and values, except `user_ids[]` and the Claude Tag product value
* The user `actor` fields, the metric and amount fields, and `data_refreshed_at`
* The cursor rules
* The [organization-level rate limit](https://platform.claude.com/docs/en/manage-claude/analytics-api#working-with-the-api)

The only new header is `anthropic-beta: analytics-usage-cost-2026-08-24`. The following table lists what changes:

| Claude Enterprise reports | Usage and Cost Analytics API |
| ----- | ----- |
| `usage_report` and `cost_report` return time buckets, oldest first, including empty ones. Each bucket holds at most its top 100 groups. `bucket_width` defaults to `1d`, and `limit` counts buckets. | The endpoints return one row for every combination that has data, ranked by `order_by`. Each row has its own `starting_at` and `ending_at`, dimensions in `group`, and metrics in `usage` or `cost`. `time_bucket_width` is optional, and `limit` counts rows. |
| The time-bucket parameter is `bucket_width` | The parameter is `time_bucket_width`, with the same values |
| On `usage_report` and `cost_report`, `ending_at` is optional with `bucket_width`, and `1m` buckets can span up to 31 days | `ending_at` is required with `time_bucket_width`, and `1m` buckets can span at most 24 hours per request |
| `user_usage_report` and `user_cost_report` return one row per user | `group_by[]=actor&actor_types[]=user_actor`. Without the filter you also get rows for non-user identities and an `actor: null` row for unattributed usage. |
| Claude Tag usage has `product: "claude-tag"` | `product: "claude_tag"`; `products[]` accepts either spelling |
| An unrecognized `models[]` name returns a 400 error | An unrecognized name matches nothing instead of returning an error |
| `user_ids[]` | `actor_ids[]` with the same tagged `user_...` IDs |
| `exclude_deleted_users` on the per-user reports | Requires `group_by[]=actor`; without it, the request returns a 400 error. It drops only rows whose `actor` is a user with `deleted: true`; rows for other identities and rows with `actor: null` stay. |
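
The request-side changes in this table can be sketched as a small translation step. The `migrate_request` helper is hypothetical, not part of the SDK. It assumes that you hold query parameters as `(name, value)` pairs with RFC 3339 timestamps, and it covers only the rules listed in the table.

```python Python
from datetime import datetime, timedelta

PER_USER_REPORTS = {"user_usage_report", "user_cost_report"}
RENAMES = {"bucket_width": "time_bucket_width", "user_ids[]": "actor_ids[]"}


def parse_timestamp(value):
    # fromisoformat() accepts a trailing "Z" only in Python 3.11 and later.
    return datetime.fromisoformat(value.replace("Z", "+00:00"))


def migrate_request(report, params):
    """Hypothetical helper: map a legacy report request to (path, params)."""
    endpoint = "cost" if report.endswith("cost_report") else "usage"
    migrated = [(RENAMES.get(name, name), value) for name, value in params]

    if report in PER_USER_REPORTS:
        # One row per user, without non-user or unattributed rows.
        migrated += [("group_by[]", "actor"), ("actor_types[]", "user_actor")]
    elif "time_bucket_width" not in dict(migrated):
        # Make the legacy default of daily buckets explicit.
        migrated.append(("time_bucket_width", "1d"))

    values = dict(migrated)
    width = values.get("time_bucket_width")
    if width is not None and "ending_at" not in values:
        raise ValueError("ending_at is required with time_bucket_width")
    if width == "1m":
        span = parse_timestamp(values["ending_at"]) - parse_timestamp(values["starting_at"])
        if span > timedelta(hours=24):
            raise ValueError("1m buckets span at most 24 hours per request")

    return f"/v1/organizations/analytics/{endpoint}", migrated
```

The sketch passes `limit` through unchanged. For `usage_report` and `cost_report` requests, review its value, because it now counts rows instead of buckets.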

Before migrating, you get per-user cost for a month from `user_cost_report`:

<CodeGroup>
  ```bash cURL
  curl "https://api.anthropic.com/v1/organizations/analytics/user_cost_report?\
  starting_at=2026-09-01T00:00:00Z&\
  ending_at=2026-10-01T00:00:00Z&\
  limit=100" \
    -H "anthropic-version: 2026-10-21" \
    -H "x-api-key: $ANTHROPIC_API_KEY"
  ```

  ```bash CLI
  ant beta:organization:analytics:user-cost-report list \
    --starting-at 2026-09-01T00:00:00Z \
    --ending-at 2026-10-01T00:00:00Z \
    --limit 100
  ```

  ```python Python
  client = anthropic.Anthropic()

  rows = client.beta.organization.analytics.user_cost_report.list(
      starting_at="2026-09-01T00:00:00Z",
      ending_at="2026-10-01T00:00:00Z",
      limit=100,
  )

  for row in rows:
      if row.actor.type == "user_actor":
          print(f"{row.actor.user_id}: {row.amount}")
  ```

  ```typescript TypeScript
  const client = new Anthropic();

  const rows = await client.beta.organization.analytics.userCostReport.list({
    starting_at: "2026-09-01T00:00:00Z",
    ending_at: "2026-10-01T00:00:00Z",
    limit: 100
  });

  for await (const row of rows) {
    if (row.actor.type === "user_actor") {
      console.log(`${row.actor.user_id}: ${row.amount}`);
    }
  }
  ```

  ```csharp C#
  AnthropicClient client = new();

  var page = await client.Beta.Organization.Analytics.UserCostReport.List(
      new()
      {
          StartingAt = DateTimeOffset.Parse("2026-09-01T00:00:00Z"),
          EndingAt = DateTimeOffset.Parse("2026-10-01T00:00:00Z"),
          Limit = 100,
      }
  );

  await foreach (var row in page.Paginate())
  {
      if (row.Actor.TryPickBetaAnalyticsUser(out var user))
      {
          Console.WriteLine($"{user.UserID}: {row.Amount}");
      }
  }
  ```

  ```go Go
  client := anthropic.NewClient()

  rows := client.Beta.Organization.Analytics.UserCostReport.ListAutoPaging(context.Background(), anthropic.BetaOrganizationAnalyticsUserCostReportListParams{
  	StartingAt: time.Date(2026, time.September, 1, 0, 0, 0, 0, time.UTC),
  	EndingAt:   anthropic.Time(time.Date(2026, time.October, 1, 0, 0, 0, 0, time.UTC)),
  	Limit:      anthropic.Int(100),
  })

  for rows.Next() {
  	row := rows.Current()
  	if user, ok := row.Actor.AsAny().(anthropic.BetaAnalyticsUserActor); ok {
  		fmt.Printf("%s: %s\n", user.UserID, row.Amount)
  	}
  }
  if err := rows.Err(); err != nil {
  	log.Fatal(err)
  }
  ```

  ```java Java
  import com.anthropic.models.beta.organization.analytics.usercostreport.UserCostReportListParams;
  import java.time.OffsetDateTime;

  void main() {
      AnthropicClient client = AnthropicOkHttpClient.fromEnv();

      var params = UserCostReportListParams.builder()
          .startingAt(OffsetDateTime.parse("2026-09-01T00:00:00Z"))
          .endingAt(OffsetDateTime.parse("2026-10-01T00:00:00Z"))
          .limit(100)
          .build();
      var rows = client.beta().organization().analytics().userCostReport().list(params);

      for (var row : rows.autoPager()) {
          row.actor().user().ifPresent(user ->
              IO.println(user.userId() + ": " + row.amount())
          );
      }
  }
  ```

  ```php PHP
  $client = new Client();

  $rows = $client->beta->organization->analytics->userCostReport->list(
      startingAt: new \DateTimeImmutable('2026-09-01T00:00:00Z'),
      endingAt: new \DateTimeImmutable('2026-10-01T00:00:00Z'),
      limit: 100,
  );

  foreach ($rows->pagingEachItem() as $row) {
      echo "{$row->actor->userID}: {$row->amount}\n";
  }
  ```

  ```ruby Ruby
  client = Anthropic::Client.new

  page = client.beta.organization.analytics.user_cost_report.list(
    starting_at: Time.utc(2026, 9, 1),
    ending_at: Time.utc(2026, 10, 1),
    limit: 100
  )

  page.auto_paging_each do |row|
    if row.actor.type == :user_actor
      puts "#{row.actor.user_id}: #{row.amount}"
    end
  end
  ```

  ```rust Rust
  let client = Client::from_env()?;

  let params = UserCostReportListParams::builder()
      .starting_at(Timestamp::try_from("2026-09-01T00:00:00Z")?)
      .ending_at(Timestamp::try_from("2026-10-01T00:00:00Z")?)
      .limit(100)
      .build();
  let mut rows = client
      .beta()
      .organization()
      .analytics()
      .user_cost_report()
      .list(params)
      .auto_pager();

  while let Some(row) = rows.try_next().await? {
      if let BetaAnalyticsCostUsersItemActor::User(actor) = row.actor {
          println!("{}: {}", actor.user_id, row.amount);
      }
  }
  ```
</CodeGroup>

After migrating, you get the same data from the cost endpoint. This request also adds a breakdown by product:

<CodeGroup>
  ```bash cURL
  curl --globoff "https://api.anthropic.com/v1/organizations/analytics/cost?\
  starting_at=2026-09-01T00:00:00Z&\
  ending_at=2026-10-01T00:00:00Z&\
  group_by[]=actor&\
  group_by[]=product&\
  actor_types[]=user_actor&\
  limit=100" \
    -H "anthropic-version: 2026-10-21" \
    -H "anthropic-beta: analytics-usage-cost-2026-08-24" \
    -H "x-api-key: $ANTHROPIC_API_KEY"
  ```

  ```bash CLI
  ant beta:organization:analytics:cost list \
    --starting-at 2026-09-01T00:00:00Z \
    --ending-at 2026-10-01T00:00:00Z \
    --actor-type user_actor \
    --group-by actor \
    --group-by product \
    --limit 100
  ```

  ```python Python
  client = anthropic.Anthropic()

  rows = client.beta.organization.analytics.cost.list(
      starting_at="2026-09-01T00:00:00Z",
      ending_at="2026-10-01T00:00:00Z",
      actor_types=["user_actor"],
      group_by=["actor", "product"],
      limit=100,
  )

  for row in rows:
      actor = row.group.actor
      if actor is not None and actor.type == "user_actor":
          print(f"{actor.user_id} {row.group.product}: {row.cost.amount}")
  ```

  ```typescript TypeScript
  const client = new Anthropic();

  const rows = await client.beta.organization.analytics.cost.list({
    starting_at: "2026-09-01T00:00:00Z",
    ending_at: "2026-10-01T00:00:00Z",
    actor_types: ["user_actor"],
    group_by: ["actor", "product"],
    limit: 100
  });

  for await (const row of rows) {
    const { actor } = row.group;
    if (actor?.type === "user_actor") {
      console.log(`${actor.user_id} ${row.group.product}: ${row.cost.amount}`);
    }
  }
  ```

  ```csharp C#
  using Anthropic.Models.Beta.Organization.Analytics;
  using Anthropic.Models.Beta.Organization.Analytics.Cost;

  AnthropicClient client = new();

  var page = await client.Beta.Organization.Analytics.Cost.List(
      new()
      {
          StartingAt = DateTimeOffset.Parse("2026-09-01T00:00:00Z"),
          EndingAt = DateTimeOffset.Parse("2026-10-01T00:00:00Z"),
          ActorTypes = [BetaAnalyticsActorType.UserActor],
          GroupBy = [BetaAnalyticsCostGroupBy.Actor, BetaAnalyticsCostGroupBy.Product],
          Limit = 100,
      }
  );

  await foreach (var row in page.Paginate())
  {
      if (row.Group.Actor is { } actor && actor.TryPickReportUser(out var user))
      {
          Console.WriteLine($"{user.UserID} {row.Group.Product}: {row.Cost.Amount}");
      }
  }
  ```

  ```go Go
  client := anthropic.NewClient()

  rows := client.Beta.Organization.Analytics.Cost.ListAutoPaging(context.Background(), anthropic.BetaOrganizationAnalyticsCostListParams{
  	StartingAt: time.Date(2026, time.September, 1, 0, 0, 0, 0, time.UTC),
  	EndingAt:   anthropic.Time(time.Date(2026, time.October, 1, 0, 0, 0, 0, time.UTC)),
  	ActorTypes: []anthropic.BetaAnalyticsActorType{anthropic.BetaAnalyticsActorTypeUserActor},
  	GroupBy:    []anthropic.BetaAnalyticsCostGroupBy{anthropic.BetaAnalyticsCostGroupByActor, anthropic.BetaAnalyticsCostGroupByProduct},
  	Limit:      anthropic.Int(100),
  })

  for rows.Next() {
  	row := rows.Current()
  	if user, ok := row.Group.Actor.AsAny().(anthropic.BetaAnalyticsReportUserActor); ok {
  		fmt.Printf("%s %s: %s\n", user.UserID, row.Group.Product, row.Cost.Amount)
  	}
  }
  if err := rows.Err(); err != nil {
  	log.Fatal(err)
  }
  ```

  ```java Java
  import com.anthropic.models.beta.organization.analytics.BetaAnalyticsActorType;
  import com.anthropic.models.beta.organization.analytics.cost.BetaAnalyticsCostGroupBy;
  import com.anthropic.models.beta.organization.analytics.cost.CostListParams;
  import java.time.OffsetDateTime;

  void main() {
      AnthropicClient client = AnthropicOkHttpClient.fromEnv();

      var params = CostListParams.builder()
          .startingAt(OffsetDateTime.parse("2026-09-01T00:00:00Z"))
          .endingAt(OffsetDateTime.parse("2026-10-01T00:00:00Z"))
          .addActorType(BetaAnalyticsActorType.USER_ACTOR)
          .addGroupBy(BetaAnalyticsCostGroupBy.ACTOR)
          .addGroupBy(BetaAnalyticsCostGroupBy.PRODUCT)
          .limit(100)
          .build();
      var rows = client.beta().organization().analytics().cost().list(params);

      for (var row : rows.autoPager()) {
          row.group().actor().flatMap(actor -> actor.user()).ifPresent(user ->
              IO.println(user.userId() + " " + row.group().product().orElse(null) + ": " + row.cost().amount())
          );
      }
  }
  ```

  ```php PHP
  use Anthropic\Beta\Organization\Analytics\AnalyticsReportUserActor;
  // ...

  $client = new Client();

  $rows = $client->beta->organization->analytics->cost->list(
      startingAt: new \DateTimeImmutable('2026-09-01T00:00:00Z'),
      endingAt: new \DateTimeImmutable('2026-10-01T00:00:00Z'),
      actorTypes: ['user_actor'],
      groupBy: ['actor', 'product'],
      limit: 100,
  );

  foreach ($rows->pagingEachItem() as $row) {
      $actor = $row->group->actor;
      if ($actor instanceof AnalyticsReportUserActor) {
          echo "{$actor->userID} {$row->group->product}: {$row->cost->amount}\n";
      }
  }
  ```

  ```ruby Ruby
  client = Anthropic::Client.new

  page = client.beta.organization.analytics.cost.list(
    starting_at: Time.utc(2026, 9, 1),
    ending_at: Time.utc(2026, 10, 1),
    actor_types: [:user_actor],
    group_by: [:actor, :product],
    limit: 100
  )

  page.auto_paging_each do |row|
    actor = row.group.actor
    if actor.is_a?(Anthropic::Models::Beta::Organization::BetaAnalyticsReportUserActor)
      puts "#{actor.user_id} #{row.group.product}: #{row.cost.amount}"
    end
  end
  ```

  ```rust Rust
  use anthropic::{
      Client, Timestamp,
      types::beta::organization::analytics::{
          BetaAnalyticsActor, BetaAnalyticsActorType,
          cost::{BetaAnalyticsCostGroupBy, CostListParams},
      },
  };

  #[tokio::main]
  async fn main() -> anthropic::Result<()> {
      let client = Client::from_env()?;

      let params = CostListParams::builder()
          .starting_at(Timestamp::try_from("2026-09-01T00:00:00Z")?)
          .ending_at(Timestamp::try_from("2026-10-01T00:00:00Z")?)
          .actor_types([BetaAnalyticsActorType::UserActor])
          .group_by([
              BetaAnalyticsCostGroupBy::Actor,
              BetaAnalyticsCostGroupBy::Product,
          ])
          .limit(100)
          .build();
      let mut rows = client
          .beta()
          .organization()
          .analytics()
          .cost()
          .list(params)
          .auto_pager();

      while let Some(row) = rows.try_next().await? {
          if let Some(BetaAnalyticsActor::User(actor)) = row.group.actor {
              let product = row.group.product.as_deref().unwrap_or("none");
              println!("{} {product}: {}", actor.user_id, row.cost.amount);
          }
      }
      Ok(())
  }
  ```
</CodeGroup>
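
Because this request returns one row per user and product, each user’s rows should add up to that user’s amount in the legacy report. One way to check a migration is to compare the two results, as in this minimal sketch. The `reconcile` helper is hypothetical, and it assumes that both amounts are decimal strings in the same unit.

```python Python
from collections import defaultdict
from decimal import Decimal


def reconcile(legacy_rows, new_rows):
    """Hypothetical helper: return {user_id: (legacy, new)} for totals that differ."""
    # Assumption: amounts are decimal strings in the same unit in both reports.
    legacy = {
        row.actor.user_id: Decimal(str(row.amount))
        for row in legacy_rows
        if row.actor.type == "user_actor"
    }

    # Sum the per-product rows back into one total per user.
    new = defaultdict(Decimal)
    for row in new_rows:
        actor = row.group.actor
        if actor is not None and actor.type == "user_actor":
            new[actor.user_id] += Decimal(str(row.cost.amount))

    mismatches = {}
    for user_id in legacy.keys() | new.keys():
        pair = (legacy.get(user_id, Decimal(0)), new.get(user_id, Decimal(0)))
        if pair[0] != pair[1]:
            mismatches[user_id] = pair
    return mismatches
```

If totals differ, compare `data_refreshed_at` in the two responses first, because a refresh between the requests could account for the gap.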

## Frequently asked questions

### How is the default workspace represented?

A Claude Console organization’s default workspace has its own `wrkspc_` ID, like every other workspace. Rows for the default workspace have that ID in `workspace_id`, and you can filter on it with `workspace_ids[]`. [List Workspaces](https://platform.claude.com/docs/en/api/organization/workspaces/list) leaves out the default workspace unless you pass `include_default=true`. To check whether an unfamiliar `workspace_id` is the default workspace, pass it to [Get Workspace](https://platform.claude.com/docs/en/api/organization/workspaces/retrieve): the default workspace returns `"name": "Default"`.
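
A minimal sketch of that check follows. The helper names are hypothetical. It assumes that Get Workspace is served at `/v1/organizations/workspaces/{workspace_id}`, that `ANTHROPIC_API_KEY` holds a key with Admin API access, and that no other workspace is named `Default`.

```python Python
import json
import os
from urllib.parse import quote
from urllib.request import Request, urlopen


def get_workspace(workspace_id):
    """Hypothetical helper: call Get Workspace and return the parsed JSON body."""
    request = Request(
        # Assumption: this is the Get Workspace path.
        f"https://api.anthropic.com/v1/organizations/workspaces/{quote(workspace_id, safe='')}",
        headers={
            "anthropic-version": "2026-10-21",
            "x-api-key": os.environ["ANTHROPIC_API_KEY"],
        },
    )
    with urlopen(request) as response:
        return json.load(response)


def is_default_workspace(workspace_id, fetch=get_workspace):
    # Assumption: only the default workspace is named "Default".
    return fetch(workspace_id)["name"] == "Default"
```

Many rows share the same `workspace_id`, so look up each ID once and reuse the result.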

### How do I get per-user cost for Claude Code?

Call the cost endpoint with `products[]=claude_code&group_by[]=actor`. Claude Console organizations can also use the [Claude Code Analytics API](https://platform.claude.com/docs/en/manage-claude/claude-code-analytics-api), which reports per-user Claude Code activity and estimated cost.
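
A minimal sketch of the cost endpoint request with the Python SDK follows. The `claude_code_cost` helper is hypothetical. It assumes that the SDK exposes the `products[]` filter as `products`, following the pattern of `actor_types`, and that `cost.amount` is a decimal string.

```python Python
from decimal import Decimal


def claude_code_cost(client, starting_at, ending_at):
    """Hypothetical helper: return (cost per user ID, cost not tied to a user)."""
    rows = client.beta.organization.analytics.cost.list(
        starting_at=starting_at,
        ending_at=ending_at,
        products=["claude_code"],  # Assumption: SDK name for products[].
        group_by=["actor"],
        limit=100,
    )

    per_user = {}
    other = Decimal(0)
    for row in rows:
        amount = Decimal(str(row.cost.amount))
        actor = row.group.actor
        if actor is not None and actor.type == "user_actor":
            per_user[actor.user_id] = per_user.get(actor.user_id, Decimal(0)) + amount
        else:
            # Non-user identities and unattributed usage (actor is null).
            other += amount
    return per_user, other
```

Call it with an `anthropic.Anthropic()` client and a time range. Keeping non-user cost in a separate total, rather than filtering it out with `actor_types[]=user_actor`, lets the two results add up to the full Claude Code cost.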

## See also

* [Usage and Cost API](https://platform.claude.com/docs/en/manage-claude/usage-cost-api) (legacy)
* [Analytics APIs](https://platform.claude.com/docs/en/manage-claude/analytics-api): which analytics API and key type your organization needs
* [Claude Code Analytics API](https://platform.claude.com/docs/en/manage-claude/claude-code-analytics-api)
* [Admin API reference](https://platform.claude.com/docs/en/api/beta/organization)
* [Pricing](https://platform.claude.com/docs/en/about-claude/pricing)