---
title: Usage and Cost API (legacy)
url: https://platform.claude.com/docs/en/manage-claude/usage-cost-api
description: The Usage and Cost API is the legacy API for usage and cost reports in Claude Console organizations. For new integrations, use the [Usage and Cost Analytics API](https://platform.claude.com/docs/en/manage-claude/usage-cost-analytics-api), which is in beta.
---

<Note>
  The Usage and Cost API (`/v1/organizations/usage_report/messages` and `/v1/organizations/cost_report`) is a legacy API and is supported for Claude Console organizations. For new integrations, use the [Usage and Cost Analytics API](https://platform.claude.com/docs/en/manage-claude/usage-cost-analytics-api), which is in beta and reports usage and cost with more grouping and filtering dimensions. To move an existing integration, see [Migrate from the Usage and Cost API](https://platform.claude.com/docs/en/manage-claude/usage-cost-analytics-api#migrate-from-usage-cost-api).
</Note>

The Usage and Cost API provides programmatic, granular access to your organization’s historical API usage and cost data. This data is similar to what the Claude Console shows on the [Usage](https://platform.claude.com/spending/api-usage) and [Cost](https://platform.claude.com/spending/cost) pages.

Use this API to monitor, analyze, and optimize your Claude implementations:

* **Accurate usage tracking:** Get precise token counts and usage patterns instead of relying solely on the token counts in individual API responses
* **Cost reconciliation:** Match internal records with Anthropic billing for finance and accounting teams
* **Product performance and improvement:** Monitor product performance, measure whether system changes improve it, and set up alerts
* **[Rate limit](https://platform.claude.com/docs/en/api/rate-limits) optimization:** Tune features such as [prompt caching](https://platform.claude.com/docs/en/build-with-claude/prompt-caching), or specific prompts, to use your allocated capacity efficiently
* **Advanced analysis:** Analyze your data in more depth than the Claude Console allows

<Check>
  **Admin API credentials required.** These endpoints are part of the Admin API.
</Check>

Authenticate with a [Console Admin API key](https://platform.claude.com/docs/en/manage-claude/admin-api-keys) or an access token with the `org:admin` scope. You can also use a personal or service account key scoped to the organization. A personal or service account key has the permissions of its user or service account. Keys scoped to a single workspace, including workspace keys, don’t work. See [Admin API authentication](https://platform.claude.com/docs/en/manage-claude/admin-api#authentication).
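If your scripts need to accept either credential type, a small helper can choose the header. This is a minimal sketch: the `auth_header` function and the `ANTHROPIC_ACCESS_TOKEN` variable are hypothetical names, and it assumes that access tokens are sent in an `Authorization: Bearer` header. Confirm that assumption on the Admin API authentication page.

```bash
# Hypothetical helper: print the authentication header for whichever
# credential is set, preferring an API key.
auth_header() {
  if [ -n "${ANTHROPIC_ADMIN_KEY:-}" ]; then
    # API keys go in the x-api-key header.
    printf 'x-api-key: %s\n' "$ANTHROPIC_ADMIN_KEY"
  elif [ -n "${ANTHROPIC_ACCESS_TOKEN:-}" ]; then
    # Assumption: org:admin access tokens are sent as bearer tokens.
    printf 'Authorization: Bearer %s\n' "$ANTHROPIC_ACCESS_TOKEN"
  else
    echo "No Admin API credential is set" >&2
    return 1
  fi
}
```

Pass the result to cURL with `-H "$(auth_header)"`.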

<Tip>
  The Admin API isn’t available to organizations on the claude.ai Team plan, and an individual Claude Console account can’t create an Admin API key.
</Tip>

If your company has a Claude Console organization, you can use the Admin API with that organization; see [Admin API keys and tokens](https://platform.claude.com/docs/en/manage-claude/admin-api-keys). An individual Console account must first set up an organization on the [Organization settings](https://platform.claude.com/settings/organization) page in the Claude Console.

These endpoints are not available to Claude Enterprise organizations, which use an Analytics API key with the [Usage and Cost Analytics API](https://platform.claude.com/docs/en/manage-claude/usage-cost-analytics-api).

**Claude Platform on AWS:** Use the [Usage and Cost Analytics API](https://platform.claude.com/docs/en/manage-claude/usage-cost-analytics-api) instead of the Usage and Cost API.

**Claude Models on Google Cloud (Anthropic managed):** Of the Usage and Cost API endpoints, only the [usage endpoint](https://platform.claude.com/docs/en/manage-claude/usage-cost-api#usage-api) is available. Call it through the [organization-level base URL](https://platform.claude.com/docs/en/build-with-claude/claude-models-on-google-cloud/anthropic-managed#making-requests) with Google Cloud credentials instead of an Admin API key. The only predefined [IAM role](https://platform.claude.com/docs/en/build-with-claude/claude-models-on-google-cloud/anthropic-managed#iam-roles) that allows this call is `roles/claude.admin`. For cost data, use the [Usage and Cost Analytics API](https://platform.claude.com/docs/en/manage-claude/usage-cost-analytics-api) or the **Cost** page in the [Claude Console](https://platform.claude.com/docs/en/build-with-claude/claude-models-on-google-cloud/anthropic-managed#using-the-claude-console).

## Which API do you need?

The APIs you can call, and the key each one takes, depend on which Claude product your organization uses:

| API | Claude Console (Claude Platform) | Claude Enterprise (claude.ai) |
| ----- | ----- | ----- |
| [Usage and Cost Analytics API](https://platform.claude.com/docs/en/manage-claude/usage-cost-analytics-api) (beta) | Admin API key (`sk-ant-admin01-...`) or another [Admin API credential](https://platform.claude.com/docs/en/manage-claude/admin-api#authentication) | Analytics API key |
| Usage and Cost API (legacy), which this page documents | Admin API key or another Admin API credential | Not available |
| [Claude Enterprise Analytics API](https://platform.claude.com/docs/en/api/beta/organization/analytics) cost and usage endpoints (legacy) | Not available | Analytics API key |

Claude Enterprise parent organizations do not appear in the Claude Console and have no Admin API keys, so they can reach this data only with an Analytics API key. With Centralized Management, an API key created at the parent organization level with the `read:analytics` scope can also read usage and cost across the parent’s child organizations in one report, through the Usage and Cost Analytics API; see [Report across a parent organization](https://platform.claude.com/docs/en/manage-claude/usage-cost-analytics-api#report-across-a-parent-organization). See [Analytics APIs](https://platform.claude.com/docs/en/manage-claude/analytics-api) for how to create each key type and which plans the Claude Enterprise cost data applies to.

## Partner solutions

The following observability and cost management platforms offer ready-to-use integrations that monitor your Claude API usage and cost without custom code. These integrations provide dashboards, alerting, and analytics.

<CardGroup cols={3}>
  <Card title="CloudZero" icon="chart" href="https://docs.cloudzero.com/docs/connections-anthropic">
    Cloud intelligence platform for tracking and forecasting costs
  </Card>

  <Card title="Datadog" icon="chart" href="https://docs.datadoghq.com/integrations/anthropic/">
    LLM Observability with automatic tracing and monitoring
  </Card>

  <Card title="Grafana Cloud" icon="chart" href="https://grafana.com/docs/grafana-cloud/monitor-infrastructure/integrations/integration-reference/integration-anthropic/">
    Agentless integration for easy LLM observability with out-of-the-box dashboards and alerts
  </Card>

  <Card title="Harness" icon="chart" href="https://developer.harness.io/docs/cloud-cost-management/provider-integrations/ai-providers/anthropic/">
    FinOps platform for cloud and AI cost management
  </Card>

  <Card title="Honeycomb" icon="polygon" href="https://docs.honeycomb.io/integrations/anthropic-usage-monitoring/">
    Advanced querying and visualization through OpenTelemetry
  </Card>

  <Card title="Tempo" icon="chart" href="https://help.tempo.io/workforceintelligence/latest/connect-to-anthropic">
    Usage and cost attribution to Jira work items
  </Card>

  <Card title="Vantage" icon="chart" href="https://docs.vantage.sh/connecting_anthropic">
    FinOps platform for LLM cost and usage observability
  </Card>
</CardGroup>

## Quick start

Get your organization’s daily usage for a 7-day window (January 8 through January 14, 2025, in UTC):

```bash cURL
curl "https://api.anthropic.com/v1/organizations/usage_report/messages?\
starting_at=2025-01-08T00:00:00Z&\
ending_at=2025-01-15T00:00:00Z&\
bucket_width=1d" \
  -H "anthropic-version: 2026-10-21" \
  -H "x-api-key: $ANTHROPIC_ADMIN_KEY"
```
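The request above uses fixed dates. To cover the last 7 complete UTC days instead, you can compute the window at run time. This is a minimal sketch; `iso_utc` and `last_7_days_usage` are hypothetical helper names, and it assumes either GNU or BSD `date` is available.

```bash
# Hypothetical helper: format a Unix timestamp as a UTC timestamp string.
# Tries GNU date (-d) first, then falls back to BSD/macOS date (-r).
iso_utc() {
  date -u -d "@$1" +%Y-%m-%dT%H:%M:%SZ 2>/dev/null ||
    date -u -r "$1" +%Y-%m-%dT%H:%M:%SZ
}

# Hypothetical helper: request daily usage for the last 7 complete UTC days.
# An optional first argument overrides the current Unix time.
last_7_days_usage() {
  now=${1:-$(date +%s)}
  end=$((now - now % 86400))   # most recent UTC midnight
  start=$((end - 7 * 86400))   # 7 days before that midnight
  curl "https://api.anthropic.com/v1/organizations/usage_report/messages?\
starting_at=$(iso_utc "$start")&\
ending_at=$(iso_utc "$end")&\
bucket_width=1d" \
    -H "anthropic-version: 2026-10-21" \
    -H "x-api-key: $ANTHROPIC_ADMIN_KEY"
}
```

Run `last_7_days_usage` with no arguments. Ending the window at midnight keeps it aligned with the daily buckets.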

<Tip>
  **Set a User-Agent header for integrations**

  If you’re building an integration, set your User-Agent header to help Anthropic understand usage patterns:

  ```text wrap
  User-Agent: YourApp/1.0.0 (https://yourapp.com)
  ```
</Tip>
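One way to send the User-Agent consistently is to wrap every request in a single function. In this sketch, `admin_get` is a hypothetical name, and the User-Agent value is the placeholder from the tip.

```bash
# Hypothetical helper: send a GET request to a path under /v1/organizations/.
# --fail makes curl exit non-zero on HTTP errors, and --globoff stops curl
# from treating square brackets in the URL as glob patterns.
admin_get() {
  curl --silent --show-error --fail --globoff \
    --user-agent "YourApp/1.0.0 (https://yourapp.com)" \
    -H "anthropic-version: 2026-10-21" \
    -H "x-api-key: $ANTHROPIC_ADMIN_KEY" \
    "https://api.anthropic.com/v1/organizations/$1"
}
```

For example, run `admin_get "usage_report/messages?starting_at=2025-01-08T00:00:00Z&ending_at=2025-01-15T00:00:00Z&bucket_width=1d"`.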

## Usage API

Use the `/v1/organizations/usage_report/messages` endpoint to track token consumption across your organization, with detailed breakdowns by model, workspace, and service tier.

### Key concepts

* **Time buckets:** Aggregate usage data in fixed intervals (`1m`, `1h`, or `1d`).
* **Token tracking:** Measure uncached input, cached input, cache creation, and output tokens.
* **Filtering and grouping:** Filter by API key, workspace, model, service tier, context window, [data residency](https://platform.claude.com/docs/en/manage-claude/data-residency), or speed, and group results by the same dimensions.
* **Server tool usage:** Track usage of server-side tools such as web search.
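The input token categories can be combined into a rough measure of cache efficiency. This sketch assumes that the three input categories don’t overlap, so their sum is the total input. The `cache_read_share` name and the sample counts are hypothetical.

```bash
# Hypothetical helper: print the percentage of input tokens read from cache.
# Arguments: uncached input, cached input, and cache creation token counts.
# Assumption: the three categories are disjoint and sum to total input.
cache_read_share() {
  awk -v uncached="$1" -v cached="$2" -v created="$3" 'BEGIN {
    total = uncached + cached + created
    printf "%.1f\n", (total > 0 ? 100 * cached / total : 0)
  }'
}

cache_read_share 2000 7000 1000  # prints 70.0
```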

For complete parameter details and response schemas, see the [Usage API reference](https://platform.claude.com/docs/en/api/beta/organization/usage_report/retrieve_messages).

### Basic examples

#### Daily usage by model

```bash cURL
curl "https://api.anthropic.com/v1/organizations/usage_report/messages?\
starting_at=2025-01-01T00:00:00Z&\
ending_at=2025-01-08T00:00:00Z&\
group_by[]=model&\
bucket_width=1d" \
  -H "anthropic-version: 2026-10-21" \
  -H "x-api-key: $ANTHROPIC_ADMIN_KEY"
```

#### Hourly usage with filtering

```bash cURL
curl "https://api.anthropic.com/v1/organizations/usage_report/messages?\
starting_at=2025-01-15T00:00:00Z&\
ending_at=2025-01-15T23:59:59Z&\
models[]=claude-opus-5-6&\
service_tiers[]=batch&\
context_window[]=0-200k&\
bucket_width=1h" \
  -H "anthropic-version: 2026-10-21" \
  -H "x-api-key: $ANTHROPIC_ADMIN_KEY"
```

#### Filter usage by API keys and workspaces

```bash cURL
curl "https://api.anthropic.com/v1/organizations/usage_report/messages?\
starting_at=2025-01-01T00:00:00Z&\
ending_at=2025-01-08T00:00:00Z&\
api_key_ids[]=apikey_01Rj2N8SVvo6BePZj99NhmiT&\
api_key_ids[]=apikey_01ABC123DEF456GHI789JKL&\
workspace_ids[]=wrkspc_01JwQvzr7rXLA5AGx3HKfFUJ&\
workspace_ids[]=wrkspc_01XYZ789ABC123DEF456MNO&\
bucket_width=1d" \
  -H "anthropic-version: 2026-10-21" \
  -H "x-api-key: $ANTHROPIC_ADMIN_KEY"
```

<Tip>
  To retrieve your organization’s API key IDs, use the [List API Keys](https://platform.claude.com/docs/en/api/organization/api_keys/list) endpoint.

  To retrieve your organization’s workspace IDs, use the [List Workspaces](https://platform.claude.com/docs/en/api/organization/workspaces/list) endpoint, or look them up in the Claude Console.
</Tip>
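Array filters such as `api_key_ids[]` and `workspace_ids[]` repeat the parameter once per value. When the IDs come from another request, you can build that part of the query string in a loop. This is a minimal sketch; `array_params` is a hypothetical name, and it assumes the values need no URL encoding.

```bash
# Hypothetical helper: print name[]=value pairs joined with "&".
# Assumption: values contain only URL-safe characters, so none are encoded.
array_params() {
  name=$1
  shift
  sep=""
  for value in "$@"; do
    printf '%s%s[]=%s' "$sep" "$name" "$value"
    sep="&"
  done
  printf '\n'
}

array_params workspace_ids wrkspc_01JwQvzr7rXLA5AGx3HKfFUJ wrkspc_01XYZ789ABC123DEF456MNO
# prints workspace_ids[]=wrkspc_01JwQvzr7rXLA5AGx3HKfFUJ&workspace_ids[]=wrkspc_01XYZ789ABC123DEF456MNO
```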

#### Data residency

Track your [data residency controls](https://platform.claude.com/docs/en/manage-claude/data-residency) by grouping and filtering usage with the `inference_geo` dimension. This is useful for verifying geographic routing across your organization.

```bash cURL
curl "https://api.anthropic.com/v1/organizations/usage_report/messages?\
starting_at=2026-02-01T00:00:00Z&\
ending_at=2026-02-08T00:00:00Z&\
group_by[]=inference_geo&\
group_by[]=model&\
bucket_width=1d" \
  -H "anthropic-version: 2026-10-21" \
  -H "x-api-key: $ANTHROPIC_ADMIN_KEY"
```

You can also filter to a specific geo. Valid values are `global`, `us`, and `not_available`:

```bash cURL
curl "https://api.anthropic.com/v1/organizations/usage_report/messages?\
starting_at=2026-02-01T00:00:00Z&\
ending_at=2026-02-08T00:00:00Z&\
inference_geos[]=us&\
group_by[]=model&\
bucket_width=1d" \
  -H "anthropic-version: 2026-10-21" \
  -H "x-api-key: $ANTHROPIC_ADMIN_KEY"
```

<Note>
  Models released before February 2026 (that is, before Claude Opus 4.6 and Claude Sonnet 4.6) don’t support the `inference_geo` request parameter, so their usage reports return `"not_available"` for this dimension. To target those models, filter with `inference_geos[]=not_available`.
</Note>

#### Fast mode

Compare standard and [fast mode](https://platform.claude.com/docs/en/build-with-claude/fast-mode) usage by grouping and filtering with the `speed` dimension.

```bash cURL
curl "https://api.anthropic.com/v1/organizations/usage_report/messages?\
starting_at=2026-02-01T00:00:00Z&\
ending_at=2026-02-08T00:00:00Z&\
group_by[]=speed&\
group_by[]=model&\
bucket_width=1d" \
  -H "anthropic-version: 2026-10-21" \
  -H "x-api-key: $ANTHROPIC_ADMIN_KEY"
```

You can also filter to a specific speed. Valid values are `standard` and `fast`:

```bash cURL
curl "https://api.anthropic.com/v1/organizations/usage_report/messages?\
starting_at=2026-02-01T00:00:00Z&\
ending_at=2026-02-08T00:00:00Z&\
speeds[]=fast&\
group_by[]=model&\
bucket_width=1d" \
  -H "anthropic-version: 2026-10-21" \
  -H "x-api-key: $ANTHROPIC_ADMIN_KEY"
```

### Time granularity limits

| Granularity | Default limit | Maximum limit | Use case |
| ----- | ----- | ----- | ----- |
| `1m` | 60 buckets | 1,440 buckets | Minute-level analysis |
| `1h` | 24 buckets | 168 buckets | Daily patterns |
| `1d` | 7 buckets | 31 buckets | Weekly/monthly reports |
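These limits determine how many requests a time range needs. The following sketch estimates that number, assuming each limit caps the buckets returned per request and that you set `limit` to the maximum. The `requests_needed` name is hypothetical.

```bash
# Hypothetical helper: estimate the requests needed to cover a time range.
# Arguments: range length in seconds, and the bucket width (1m, 1h, or 1d).
# Assumption: each request returns at most the maximum number of buckets.
requests_needed() {
  seconds=$1
  case $2 in
    1m) size=60;    max=1440 ;;
    1h) size=3600;  max=168 ;;
    1d) size=86400; max=31 ;;
    *)  echo "Unknown bucket width: $2" >&2; return 1 ;;
  esac
  # Integer division that rounds up, first to buckets and then to requests.
  buckets=$(( (seconds + size - 1) / size ))
  echo $(( (buckets + max - 1) / max ))
}

requests_needed $((30 * 86400)) 1h  # 720 buckets, prints 5
requests_needed $((30 * 86400)) 1d  # 30 buckets, prints 1
```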

## Cost API

Retrieve service-level cost breakdowns in USD with the `/v1/organizations/cost_report` endpoint.

### Key concepts

* **Currency:** All costs are in USD, reported as decimal strings in the lowest currency unit (cents). For example, `"1250.5"` means 12.505 USD.
* **Cost types:** Track token usage, web search, and code execution costs.
* **Grouping:** Group costs by workspace or description for detailed breakdowns. When grouping by `description`, responses include parsed fields such as `model` and `inference_geo`.
* **Time buckets:** Only daily granularity (`1d`) is available.
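Because amounts are in cents and can include fractions of a cent, it’s safer to sum them first and round once at the end. This is a minimal sketch; `cents_to_usd` is a hypothetical name, the sample amounts are made up, and it assumes one amount per input line.

```bash
# Hypothetical helper: read one amount in cents per line from stdin and
# print the total in USD, rounded to two decimal places.
cents_to_usd() {
  awk '{ total += $1 } END { printf "%.2f\n", total / 100 }'
}

printf '%s\n' 1250.5 349.5 | cents_to_usd  # prints 16.00
```

`awk` uses floating-point arithmetic, so for exact financial reconciliation, prefer a decimal type in your reporting language.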

For complete parameter details and response schemas, see the [Cost API reference](https://platform.claude.com/docs/en/api/beta/organization/cost_report/retrieve).

<Warning>
  Priority Tier costs use a different billing model and are not included in the cost endpoint. Track Priority Tier usage through the usage endpoint instead.
</Warning>

### Basic example

```bash cURL
curl "https://api.anthropic.com/v1/organizations/cost_report?\
starting_at=2025-01-01T00:00:00Z&\
ending_at=2025-01-31T00:00:00Z&\
group_by[]=workspace_id&\
group_by[]=description" \
  -H "anthropic-version: 2026-10-21" \
  -H "x-api-key: $ANTHROPIC_ADMIN_KEY"
```

## Pagination

Both endpoints support pagination for large datasets:

1. Make your initial request.
2. If `has_more` is `true`, repeat the request with the same parameters and pass the `next_page` value as the `page` parameter.
3. Continue until `has_more` is `false`.

```bash cURL
# First request
curl "https://api.anthropic.com/v1/organizations/usage_report/messages?\
starting_at=2025-01-01T00:00:00Z&\
ending_at=2025-01-31T00:00:00Z&\
limit=7" \
  -H "anthropic-version: 2026-10-21" \
  -H "x-api-key: $ANTHROPIC_ADMIN_KEY"

# Response includes: "has_more": true, "next_page": "page_xyz..."

# Next request with pagination
curl "https://api.anthropic.com/v1/organizations/usage_report/messages?\
starting_at=2025-01-01T00:00:00Z&\
ending_at=2025-01-31T00:00:00Z&\
limit=7&\
page=page_xyz..." \
  -H "anthropic-version: 2026-10-21" \
  -H "x-api-key: $ANTHROPIC_ADMIN_KEY"
```
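The same steps can be automated in a loop. This is a minimal sketch; `fetch_all_pages` is a hypothetical name. It reads `has_more` and `next_page` with simple text matching instead of a JSON parser, which assumes each field appears only once in a response.

```bash
# Hypothetical helper: print every page of a report.
# Argument: the full report URL, including its query string.
fetch_all_pages() {
  url=$1
  set --  # extra curl arguments; empty for the first request
  while :; do
    body=$(curl --silent --show-error --fail --globoff --get "$@" \
      -H "anthropic-version: 2026-10-21" \
      -H "x-api-key: $ANTHROPIC_ADMIN_KEY" \
      "$url") || return 1
    printf '%s\n' "$body"

    # Stop unless has_more is true (compact or pretty-printed JSON).
    case $body in
      *'"has_more":true'* | *'"has_more": true'*) ;;
      *) break ;;
    esac

    # Assumption: next_page appears once and contains no quote characters.
    next=$(printf '%s\n' "$body" |
      sed -n 's/.*"next_page"[[:space:]]*:[[:space:]]*"\([^"]*\)".*/\1/p')
    [ -n "$next" ] || return 1

    # With --get, curl URL-encodes the token and appends it to the query.
    set -- --data-urlencode "page=$next"
  done
}
```

Call it with either endpoint’s URL. In production code, a JSON parser such as `jq` is more robust than text matching.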

## Common use cases

Explore detailed implementations in the [Claude Cookbook](https://platform.claude.com/cookbook):

* **Daily usage reports:** Track token consumption trends
* **Cost attribution:** Allocate expenses by workspace for chargebacks
* **Cache efficiency:** Measure and optimize prompt caching
* **Budget monitoring:** Set up alerts for spending thresholds
* **CSV export:** Generate reports for finance teams
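As a starting point for budget monitoring, you can total the cost amounts for a period and compare them with a threshold. This sketch is not taken from the Cookbook; `check_budget` is a hypothetical name, the amounts are made up, and it assumes one amount in cents per input line.

```bash
# Hypothetical helper: read amounts in cents from stdin, print total spend,
# and exit with status 1 if spend exceeds the budget (in USD).
check_budget() {
  awk -v limit="$1" '
    { spent += $1 / 100 }
    END {
      printf "Spent $%.2f of $%.2f\n", spent, limit
      exit (spent > limit + 0)
    }'
}

printf '%s\n' 60000 45000 | check_budget 1000 || echo "Budget exceeded"
# prints:
# Spent $1050.00 of $1000.00
# Budget exceeded
```

The non-zero exit status lets a scheduler or CI job trigger an alert.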

## Frequently asked questions

### How fresh is the data?

Usage data typically appears within about 30 minutes after an API request completes, though delays can be longer. The API returns a time bucket only after it ends, so results leave out the current UTC minute, hour, or day. A bucket that ended in the last 30 minutes or so can be incomplete or empty until its usage arrives.

Cost data is daily, so each UTC day appears only after it ends, and the most recent day can be incomplete.
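To avoid reading usage buckets that may still be filling, you can set `ending_at` to the latest bucket boundary that is at least 30 minutes old. This is a minimal sketch; `settled_end` is a hypothetical name, and the 30-minute margin is a typical delay rather than a guarantee.

```bash
# Hypothetical helper: print the latest bucket boundary that is at least
# 30 minutes old. Arguments: bucket width in seconds, optional Unix time.
settled_end() {
  width=$1
  now=${2:-$(date +%s)}
  cutoff=$((now - 1800))            # assumption: 30-minute reporting delay
  end=$((cutoff - cutoff % width))  # round down to a bucket boundary
  # Try GNU date (-d) first, then BSD/macOS date (-r).
  date -u -d "@$end" +%Y-%m-%dT%H:%M:%SZ 2>/dev/null ||
    date -u -r "$end" +%Y-%m-%dT%H:%M:%SZ
}

# 1736936400 is 2025-01-15T10:20:00Z, so the 09:00-10:00 bucket is too recent.
settled_end 3600 1736936400  # prints 2025-01-15T09:00:00Z
```

Because delays can be longer, consider re-fetching recent buckets later and overwriting any stored values.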

### What’s the recommended polling frequency?

The API supports polling once per minute for sustained use. For short bursts (for example, downloading paginated data), more frequent polling is acceptable. Cache results for dashboards that need frequent updates.
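A simple file cache is one way to stay within one request per minute for a given report while a dashboard refreshes more often. This is a minimal sketch; `cached_get` and its file naming are hypothetical, and it assumes a single process writes to the cache.

```bash
# Hypothetical helper: print a cached response, and refresh it from the API
# only when it is at least 60 seconds old.
# Arguments: cache file path, report URL.
cached_get() {
  cache=$1
  url=$2
  now=$(date +%s)
  # The last fetch time is kept in a companion file; 0 forces a first fetch.
  fetched=$(cat "$cache.time" 2>/dev/null || echo 0)
  if [ $((now - fetched)) -ge 60 ]; then
    # Write to a temporary file so a failed request keeps the old cache.
    curl --silent --show-error --fail --globoff \
      -H "anthropic-version: 2026-10-21" \
      -H "x-api-key: $ANTHROPIC_ADMIN_KEY" \
      "$url" > "$cache.tmp" || return 1
    mv "$cache.tmp" "$cache"
    echo "$now" > "$cache.time"
  fi
  cat "$cache"
}
```

Use a separate cache file for each distinct URL.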

### How do I track code execution usage?

Code execution costs appear in the cost endpoint with `Code Execution Usage` in the `description` field. The usage endpoint does not include code execution.

### How do I track Priority Tier usage?

Filter or group by `service_tier` in the usage endpoint and look for the `priority` value. Priority Tier costs are not available in the cost endpoint.
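For example, the following sketch requests daily Priority Tier usage by model. The `priority_usage` name is hypothetical, and it assumes `priority` is passed through the same `service_tiers[]` filter that accepts `batch`.

```bash
# Hypothetical helper: daily Priority Tier usage, grouped by model.
# Arguments: start and end timestamps in UTC.
priority_usage() {
  curl "https://api.anthropic.com/v1/organizations/usage_report/messages?\
starting_at=$1&\
ending_at=$2&\
service_tiers[]=priority&\
group_by[]=model&\
bucket_width=1d" \
    -H "anthropic-version: 2026-10-21" \
    -H "x-api-key: $ANTHROPIC_ADMIN_KEY"
}
```

Run it as `priority_usage 2025-01-01T00:00:00Z 2025-01-08T00:00:00Z`.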

### What happens with playground usage?

API usage from the playground in the Claude Console (and from the legacy Anthropic Workbench before it) is not associated with an API key, so `api_key_id` is `null` even when you group by that dimension.

### Why does the usage report show a service account that I didn’t create?

Usage from some [Claude Managed Agents](https://platform.claude.com/docs/en/managed-agents/overview) sessions is reported under an Anthropic-managed service account (`svac_...`). It isn’t listed with the service accounts that you create. See [Find session usage across your organization](https://platform.claude.com/docs/en/managed-agents/session-observability#find-session-usage-across-your-organization).

### How is the default workspace represented?

Usage and costs attributed to the default workspace have a `null` value for `workspace_id`.
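When you total costs per workspace, it helps to map that `null` value to a readable label. This is a minimal sketch; `cost_by_workspace`, the `default` label, the tab-separated input format, and the sample amounts are all assumptions.

```bash
# Hypothetical helper: read "workspace_id<TAB>amount_in_cents" rows from stdin
# and print "workspace,total_usd" CSV rows, sorted by workspace.
cost_by_workspace() {
  awk -F '\t' '
    {
      # A null or empty ID is labeled as the default workspace.
      id = ($1 == "" || $1 == "null") ? "default" : $1
      total[id] += $2
    }
    END { for (id in total) printf "%s,%.2f\n", id, total[id] / 100 }' | sort
}

printf 'null\t500\nwrkspc_01JwQvzr7rXLA5AGx3HKfFUJ\t250\nnull\t100\n' | cost_by_workspace
# prints:
# default,6.00
# wrkspc_01JwQvzr7rXLA5AGx3HKfFUJ,2.50
```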

### How do I get per-user cost breakdowns for Claude Code?

Call the cost endpoint of the Usage and Cost Analytics API with `products[]=claude_code&group_by[]=actor`. For cost by API key, group by `api_key_id` instead. For details, see [How do I get per-user cost for Claude Code?](https://platform.claude.com/docs/en/manage-claude/usage-cost-analytics-api#how-do-i-get-per-user-cost-for-claude-code) on the Usage and Cost Analytics API page. The [Claude Code Analytics API](https://platform.claude.com/docs/en/manage-claude/claude-code-analytics-api) also provides per-user estimated costs and productivity metrics.

## See also

* [Usage and Cost Analytics API](https://platform.claude.com/docs/en/manage-claude/usage-cost-analytics-api) (beta) - Report usage and cost with more grouping and filtering dimensions
* [Migrate from the Usage and Cost API](https://platform.claude.com/docs/en/manage-claude/usage-cost-analytics-api#migrate-from-usage-cost-api) - Move an existing integration to the Usage and Cost Analytics API, which is in beta
* [Admin API](https://platform.claude.com/docs/en/manage-claude/admin-api)
* [Admin API reference](https://platform.claude.com/docs/en/api/beta/organization)
* [Analytics APIs](https://platform.claude.com/docs/en/manage-claude/analytics-api) - Which analytics API and key type your organization needs
* [Pricing](https://platform.claude.com/docs/en/about-claude/pricing)
* [Prompt caching](https://platform.claude.com/docs/en/build-with-claude/prompt-caching) - Optimize costs with caching
* [Batch processing](https://platform.claude.com/docs/en/build-with-claude/batch-processing) - 50 percent discount on batch requests
* [Rate limits](https://platform.claude.com/docs/en/api/rate-limits) - Understand usage tiers
* [Rate Limits API](https://platform.claude.com/docs/en/manage-claude/rate-limits-api) - Read your configured rate limits and set workspace rate limits
* [Data residency](https://platform.claude.com/docs/en/manage-claude/data-residency) - Control inference geography
