---
title: Classify Claude Enterprise usage and cost with project tags
url: https://platform.claude.com/docs/en/manage-claude/project-tags
description: Track spend by cost center or any other category. Tag claude.ai projects through the Admin API, and reports group your Claude Enterprise usage and cost by project tag.
featureMetadata:
  status: beta
  betaHeader: ce-project-tags-2026-10-09
---

Suppose your finance team asks which cost center each project’s spend belongs to. A project tag is a label that your organization puts on a claude.ai project, such as `cost_code` set to `CC-4410`. Project tags let you classify Claude Enterprise usage and cost by the codes that your organization already uses. The Admin API lets your own systems set them.

## When to use project tags

Use project tags when you:

* Need to charge Claude spend back to a cost center, a client-matter number, or another code
* Want one total for a group of projects
* Keep your codes in another system and want claude.ai to match it
* Have too many projects to tag by hand in claude.ai

Use something else when you:

* Want to set a spend limit on each member: [Spend Limits API](https://platform.claude.com/docs/en/manage-claude/spend-limits-api)
* Want to change Claude’s settings in Slack, which aren’t related to project tags: [Claude Tag API](https://platform.claude.com/docs/en/manage-claude/claude-tag-api)

Project tags are for Claude Enterprise organizations. In a Claude Console organization, break down cost by workspace with the [Usage and Cost Analytics API](https://platform.claude.com/docs/en/manage-claude/usage-cost-analytics-api).

## How project tags work

A project tag has two parts:

* **Tag key:** The category that you report on, such as `cost_code`. In claude.ai, a tag key is called a tag.
* **Value:** The code itself, such as `CC-4410`. A tag key accepts either any valid value or only the values on its own list.

A project can have several project tags, with one value for each tag key.

<Frame>
  ![An owner creates tag keys, your system sets each project's values, and a report adds up usage and cost by value](https://platform.claude.com/docs/images/project-tags-how-they-work.svg)

  The diagram runs from left to right in three columns. In the first column, an organization owner creates the tag keys cost\_code and team in claude.ai. An arrow leads down to your system, which sets each project's values through the Admin API. Arrows lead from your system to three projects in the second column. Market analysis has cost\_code CC-4410 and team research. Contract review has cost\_code CC-4410 and team legal. Hiring plans has cost\_code CC-2075 and team people. The third column is a report grouped by cost\_code. Arrows from Market analysis and Contract review lead to one total, CC-4410. An arrow from Hiring plans leads to a second total, CC-2075.
</Frame>

Usage in a project counts toward the value that the project had when the usage occurred. For the tasks that the Admin API can’t do, see [What stays in claude.ai](https://platform.claude.com/docs/en/manage-claude/project-tags/rules-and-limits#what-stays-in-claude-ai).
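
The following minimal sketch models that rule locally: each usage record counts toward the value in effect at its timestamp. It isn’t how Anthropic computes reports. The function names, data shapes, dates, and amounts are hypothetical, and so is the choice that a value applies from the exact moment it’s set.

```python
from bisect import bisect_right
from collections import defaultdict


def value_at(history, when):
    """Return the value in effect at `when`, or None if the project was untagged."""
    # `history` holds (timestamp, value) pairs sorted by timestamp.
    # Assumption: a value applies from the moment it is set, inclusive.
    index = bisect_right([changed_at for changed_at, _ in history], when)
    return history[index - 1][1] if index else None


def totals_by_value(histories, usage):
    """Add up each usage record under the value its project had at the time."""
    totals = defaultdict(int)
    for project, when, cents in usage:
        totals[value_at(histories.get(project, []), when)] += cents
    return dict(totals)


# Hypothetical cost_code history and usage. ISO dates sort correctly as strings.
histories = {
    "Market analysis": [("2026-12-01", "CC-4410"), ("2026-12-10", "CC-2075")],
    "Contract review": [("2026-12-05", "CC-4410")],
}
usage = [
    ("Market analysis", "2026-12-03", 500),
    ("Market analysis", "2026-12-12", 300),  # after the value changed
    ("Contract review", "2026-12-02", 200),  # before the tag was set
    ("Contract review", "2026-12-06", 100),
]

print(totals_by_value(histories, usage))
# {'CC-4410': 600, 'CC-2075': 300, None: 200}
```

Changing a value doesn’t move earlier usage, so Market analysis contributes to both codes.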

## Before you begin

You need the following:

* **Access to project tags:** See [Project tags availability](https://platform.claude.com/docs/en/manage-claude/project-tags#availability).

* **A tag key:** An organization owner creates it on the [tags page](https://claude.ai/admin-settings/tags) under **Organization settings** in claude.ai.

* **An Enterprise Admin API key:** Your primary owner creates it in claude.ai in the organization that holds the projects. See [Create a key for a Claude Enterprise organization](https://platform.claude.com/docs/en/manage-claude/admin-api-keys#create-a-key-for-a-claude-enterprise-organization). You can’t add a scope to an Admin API key later, so ask up front for every scope that you need:

  * `read:project_tags` for `GET` requests and `write:project_tags` for `POST` requests
  * `read:analytics` if you plan to get project IDs from the Analytics API (see [Sources of project IDs](https://platform.claude.com/docs/en/manage-claude/project-tags/project-ids#sources-of-project-ids))

* **The `ce-project-tags-2026-10-09` beta:** Send it in the [beta header](https://platform.claude.com/docs/en/api/beta-headers) of every request to these endpoints. The SDK and the `ant` CLI send it for you.

* **The latest SDK or `ant` CLI, if you use one:** See [Client SDKs](https://platform.claude.com/docs/en/cli-sdks-libraries/overview#client-sdks) or [CLI installation](https://platform.claude.com/docs/en/cli-sdks-libraries/cli/quickstart#installation).

The samples read the Admin API key from the `ANTHROPIC_API_KEY` environment variable.
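
If you call the endpoints without an SDK, each request needs the key, the version header, and the beta header. This minimal sketch builds such a request with the Python standard library. The URL and header values come from the cURL samples on this page, and `build_request` is a hypothetical helper name.

```python
import json
import os
import urllib.request

BASE_URL = "https://api.anthropic.com/v1/organizations/apps"


def build_request(path, body=None):
    """Hypothetical helper: build (but don't send) a project tags request."""
    headers = {
        "x-api-key": os.environ["ANTHROPIC_API_KEY"],
        "anthropic-version": "2026-10-21",
        "anthropic-beta": "ce-project-tags-2026-10-09",
    }
    data = None
    if body is not None:
        headers["content-type"] = "application/json"
        data = json.dumps(body).encode("utf-8")
    # urllib uses GET when `data` is None and POST otherwise.
    return urllib.request.Request(BASE_URL + path, data=data, headers=headers)
```

To send a request, pass the result to `urllib.request.urlopen`. A call with no body needs `read:project_tags`, and a call with a body needs `write:project_tags`.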

## Tag a project

Look up the tag key, add your value if the tag key needs it, find the project’s ID, and then set the tag. Reports then count the project’s usage under that value.

### List your tag keys

This request lists your organization’s active tag keys, newest first:

<CodeGroup>
  ```bash cURL
  curl "https://api.anthropic.com/v1/organizations/apps/project_tag_keys" \
    -H "x-api-key: $ANTHROPIC_API_KEY" \
    -H "anthropic-version: 2026-10-21" \
    -H "anthropic-beta: ce-project-tags-2026-10-09"
  ```

  ```bash CLI
  ant beta:organization:apps:project-tag-keys list
  ```

  ```python Python
  import anthropic

  client = anthropic.Anthropic()

  for tag_key in client.beta.organization.apps.project_tag_keys.list():
      print(f"{tag_key.key}: {tag_key.id}")
  ```

  ```typescript TypeScript
  import Anthropic from "@anthropic-ai/sdk";

  const client = new Anthropic();

  for await (const tagKey of client.beta.organization.apps.projectTagKeys.list()) {
    console.log(`${tagKey.key}: ${tagKey.id}`);
  }
  ```

  ```csharp C#
  using Anthropic;

  AnthropicClient client = new();

  var page = await client.Beta.Organization.Apps.ProjectTagKeys.List();

  await foreach (var tagKey in page.Paginate())
  {
      Console.WriteLine($"{tagKey.Key}: {tagKey.ID}");
  }
  ```

  ```go Go
  package main

  import (
  	"context"
  	"fmt"
  	"log"

  	"github.com/anthropics/anthropic-sdk-go/v2"
  )

  func main() {
  	client := anthropic.NewClient()

  	tagKeys := client.Beta.Organization.Apps.ProjectTagKeys.ListAutoPaging(
  		context.Background(),
  		anthropic.BetaOrganizationAppProjectTagKeyListParams{},
  	)

  	for tagKeys.Next() {
  		tagKey := tagKeys.Current()
  		fmt.Printf("%s: %s\n", tagKey.Key, tagKey.ID)
  	}
  	if err := tagKeys.Err(); err != nil {
  		log.Fatal(err)
  	}
  }
  ```

  ```java Java
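  import com.anthropic.client.AnthropicClient;
  import com.anthropic.client.okhttp.AnthropicOkHttpClient;

  void main() {
      AnthropicClient client = AnthropicOkHttpClient.fromEnv();

      var tagKeys = client.beta().organization().apps().projectTagKeys().list();

      for (var tagKey : tagKeys.autoPager()) {
          IO.println(tagKey.key() + ": " + tagKey.id());
      }
  }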
  ```

  ```php PHP
  use Anthropic\Client;

  $client = new Client();

  $tagKeys = $client->beta->organization->apps->projectTagKeys->list();

  foreach ($tagKeys->pagingEachItem() as $tagKey) {
      echo "{$tagKey->key}: {$tagKey->id}\n";
  }
  ```

  ```ruby Ruby
  require "anthropic"

  client = Anthropic::Client.new

  tag_keys = client.beta.organization.apps.project_tag_keys.list

  tag_keys.auto_paging_each do |tag_key|
    puts "#{tag_key.key}: #{tag_key.id}"
  end
  ```

  ```rust Rust
  // cargo add anthropic --features admin
  let client = Client::from_env()?;

  let params = ProjectTagKeyListParams::new();
  let mut tag_keys = client
      .beta()
      .organization()
      .apps()
      .project_tag_keys()
      .list(params)
      .auto_pager();

  while let Some(tag_key) = tag_keys.try_next().await? {
      println!("{}: {}", tag_key.key, tag_key.id);
  }
  ```
</CodeGroup>

The response has one object for each tag key:

```json
{
  "data": [
    {
      "type": "project_tag_key",
      "id": "tkey_011CBw5RtN2mKq8sHbYx3LdZ",
      "key": "team",
      "allow_any_value": true,
      "created_at": "2026-11-12T16:40:09Z",
      "archived_at": null
    },
    {
      "type": "project_tag_key",
      "id": "tkey_011CApj74oBi3YEPAowfXi4W",
      "key": "cost_code",
      "allow_any_value": false,
      "created_at": "2026-11-06T18:02:00Z",
      "archived_at": null
    }
  ],
  "next_page": null
}
```

You use three of these fields in the tasks that follow:

* **`key`:** The name that you send when you set or remove a project’s tags.
* **`id`:** The ID that you send when you add a value to the tag key’s list.
* **`allow_any_value`:** The values that a project can take. `false` allows only those on the tag key’s list (**Predefined values only** in claude.ai). `true` allows any valid value except [archived values](https://platform.claude.com/docs/en/manage-claude/project-tags/rules-and-limits#if-a-tag-key-or-a-value-is-archived) (**Any value** in claude.ai).

A response holds up to 20 tag keys unless you ask for more. See [List Project Tag Keys](https://platform.claude.com/docs/en/api/beta/organization/apps/project_tag_keys/list).
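
One way to use the three fields together is to look up a tag key by `key`, and then use `allow_any_value` to decide whether you need its `id` to add a value first. This minimal sketch works on a parsed response like the sample. The function names are hypothetical, and it assumes the tag key is on the page that you pass in.

```python
def find_tag_key(response, name):
    """Return the tag key object whose `key` matches `name`."""
    # Assumption: `response` is a single page of results.
    for tag_key in response["data"]:
        if tag_key["key"] == name:
            return tag_key
    raise KeyError(f"no active tag key named {name!r} on this page")


def list_id_for(response, name):
    """Return the ID for adding values, or None if the key has no required list."""
    tag_key = find_tag_key(response, name)
    return None if tag_key["allow_any_value"] else tag_key["id"]


# The sample response, trimmed to the three fields used here.
response = {
    "data": [
        {"id": "tkey_011CBw5RtN2mKq8sHbYx3LdZ", "key": "team", "allow_any_value": True},
        {"id": "tkey_011CApj74oBi3YEPAowfXi4W", "key": "cost_code", "allow_any_value": False},
    ]
}

print(list_id_for(response, "cost_code"))  # tkey_011CApj74oBi3YEPAowfXi4W
print(list_id_for(response, "team"))  # None
```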

### Add a value to a tag key’s list

<Warning>
  Everyone in your organization can see tag key names and values, so keep sensitive information out of them.
</Warning>

Add a value when a tag key takes only the values on its list and yours isn’t there yet. Send it with the tag key’s ID:

<CodeGroup>
  ```bash cURL
  curl -X POST "https://api.anthropic.com/v1/organizations/apps/project_tag_keys/tkey_011CApj74oBi3YEPAowfXi4W/values" \
    -H "content-type: application/json" \
    -H "x-api-key: $ANTHROPIC_API_KEY" \
    -H "anthropic-version: 2026-10-21" \
    -H "anthropic-beta: ce-project-tags-2026-10-09" \
    -d '{"value": "CC-4410"}'
  ```

  ```bash CLI
  ant beta:organization:apps:project-tag-keys:values create \
    --project-tag-key-id tkey_011CApj74oBi3YEPAowfXi4W \
    --value CC-4410
  ```

  ```python Python
  import anthropic

  client = anthropic.Anthropic()

  tag_value = client.beta.organization.apps.project_tag_keys.values.create(
      "tkey_011CApj74oBi3YEPAowfXi4W",
      value="CC-4410",
  )

  print(tag_value.value)
  ```

  ```typescript TypeScript
  import Anthropic from "@anthropic-ai/sdk";

  const client = new Anthropic();

  const tagValue = await client.beta.organization.apps.projectTagKeys.values.create(
    "tkey_011CApj74oBi3YEPAowfXi4W",
    { value: "CC-4410" }
  );

  console.log(tagValue.value);
  ```

  ```csharp C#
  using Anthropic;

  AnthropicClient client = new();

  var tagValue = await client.Beta.Organization.Apps.ProjectTagKeys.Values.Create(
      "tkey_011CApj74oBi3YEPAowfXi4W",
      new() { Value = "CC-4410" }
  );

  Console.WriteLine(tagValue.Value);
  ```

  ```go Go
  package main

  import (
  	"context"
  	"fmt"
  	"log"

  	"github.com/anthropics/anthropic-sdk-go/v2"
  )

  func main() {
  	client := anthropic.NewClient()

  	tagValue, err := client.Beta.Organization.Apps.ProjectTagKeys.Values.New(
  		context.Background(),
  		"tkey_011CApj74oBi3YEPAowfXi4W",
  		anthropic.BetaOrganizationAppProjectTagKeyValueNewParams{
  			Value: "CC-4410",
  		},
  	)
  	if err != nil {
  		log.Fatal(err)
  	}

  	fmt.Println(tagValue.Value)
  }
  ```

  ```java Java
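  import com.anthropic.client.AnthropicClient;
  import com.anthropic.client.okhttp.AnthropicOkHttpClient;
  import com.anthropic.models.beta.organization.apps.projecttagkeys.values.ValueCreateParams;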

  void main() {
      AnthropicClient client = AnthropicOkHttpClient.fromEnv();

      var params = ValueCreateParams.builder()
          .projectTagKeyId("tkey_011CApj74oBi3YEPAowfXi4W")
          .value("CC-4410")
          .build();
      var tagValue = client.beta().organization().apps().projectTagKeys().values().create(params);

      IO.println(tagValue.value());
  }
  ```

  ```php PHP
  use Anthropic\Client;

  $client = new Client();

  $tagValue = $client->beta->organization->apps->projectTagKeys->values->create(
      projectTagKeyID: 'tkey_011CApj74oBi3YEPAowfXi4W',
      value: 'CC-4410',
  );

  echo "{$tagValue->value}\n";
  ```

  ```ruby Ruby
  require "anthropic"

  client = Anthropic::Client.new

  tag_value = client.beta.organization.apps.project_tag_keys.values.create(
    "tkey_011CApj74oBi3YEPAowfXi4W",
    value: "CC-4410"
  )

  puts tag_value.value
  ```

  ```rust Rust
  let client = Client::from_env()?;

  let params = ValueCreateParams::builder()
      .project_tag_key_id("tkey_011CApj74oBi3YEPAowfXi4W")
      .value("CC-4410")
      .build();
  let tag_value = client
      .beta()
      .organization()
      .apps()
      .project_tag_keys()
      .values()
      .create(params)
      .await?;

  println!("{}", tag_value.value);
  ```
</CodeGroup>

The response is the value as it stands on the list:

```json
{
  "type": "project_tag_value",
  "project_tag_key_id": "tkey_011CApj74oBi3YEPAowfXi4W",
  "value": "CC-4410",
  "created_at": "2026-12-01T17:15:42Z",
  "archived_at": null
}
```

The request is safe to repeat. A value that’s already on the list comes back unchanged. If `archived_at` holds a timestamp, [the value is archived](https://platform.claude.com/docs/en/manage-claude/project-tags/rules-and-limits#if-a-tag-key-or-a-value-is-archived).

Each request adds one value. To add many values at once, an owner can import a CSV file from the [tags page](https://claude.ai/admin-settings/tags) in claude.ai.
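
To keep the list in step with another system through the API, you could send one request per value and collect any values that come back archived. In this minimal sketch, `create_value` is a hypothetical stand-in for the request, and the in-memory fake, the value `CC-1000`, and its timestamp are made up for illustration.

```python
def add_values(create_value, tag_key_id, values):
    """Add each distinct value once and return the ones that are archived."""
    archived = []
    # dict.fromkeys drops duplicates and keeps the original order.
    for value in dict.fromkeys(values):
        result = create_value(tag_key_id, value)
        if result["archived_at"] is not None:
            archived.append(value)
    return archived


# Hypothetical fake of one tag key's list: value -> archived_at.
stored = {"CC-1000": "2026-11-20T00:00:00Z"}


def fake_create_value(tag_key_id, value):
    # A value that is already on the list comes back unchanged.
    archived_at = stored.setdefault(value, None)
    return {"project_tag_key_id": tag_key_id, "value": value, "archived_at": archived_at}


codes = ["CC-4410", "CC-2075", "CC-4410", "CC-1000"]
print(add_values(fake_create_value, "tkey_011CApj74oBi3YEPAowfXi4W", codes))
# ['CC-1000']
```

Because each request is safe to repeat, you can rerun the loop from the start after a failure.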

### Find a project’s ID

The project tag endpoints don’t list projects. Where you find an ID depends on the kind of project:

* **A project in the [new projects experience](https://code.claude.com/docs/en/claude-projects):** The project is one ongoing conversation in which Claude coordinates related work. Its ID starts with `chan_`. Anyone who can open the project can copy the ID from its claude.ai URL after `/project/` and before any question mark. Send it where the samples show a `claude_proj_` ID.
* **A classic project:** The project bundles chats. Its ID starts with `claude_proj_` and isn’t the ID in the project’s claude.ai URL. Get it from a CSV export in claude.ai, the Analytics API, or the Compliance API.

To see what each source requires and which projects it lists, or to get many IDs at once, see [Sources of project IDs](https://platform.claude.com/docs/en/manage-claude/project-tags/project-ids#sources-of-project-ids).
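
If people send you project URLs, a small check can pull out a `chan_` ID and reject a classic project’s URL, whose ID doesn’t work with these endpoints. This is a minimal sketch: the function name and the example URL are hypothetical.

```python
from urllib.parse import urlsplit


def project_id_from_url(url):
    """Return the chan_ ID in a project URL, or raise ValueError."""
    # urlsplit separates the path from everything after the question mark.
    path = urlsplit(url).path
    # The ID comes after /project/ and before any question mark.
    _, found, candidate = path.partition("/project/")
    if found and candidate.startswith("chan_"):
        return candidate
    raise ValueError("no chan_ ID in the URL; look up a claude_proj_ ID instead")


# Hypothetical URL for a project in the new projects experience.
print(project_id_from_url("https://claude.ai/project/chan_example123?view=1"))
# chan_example123
```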

### Set a project’s tags

A project tag counts in reports only from the time that you set it. Tag a project before work starts in it.

Send the tag key name and the value of each tag that you want to set or change:

<CodeGroup>
  ```bash cURL
  curl -X POST "https://api.anthropic.com/v1/organizations/apps/projects/claude_proj_01KGp4eZNug9ri4kE35RSppq/tags" \
    -H "content-type: application/json" \
    -H "x-api-key: $ANTHROPIC_API_KEY" \
    -H "anthropic-version: 2026-10-21" \
    -H "anthropic-beta: ce-project-tags-2026-10-09" \
    -d '{"tags": {"cost_code": "CC-4410", "team": "research"}}'
  ```

  ```bash CLI
  ant beta:organization:apps:projects:tags update \
    --claude-project-id claude_proj_01KGp4eZNug9ri4kE35RSppq \
    --tags '{cost_code: CC-4410, team: research}'
  ```

  ```python Python
  import anthropic

  client = anthropic.Anthropic()

  project_tags = client.beta.organization.apps.projects.tags.update(
      "claude_proj_01KGp4eZNug9ri4kE35RSppq",
      tags={"cost_code": "CC-4410", "team": "research"},
  )

  for key, value in project_tags.tags.items():
      print(f"{key}: {value}")
  ```

  ```typescript TypeScript
  import Anthropic from "@anthropic-ai/sdk";

  const client = new Anthropic();

  const projectTags = await client.beta.organization.apps.projects.tags.update(
    "claude_proj_01KGp4eZNug9ri4kE35RSppq",
    { tags: { cost_code: "CC-4410", team: "research" } }
  );

  for (const [key, value] of Object.entries(projectTags.tags)) {
    console.log(`${key}: ${value}`);
  }
  ```

  ```csharp C#
  using Anthropic;

  AnthropicClient client = new();

  var projectTags = await client.Beta.Organization.Apps.Projects.Tags.Update(
      "claude_proj_01KGp4eZNug9ri4kE35RSppq",
      new()
      {
          Tags = new Dictionary<string, string?>
          {
              ["cost_code"] = "CC-4410",
              ["team"] = "research",
          },
      }
  );

  foreach (var (key, value) in projectTags.Tags)
  {
      Console.WriteLine($"{key}: {value}");
  }
  ```

  ```go Go
  package main

  import (
  	"context"
  	"fmt"
  	"log"

  	"github.com/anthropics/anthropic-sdk-go/v2"
  )

  func main() {
  	client := anthropic.NewClient()

  	projectTags, err := client.Beta.Organization.Apps.Projects.Tags.Update(
  		context.Background(),
  		"claude_proj_01KGp4eZNug9ri4kE35RSppq",
  		anthropic.BetaOrganizationAppProjectTagUpdateParams{
  			Tags: map[string]string{
  				"cost_code": "CC-4410",
  				"team":      "research",
  			},
  		},
  	)
  	if err != nil {
  		log.Fatal(err)
  	}

  	for key, value := range projectTags.Tags {
  		fmt.Printf("%s: %s\n", key, value)
  	}
  }
  ```

  ```java Java
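  import com.anthropic.client.AnthropicClient;
  import com.anthropic.client.okhttp.AnthropicOkHttpClient;
  import com.anthropic.core.JsonValue;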
  import com.anthropic.models.beta.organization.apps.projects.tags.TagUpdateParams;

  void main() {
      AnthropicClient client = AnthropicOkHttpClient.fromEnv();

      var params = TagUpdateParams.builder()
          .claudeProjectId("claude_proj_01KGp4eZNug9ri4kE35RSppq")
          .tags(TagUpdateParams.Tags.builder()
              .putAdditionalProperty("cost_code", JsonValue.from("CC-4410"))
              .putAdditionalProperty("team", JsonValue.from("research"))
              .build())
          .build();
      var projectTags = client.beta().organization().apps().projects().tags().update(params);

      projectTags.tags()._additionalProperties().forEach((key, value) ->
          IO.println(key + ": " + value.asStringOrThrow())
      );
  }
  ```

  ```php PHP
  use Anthropic\Client;

  $client = new Client();

  $projectTags = $client->beta->organization->apps->projects->tags->update(
      claudeProjectID: 'claude_proj_01KGp4eZNug9ri4kE35RSppq',
      tags: ['cost_code' => 'CC-4410', 'team' => 'research'],
  );

  foreach ($projectTags->tags as $key => $value) {
      echo "{$key}: {$value}\n";
  }
  ```

  ```ruby Ruby
  require "anthropic"

  client = Anthropic::Client.new

  project_tags = client.beta.organization.apps.projects.tags.update(
    "claude_proj_01KGp4eZNug9ri4kE35RSppq",
    tags: { cost_code: "CC-4410", team: "research" }
  )

  project_tags.tags.each do |key, value|
    puts "#{key}: #{value}"
  end
  ```

  ```rust Rust
  let client = Client::from_env()?;

  let params = TagUpdateParams::builder()
      .claude_project_id("claude_proj_01KGp4eZNug9ri4kE35RSppq")
      .tags([("cost_code", "CC-4410"), ("team", "research")])
      .build();
  let project_tags = client
      .beta()
      .organization()
      .apps()
      .projects()
      .tags()
      .update(params)
      .await?;

  for (key, value) in project_tags.tags {
      println!("{key}: {value}");
  }
  ```
</CodeGroup>

The response has all of the project’s tags after the change:

```json
{
  "type": "project_tags",
  "claude_project_id": "claude_proj_01KGp4eZNug9ri4kE35RSppq",
  "tags": {
    "cost_code": "CC-4410",
    "team": "research"
  }
}
```

The request changes only the tags that it names. If the API refuses any one of the tags, it changes nothing.
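
Those two rules amount to an all-or-nothing merge. This minimal sketch models them locally so that you can predict the result of a request. It isn’t the API’s implementation: `apply_update` and `allowed` are hypothetical, and the only refusal that it models is a value missing from a tag key’s list.

```python
def apply_update(current, changes, allowed):
    """Return the tags after an update, or raise without changing anything."""
    # Assumption: `allowed` maps each list-only tag key to its values.
    # A tag key that is absent from `allowed` accepts any value here.
    refused = [
        key for key, value in changes.items()
        if key in allowed and value not in allowed[key]
    ]
    if refused:
        raise ValueError(f"refused tags: {refused}")
    # Named tags are set or replaced, and all other tags carry over.
    return {**current, **changes}


allowed = {"cost_code": {"CC-4410", "CC-2075"}}
current = {"cost_code": "CC-4410", "team": "research"}

print(apply_update(current, {"team": "legal"}, allowed))
# {'cost_code': 'CC-4410', 'team': 'legal'}
```

In this model, a request that pairs a valid `team` with an unlisted `cost_code` leaves both tags as they were.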

## Read a project’s tags

To check a change or to see what a project has before you change it, read its tags:

<CodeGroup>
  ```bash cURL
  curl "https://api.anthropic.com/v1/organizations/apps/projects/claude_proj_01KGp4eZNug9ri4kE35RSppq/tags" \
    -H "x-api-key: $ANTHROPIC_API_KEY" \
    -H "anthropic-version: 2026-10-21" \
    -H "anthropic-beta: ce-project-tags-2026-10-09"
  ```

  ```bash CLI
  ant beta:organization:apps:projects:tags retrieve \
    --claude-project-id claude_proj_01KGp4eZNug9ri4kE35RSppq
  ```

  ```python Python
  import anthropic

  client = anthropic.Anthropic()

  project_tags = client.beta.organization.apps.projects.tags.retrieve(
      "claude_proj_01KGp4eZNug9ri4kE35RSppq"
  )

  for key, value in project_tags.tags.items():
      print(f"{key}: {value}")
  ```

  ```typescript TypeScript
  import Anthropic from "@anthropic-ai/sdk";

  const client = new Anthropic();

  const projectTags = await client.beta.organization.apps.projects.tags.retrieve(
    "claude_proj_01KGp4eZNug9ri4kE35RSppq"
  );

  for (const [key, value] of Object.entries(projectTags.tags)) {
    console.log(`${key}: ${value}`);
  }
  ```

  ```csharp C#
  using Anthropic;

  AnthropicClient client = new();

  var projectTags = await client.Beta.Organization.Apps.Projects.Tags.Retrieve(
      "claude_proj_01KGp4eZNug9ri4kE35RSppq"
  );

  foreach (var (key, value) in projectTags.Tags)
  {
      Console.WriteLine($"{key}: {value}");
  }
  ```

  ```go Go
  package main

  import (
  	"context"
  	"fmt"
  	"log"

  	"github.com/anthropics/anthropic-sdk-go/v2"
  )

  func main() {
  	client := anthropic.NewClient()

  	projectTags, err := client.Beta.Organization.Apps.Projects.Tags.Get(
  		context.Background(),
  		"claude_proj_01KGp4eZNug9ri4kE35RSppq",
  		anthropic.BetaOrganizationAppProjectTagGetParams{},
  	)
  	if err != nil {
  		log.Fatal(err)
  	}

  	for key, value := range projectTags.Tags {
  		fmt.Printf("%s: %s\n", key, value)
  	}
  }
  ```

  ```java Java
  import com.anthropic.client.AnthropicClient;
  import com.anthropic.client.okhttp.AnthropicOkHttpClient;

  void main() {
      AnthropicClient client = AnthropicOkHttpClient.fromEnv();

      var projectTags = client.beta().organization().apps().projects().tags()
          .retrieve("claude_proj_01KGp4eZNug9ri4kE35RSppq");

      projectTags.tags()._additionalProperties().forEach((key, value) ->
          IO.println(key + ": " + value.asStringOrThrow())
      );
  }
  ```

  ```php PHP
  use Anthropic\Client;

  $client = new Client();

  $projectTags = $client->beta->organization->apps->projects->tags->retrieve(
      claudeProjectID: 'claude_proj_01KGp4eZNug9ri4kE35RSppq',
  );

  foreach ($projectTags->tags as $key => $value) {
      echo "{$key}: {$value}\n";
  }
  ```

  ```ruby Ruby
  require "anthropic"

  client = Anthropic::Client.new

  project_tags = client.beta.organization.apps.projects.tags.retrieve(
    "claude_proj_01KGp4eZNug9ri4kE35RSppq"
  )

  project_tags.tags.each do |key, value|
    puts "#{key}: #{value}"
  end
  ```

  ```rust Rust
  let client = Client::from_env()?;

  let project_tags = client
      .beta()
      .organization()
      .apps()
      .projects()
      .tags()
      .retrieve("claude_proj_01KGp4eZNug9ri4kE35RSppq")
      .await?;

  for (key, value) in project_tags.tags {
      println!("{key}: {value}");
  }
  ```
</CodeGroup>

The response has the same form as the response to a request that sets tags. For a project with no tags, `tags` is `{}`.
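
If your codes live in another system, you could compare the `tags` that you read with the values that you want and send only the difference. This is a minimal sketch. `tags_to_change` is a hypothetical name, and it assumes that tag keys missing from your system should stay as they are.

```python
def tags_to_change(current, desired):
    """Return only the tags whose value is missing or different on the project."""
    # Assumption: tag keys that aren't in `desired` are left alone.
    return {key: value for key, value in desired.items() if current.get(key) != value}


current = {"cost_code": "CC-4410", "team": "research"}  # `tags` from the response
desired = {"cost_code": "CC-2075", "team": "research"}  # values from your system

print(tags_to_change(current, desired))
# {'cost_code': 'CC-2075'}
```

An empty result means that the project already matches, so you can skip the `POST` request.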

## Remove a tag from a project

<Warning>
  Usage that occurs while a project has no value for a tag key stays untagged in reports, even after you set the tag again.
</Warning>

If the tag key or the value is archived, [you can’t set the tag again](https://platform.claude.com/docs/en/manage-claude/project-tags/rules-and-limits#if-a-tag-key-or-a-value-is-archived).

To remove a tag, send its tag key with the value `null`:

<CodeGroup>
  ```bash cURL
  curl -X POST "https://api.anthropic.com/v1/organizations/apps/projects/claude_proj_01KGp4eZNug9ri4kE35RSppq/tags" \
    -H "content-type: application/json" \
    -H "x-api-key: $ANTHROPIC_API_KEY" \
    -H "anthropic-version: 2026-10-21" \
    -H "anthropic-beta: ce-project-tags-2026-10-09" \
    -d '{"tags": {"team": null}}'
  ```

  ```bash CLI
  ant beta:organization:apps:projects:tags update \
    --claude-project-id claude_proj_01KGp4eZNug9ri4kE35RSppq \
    --tags '{team: null}'
  ```

  ```python Python
  import anthropic

  client = anthropic.Anthropic()

  project_tags = client.beta.organization.apps.projects.tags.update(
      "claude_proj_01KGp4eZNug9ri4kE35RSppq",
      tags={"team": None},
  )

  for key, value in project_tags.tags.items():
      print(f"{key}: {value}")
  ```

  ```typescript TypeScript
  import Anthropic from "@anthropic-ai/sdk";

  const client = new Anthropic();

  const projectTags = await client.beta.organization.apps.projects.tags.update(
    "claude_proj_01KGp4eZNug9ri4kE35RSppq",
    { tags: { team: null } }
  );

  for (const [key, value] of Object.entries(projectTags.tags)) {
    console.log(`${key}: ${value}`);
  }
  ```

  ```csharp C#
  using Anthropic;

  AnthropicClient client = new();

  var projectTags = await client.Beta.Organization.Apps.Projects.Tags.Update(
      "claude_proj_01KGp4eZNug9ri4kE35RSppq",
      new() { Tags = new Dictionary<string, string?> { ["team"] = null } }
  );

  foreach (var (key, value) in projectTags.Tags)
  {
      Console.WriteLine($"{key}: {value}");
  }
  ```

  ```go Go
  package main

  import (
  	"context"
  	"fmt"
  	"log"

  	"github.com/anthropics/anthropic-sdk-go/v2"
  	"github.com/anthropics/anthropic-sdk-go/v2/packages/param"
  )

  func main() {
  	client := anthropic.NewClient()

  	// The Tags field can't hold a null, so this sends the whole request body as a map.
  	projectTags, err := client.Beta.Organization.Apps.Projects.Tags.Update(
  		context.Background(),
  		"claude_proj_01KGp4eZNug9ri4kE35RSppq",
  		param.Override[anthropic.BetaOrganizationAppProjectTagUpdateParams](map[string]any{
  			"tags": map[string]any{"team": nil},
  		}),
  	)
  	if err != nil {
  		log.Fatal(err)
  	}

  	for key, value := range projectTags.Tags {
  		fmt.Printf("%s: %s\n", key, value)
  	}
  }
  ```

  ```java Java
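  import com.anthropic.client.AnthropicClient;
  import com.anthropic.client.okhttp.AnthropicOkHttpClient;
  import com.anthropic.core.JsonValue;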
  import com.anthropic.models.beta.organization.apps.projects.tags.TagUpdateParams;

  void main() {
      AnthropicClient client = AnthropicOkHttpClient.fromEnv();

      var params = TagUpdateParams.builder()
          .claudeProjectId("claude_proj_01KGp4eZNug9ri4kE35RSppq")
          .tags(TagUpdateParams.Tags.builder()
              .putAdditionalProperty("team", JsonValue.from(null))
              .build())
          .build();
      var projectTags = client.beta().organization().apps().projects().tags().update(params);

      projectTags.tags()._additionalProperties().forEach((key, value) ->
          IO.println(key + ": " + value.asStringOrThrow())
      );
  }
  ```

  ```php PHP
  use Anthropic\Client;

  $client = new Client();

  $projectTags = $client->beta->organization->apps->projects->tags->update(
      claudeProjectID: 'claude_proj_01KGp4eZNug9ri4kE35RSppq',
      tags: ['team' => null],
  );

  foreach ($projectTags->tags as $key => $value) {
      echo "{$key}: {$value}\n";
  }
  ```

  ```ruby Ruby
  require "anthropic"

  client = Anthropic::Client.new

  project_tags = client.beta.organization.apps.projects.tags.update(
    "claude_proj_01KGp4eZNug9ri4kE35RSppq",
    tags: { team: nil }
  )

  project_tags.tags.each do |key, value|
    puts "#{key}: #{value}"
  end
  ```

  ```rust Rust
  let client = Client::from_env()?;

  let params = TagUpdateParams::builder()
      .claude_project_id("claude_proj_01KGp4eZNug9ri4kE35RSppq")
      .tags([("team", None)])
      .build();
  let project_tags = client
      .beta()
      .organization()
      .apps()
      .projects()
      .tags()
      .update(params)
      .await?;

  for (key, value) in project_tags.tags {
      println!("{key}: {value}");
  }
  ```
</CodeGroup>

The response holds the project’s remaining tags.
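
If you build the request body yourself, the `null` must reach the API, because a tag key that the body leaves out isn’t changed. This minimal sketch builds the body and the tags that you’d expect back. Both function names are hypothetical.

```python
import json


def removal_body(keys):
    """Return a JSON body that sets each named tag key to null."""
    # json.dumps writes Python's None as JSON null.
    return json.dumps({"tags": {key: None for key in keys}})


def expected_remaining(current, keys):
    """Return the tags that should be left after the removal."""
    return {key: value for key, value in current.items() if key not in keys}


current = {"cost_code": "CC-4410", "team": "research"}

print(removal_body(["team"]))  # {"tags": {"team": null}}
print(expected_remaining(current, ["team"]))  # {'cost_code': 'CC-4410'}
```

To switch a project to a different value, send the new value directly. Removing the tag first leaves a gap in which usage is untagged.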

## See usage and cost by project tag

To see the totals, open the [spend by project or tag](https://claude.ai/admin-settings/usage/projects) page under **Organization settings** in claude.ai and group by your tag key. To get usage and cost by project tag from your own systems, see [Report usage and cost by project and project tag](https://platform.claude.com/docs/en/manage-claude/usage-cost-analytics-api/projects-and-project-tags).

The spend page’s totals include tags on chats and sessions. To include them in your own reports, see [Include chat and session tags in a report](https://platform.claude.com/docs/en/manage-claude/usage-cost-analytics-api/projects-and-project-tags/chat-and-session-tags).

## Considerations

Before you build on project tags, plan for the following:

* **An Admin API key reaches projects that a person might not:** It reads and sets project tags on private projects too. See [What an Admin API key can change](https://platform.claude.com/docs/en/manage-claude/project-tags/rules-and-limits#what-an-admin-api-key-can-change).
* **Changes take time to appear:** A change can take some hours to reach reports. See [When reports show a project tag](https://platform.claude.com/docs/en/manage-claude/project-tags/rules-and-limits#when-reports-show-a-tag).
* **Some usage has no project:** A project’s tags count only for usage inside that project, and only in [some Claude products](https://support.claude.com/en/articles/18251257-track-spend-by-cost-code-with-project-tags).
* **An upgrade moves new work:** After a classic project is upgraded to the new projects experience, new work runs in the upgraded project, which has its own ID. See [Upgraded projects](https://platform.claude.com/docs/en/manage-claude/project-tags/project-ids#upgraded-projects).

## Availability

The Admin API for project tags is in beta for eligible Claude Enterprise organizations. Eligible organizations already have access, with no setting to turn on. To find out whether your organization is eligible, see [Track spend by cost code with project tags](https://support.claude.com/en/articles/18251257-track-spend-by-cost-code-with-project-tags) in the Claude Help Center.

### Which projects can have tags

The project tag endpoints work with [both kinds of project](https://platform.claude.com/docs/en/manage-claude/project-tags#find-a-projects-id): classic projects and projects in the new projects experience. You can read and set an archived project’s tags like any other project’s.

Requests for these projects, among others, return a `404` error:

* [Projects protected with trusted devices](https://platform.claude.com/docs/en/manage-claude/project-tags/project-ids#projects-protected-with-trusted-devices)
* Deleted projects and other organizations’ projects
* Projects that claude.ai creates for a feature of its own

To handle the error, see [A request for one project or tag key returns a `404` error](https://platform.claude.com/docs/en/manage-claude/project-tags/troubleshooting#one-request-returns-404).
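
When you tag many projects in one job, you might not want one `404` error to stop the rest. This minimal sketch records those projects for review and lets every other error through. `set_tags` is a hypothetical stand-in for the request, assumed to raise `urllib.error.HTTPError`, and the fake and its deleted project ID are made up.

```python
from urllib.error import HTTPError


def tag_projects(set_tags, assignments):
    """Tag each project and return the IDs that got a 404 error."""
    not_found = []
    for project_id, tags in assignments.items():
        try:
            set_tags(project_id, tags)
        except HTTPError as error:
            if error.code != 404:
                raise  # Other errors still stop the job.
            not_found.append(project_id)
    return not_found


def fake_set_tags(project_id, tags):
    # Hypothetical fake: one project behaves as if it were deleted.
    if project_id == "claude_proj_deleted_example":
        raise HTTPError("https://example.invalid", 404, "Not Found", None, None)


assignments = {
    "claude_proj_01KGp4eZNug9ri4kE35RSppq": {"cost_code": "CC-4410"},
    "claude_proj_deleted_example": {"cost_code": "CC-2075"},
}

print(tag_projects(fake_set_tags, assignments))
# ['claude_proj_deleted_example']
```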

## More on project tags

<CardGroup cols={2}>
  <Card title="Project IDs for project tags" icon="key" href="https://platform.claude.com/docs/en/manage-claude/project-tags/project-ids">
    Get project IDs in bulk, and handle protected and upgraded projects
  </Card>

  <Card title="Project tags troubleshooting" icon="wrench" href="https://platform.claude.com/docs/en/manage-claude/project-tags/troubleshooting">
    Match an error or an unexpected report to its fix
  </Card>

  <Card title="Project tag rules and limits" icon="list" href="https://platform.claude.com/docs/en/manage-claude/project-tags/rules-and-limits">
    Look up limits, value rules, archiving, and report timing
  </Card>

  <Card title="Enterprise Admin API key scopes" icon="lock" href="https://platform.claude.com/docs/en/manage-claude/enterprise-admin-api-key-scopes">
    See what each scope allows and who can select it
  </Card>
</CardGroup>