---
title: OpenTelemetry tracing for the Claude API
url: https://platform.claude.com/docs/en/manage-claude/opentelemetry
description: Trace your Messages API requests, tool uses, and Managed Agents sessions with OpenTelemetry spans from the Anthropic SDK and the Claude API.
featureMetadata:
  topic:
    title: OpenTelemetry
    url: https://platform.claude.com/docs/en/manage-claude/opentelemetry
  status: stable
  supportedModels:
    - claude-fable-5-2
    - claude-mythos-5-2
    - claude-fable-5-1
    - claude-mythos-5-1
    - claude-fable-5
    - claude-mythos-5
    - claude-mythos-preview
    - claude-opus-5-6
    - claude-opus-5-5
    - claude-opus-5
    - claude-sonnet-5-6
    - claude-sonnet-5-5
    - claude-sonnet-5
    - claude-haiku-5-5
    - claude-haiku-4-5-20251001
    - claude-opus-4-8
    - claude-opus-4-7
    - claude-opus-4-6
    - claude-sonnet-4-6
    - claude-opus-4-5-20251101
  supportedPlatforms:
    Claude API: stable
    Amazon Bedrock: stable
    Amazon Bedrock (bedrock-runtime): stable
    Claude Platform on AWS: stable
    Claude Models on Google Cloud (Anthropic managed): stable
    Claude Models on Google Cloud (Google managed): stable
    Microsoft Foundry: stable
---

<video aria-label="Trace agents with OpenTelemetry on the Claude Platform">
  <source src="https://media.platform.claude.com/docs/opentelemetry/tracing/overview-1080p.mp4" type="video/mp4" media="(min-width: 1280px)" />
  <source src="https://media.platform.claude.com/docs/opentelemetry/tracing/overview-720p.mp4" type="video/mp4" media="(min-width: 640px)" />
  <source src="https://media.platform.claude.com/docs/opentelemetry/tracing/overview-480p.mp4" type="video/mp4" />
</video>

The Claude API and the Anthropic SDK can trace your Messages API requests, tool uses, and Managed Agents sessions with [OpenTelemetry](https://opentelemetry.io/) (OTel). You can view these traces in the observability platform you already use. Use them to debug failed or slow requests, track token spend and latency, and build evals from real traffic. You can also see each request inside your application’s own traces, linked to the user or feature that sent it.

OpenTelemetry is a vendor-neutral standard that most observability platforms support. A *trace* is the full record of one request through your system. A *span* is one step in a trace, such as a model request or a tool use. The API and the SDK use attributes from the [GenAI semantic conventions](https://github.com/open-telemetry/semantic-conventions-genai), so platforms that support the conventions can recognize the spans without extra setup.

## Get started

You can set up SDK tracing, API tracing, or both. Set up both to see a request’s SDK and API spans in one trace, as in the [example traces](https://platform.claude.com/docs/en/manage-claude/opentelemetry#example-traces-and-how-to-read-them).

To have Claude Code set up this feature for you, give it this prompt:

```text
Set up OpenTelemetry tracing with the Claude API and Anthropic SDK
```

<CardGroup cols={3}>
  <Card title="Set up SDK tracing" icon="code-brackets" href="https://platform.claude.com/docs/en/manage-claude/opentelemetry/sdk" layout="horizontal">
    Install the SDK and register a tracer provider.
  </Card>

  <Card title="Set up API tracing" icon="cloud" href="https://platform.claude.com/docs/en/manage-claude/opentelemetry/api" layout="horizontal">
    Add a destination in the Claude Console or with the Admin API.
  </Card>

  <Card title="Span reference" icon="book" href="https://platform.claude.com/docs/en/api/opentelemetry/spans" layout="horizontal">
    Look up spans and their attributes.
  </Card>
</CardGroup>

| What you get | SDK tracing | API tracing | Both together |
| ----- | ----- | ----- | ----- |
| [Messages API](https://platform.claude.com/docs/en/api/messages/create) requests | ✅ | ✅ | ✅ |
| [Message Batches API](https://platform.claude.com/docs/en/build-with-claude/batch-processing#message-batches-api) requests | ✅ | ✅ | ✅ |
| [Sessions API](https://platform.claude.com/docs/en/managed-agents/sessions) requests | ✅ | ✅ | ✅ |
| Token usage (see [Counting tokens](https://platform.claude.com/docs/en/manage-claude/opentelemetry#count-tokens)) | ✅ | ✅ | ✅ |
| Each model run within a request | — | ✅ | ✅ |
| [Managed Agents](https://platform.claude.com/docs/en/managed-agents/overview) turns | — | ✅ | ✅ |
| [Server tools](https://platform.claude.com/docs/en/agents-and-tools/tool-use/server-tools), run by the API | — | ✅ | ✅ |
| [MCP connector](https://platform.claude.com/docs/en/agents-and-tools/mcp-connector) tools, run by the API | — | ✅ | ✅ |
| Client tools, run by the [tool runner](https://platform.claude.com/docs/en/agents-and-tools/tool-use/tool-runner) | ✅ | — | ✅ |
| Tools in a [self-hosted sandbox](https://platform.claude.com/docs/en/manage-claude/opentelemetry/sdk#trace-a-self-hosted-sandbox) | ✅ | — | ✅ |
| Other requests from the SDK, such as uploading files | ✅ | — | ✅ |
| Setup | [SDK setup in code](https://platform.claude.com/docs/en/manage-claude/opentelemetry/sdk) | [Console or Admin API](https://platform.claude.com/docs/en/manage-claude/opentelemetry/api) | Both |
| Required permission | None | [Admin](https://platform.claude.com/docs/en/manage-claude/opentelemetry/api#what-you-need) | [Admin](https://platform.claude.com/docs/en/manage-claude/opentelemetry/api#what-you-need) |
| Coverage | Clients using the SDK | Any client, including the [OpenAI SDK](https://platform.claude.com/docs/en/cli-sdks-libraries/libraries/openai-sdk) | Any client, including the [OpenAI SDK](https://platform.claude.com/docs/en/cli-sdks-libraries/libraries/openai-sdk) |
| Cloud platform support | See [Availability of SDK tracing](https://platform.claude.com/docs/en/manage-claude/opentelemetry/sdk#feature-availability) | Claude API<br />Claude Platform on AWS<br />Claude Models on Google Cloud (Anthropic managed) | Claude API<br />Claude Platform on AWS<br />Claude Models on Google Cloud (Anthropic managed) |

For Claude Code, the Agent SDK, or Cowork, see [Claude Code monitoring](https://code.claude.com/docs/en/monitoring-usage), [Agent SDK observability](https://code.claude.com/docs/en/agent-sdk/observability), or [Cowork activity monitoring](https://support.claude.com/en/articles/14477985-monitor-claude-cowork-activity-with-opentelemetry).

## Send traces to a partner platform

Send traces to any platform that accepts the OpenTelemetry Protocol (OTLP), including these partners:

<CardGroup cols={3}>
  <Card title="Amazon CloudWatch Omni" image="https://platform.claude.com/docs/images/partner-logos/aws.svg" imageDark="https://platform.claude.com/docs/images/partner-logos/aws-dark.svg" imageHeight={28} href="https://docs.aws.amazon.com/AmazonCloudWatch/latest/monitoring/CloudWatch-OTLP-ClaudePlatformTraces.html">
    Build, observe, evaluate, and optimize your agents.
  </Card>

  <Card title="Arize AI" image="https://platform.claude.com/docs/images/partner-logos/arize.svg" imageDark="https://platform.claude.com/docs/images/partner-logos/arize-dark.svg" imageOffsetLeft={2} href="https://arize.com/docs/ax/integrations/platforms/claude-managed-agents/claude-managed-agents-tracing">
    Unified observability and evaluation platform for AI.
  </Card>

  <Card title="Braintrust" image="https://platform.claude.com/docs/images/partner-logos/braintrust.svg" imageDark="https://platform.claude.com/docs/images/partner-logos/braintrust-dark.svg" imageHeight={25} imageOffsetLeft={1} href="https://www.braintrust.dev/docs/integrations/ai-providers/anthropic#export-opentelemetry-traces-from-the-claude-api">
    Active observability platform for agents.
  </Card>

  <Card title="Databricks" image="https://platform.claude.com/docs/images/partner-logos/databricks.svg" imageDark="https://platform.claude.com/docs/images/partner-logos/databricks-dark.svg" imageHeight={26} imageOffsetLeft={1} href="https://docs.databricks.com/aws/en/ai-gateway/trace-claude-requests">
    Unified AI control plane for observability and evaluation.
  </Card>

  <Card title="Datadog" image="https://platform.claude.com/docs/images/partner-logos/datadog.svg" imageDark="https://platform.claude.com/docs/images/partner-logos/datadog-dark.svg" imageHeight={28} imageOffsetLeft={2} href="https://docs.datadoghq.com/llm_observability/instrument/otel_instrumentation/?tab=python#using-claude-managed-agents">
    AI-powered observability and security.
  </Card>

  <Card title="Dynatrace" image="https://platform.claude.com/docs/images/partner-logos/dynatrace.svg" imageDark="https://platform.claude.com/docs/images/partner-logos/dynatrace-dark.svg" imageHeight={22} href="https://docs.dynatrace.com/docs/observe/dynatrace-for-ai-observability/integrations/claude-platform">
    Observability built for the age of AI.
  </Card>

  <Card title="Elastic" image="https://platform.claude.com/docs/images/partner-logos/elastic.svg" imageDark="https://platform.claude.com/docs/images/partner-logos/elastic-dark.svg" imageHeight={32} href="https://www.elastic.co/docs/reference/opentelemetry/motlp">
    Observability built on open source.
  </Card>

  <Card title="Grafana Cloud" image="https://platform.claude.com/docs/images/partner-logos/grafana.svg" imageDark="https://platform.claude.com/docs/images/partner-logos/grafana-dark.svg" imageHeight={34} imageOffsetLeft={2} href="https://grafana.com/docs/grafana-cloud/observe-and-act/agent-observability/guides/send-claude-platform-traces/">
    Fully managed open observability platform.
  </Card>

  <Card title="Honeycomb" image="https://platform.claude.com/docs/images/partner-logos/honeycomb.svg" imageDark="https://platform.claude.com/docs/images/partner-logos/honeycomb-dark.svg" imageHeight={36} imageOffsetLeft={4} href="https://docs.honeycomb.io/send-data/use-cases/claude-platform">
    Observability platform for the new shape of software.
  </Card>

  <Card title="Langfuse" image="https://platform.claude.com/docs/images/partner-logos/langfuse.svg" imageDark="https://platform.claude.com/docs/images/partner-logos/langfuse-dark.svg" imageHeight={26} imageOffsetLeft={1} href="https://langfuse.com/integrations/model-providers/claude-platform">
    Open-source agent observability and evaluation platform.
  </Card>

  <Card title="LangSmith" image="https://platform.claude.com/docs/images/partner-logos/langchain.svg" imageDark="https://platform.claude.com/docs/images/partner-logos/langchain-dark.svg" imageHeight={29} href="https://docs.langchain.com/langsmith/trace-anthropic">
    LangSmith agent engineering platform.
  </Card>

  <Card title="Mixpanel" image="https://platform.claude.com/docs/images/partner-logos/mixpanel.svg" imageDark="https://platform.claude.com/docs/images/partner-logos/mixpanel-dark.svg" imageHeight={28} href="https://docs.mixpanel.com/docs/agent-intelligence/integrations/claude">
    Send Claude OTel traces to Mixpanel, tied to your users.
  </Card>

  <Card title="New Relic" image="https://platform.claude.com/docs/images/partner-logos/new-relic.svg" imageHeight={27} imageOffsetLeft={1} href="https://docs.newrelic.com/docs/ai-monitoring/opentelemetry-ai-monitoring/#anthropic">
    Intelligent observability platform.
  </Card>

  <Card title="PostHog" image="https://platform.claude.com/docs/images/partner-logos/posthog.svg" imageDark="https://platform.claude.com/docs/images/partner-logos/posthog-dark.svg" imageHeight={29} href="https://posthog.com/docs/ai-observability/installation/anthropic?tab=Claude+Platform&utm_source=anthropic&utm_campaign=anthropic-otel">
    All-in-one platform for building successful products.
  </Card>

  <Card title="Pydantic Logfire" image="https://platform.claude.com/docs/images/partner-logos/pydantic.svg" imageDark="https://platform.claude.com/docs/images/partner-logos/pydantic-dark.svg" imageHeight={24} href="https://pydantic.dev/docs/logfire/integrations/llms/claude-platform/">
    Production-grade AI & general observability.
  </Card>

  <Card title="Raindrop" image="https://platform.claude.com/docs/images/partner-logos/raindrop.svg" imageDark="https://platform.claude.com/docs/images/partner-logos/raindrop-dark.svg" imageHeight={24} href="https://www.raindrop.ai/docs/integrations/claude-opentelemetry/">
    Agent monitoring and simulations.
  </Card>

  <Card title="Sentry" image="https://platform.claude.com/docs/images/partner-logos/sentry.svg" imageDark="https://platform.claude.com/docs/images/partner-logos/sentry-dark.svg" imageHeight={25} href="https://sentry.io/cookbook/trace-claude-platform-with-opentelemetry/">
    Debug your broken code and misbehaving agents.
  </Card>

  <Card title="Snowflake" image="https://platform.claude.com/docs/images/partner-logos/snowflake.svg" imageHeight={30} imageOffsetLeft={2} href="https://docs.snowflake.com/en/user-guide/snowflake-cortex/cortex-ai-gateway/observability#trace-claude-requests">
    Agentic control plane with built-in observability and governance.
  </Card>

  <Card title="Splunk" image="https://platform.claude.com/docs/images/partner-logos/splunk.svg" imageDark="https://platform.claude.com/docs/images/partner-logos/splunk-dark.svg" imageHeight={27} imageOffsetLeft={1} href="https://agent-observability-docs.splunk.com/sdk-api/third-party-integrations/claude">
    Observe, evaluate, and secure agents.
  </Card>
</CardGroup>

## Content modes

Each destination and each SDK client has a content mode, which sets whether spans include model prompts and responses. Set it when you [add a destination](https://platform.claude.com/docs/en/manage-claude/opentelemetry/api#add-a-destination) or [configure the SDK](https://platform.claude.com/docs/en/manage-claude/opentelemetry/sdk#configure-the-sdk).

* **Metadata only** (`metadata_only` in the SDK): The default. Spans include identifiers, timing, status, token counts, and text that you choose, such as the names and descriptions of your agents and tools and the names of your MCP servers.
* **Full content** (`content` in the SDK): The most visibility. Spans include everything in Metadata only, plus model prompts and responses.

With Full content, you can also see why a run failed or was slow, read full conversations, and build evals from real traces. In the [OpenTelemetry span reference](https://platform.claude.com/docs/en/api/opentelemetry/spans), attributes that hold prompts and responses are tagged <Badge>Content</Badge>.

<Info>
  Your observability platform stores this content under its own access and retention settings, so check that they meet your organization’s requirements.
</Info>

If your organization has a HIPAA or FERPA data-handling restriction with Anthropic, destinations export only metadata regardless of their content mode. They also leave out `user.id`, batch requests’ `custom_id`, and refusal categories. SDK spans aren’t affected.
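
The following minimal sketch restates this rule as code, to show that the restriction overrides a destination’s mode but not an SDK client’s. The function and its arguments are hypothetical, and it reuses the SDK’s mode names for destinations as an assumption.

```python
# Hypothetical helper, not part of the SDK or the Admin API.
RESTRICTIONS = {"HIPAA", "FERPA"}
# Descriptive labels for the omitted data, not exact attribute names.
OMITTED_WHEN_RESTRICTED = {"user.id", "custom_id", "refusal category"}


def effective_export(source, configured_mode, org_restrictions):
    """Return (mode, omitted data) for a "destination" or "sdk" source."""
    if source == "destination" and RESTRICTIONS & set(org_restrictions):
        # Destinations fall back to metadata regardless of their setting.
        return "metadata_only", set(OMITTED_WHEN_RESTRICTED)
    # SDK spans, and organizations without a restriction, keep their setting.
    return configured_mode, set()


print(effective_export("destination", "content", ["HIPAA"])[0])  # metadata_only
print(effective_export("sdk", "content", ["HIPAA"])[0])  # content
```

Because SDK spans aren’t affected, check the content mode of your SDK clients separately.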

With [zero data retention](https://platform.claude.com/docs/en/manage-claude/api-and-data-retention), you can still use Full content. For Messages API requests, the API holds the exported content only in memory until it delivers it to the destination. [Claude Managed Agents](https://platform.claude.com/docs/en/managed-agents/overview) isn’t eligible for zero data retention, and its data retention stays the same when you use OpenTelemetry.

### Content limits

With Full content, each span holds up to 0.75 MB of content by default. That fits a 200k-token context window of English text and stays below the 1 MB request limit of many observability platforms and proxies. If you select a partner platform as the **Provider**, the Console sets a limit that the platform accepts.

When content is over the limit, the SDK or the API shortens it and sets `anthropic.content.truncated` to `true`. Request spans drop the system prompt and the earliest messages first, and tool spans drop blocks from the end of the result. Images and documents appear only as their type.

Change the limit in these cases:

* **Your observability platform accepts larger payloads:** Raise or remove the limit to keep long prompts and responses whole. A full 1M-token context window needs about 4 MB.
* **Your observability platform or a proxy in front of it rejects large requests:** Lower the limit.

To change the limit:

* **In the SDK:** Set `traces.max_content_bytes` (`traces.maxContentBytes` in TypeScript, Java, and PHP; `Traces.MaxContentBytes` in C#; `option.WithOpenTelemetryTracesMaxContentBytes()` in Go).
* **In the Console:** Set **Span content** to **Full content** when you [add a destination](https://platform.claude.com/docs/en/manage-claude/opentelemetry/api#add-a-destination), then set **Maximum content size in MB** under **Advanced** in the **Traces** section.
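
To pick a value, you can estimate it from your context size. This rough sketch assumes about 4 bytes per token (from the 4 MB per 1M tokens figure), 1 MB = 1,000,000 bytes, and a cap at 75% of what your platform accepts (mirroring the 0.75 MB default against a 1 MB request limit). The helper is hypothetical.

```python
BYTES_PER_TOKEN = 4  # Assumption: about 4 MB per 1M tokens of English text.


def suggest_content_limit(context_tokens, platform_max_bytes):
    """Hypothetical helper: estimate a content limit in bytes."""
    needed = context_tokens * BYTES_PER_TOKEN
    # Assumption: leave 25% of the request for metadata and encoding overhead.
    allowed = platform_max_bytes * 3 // 4
    return min(needed, allowed)


print(suggest_content_limit(1_000_000, 8_000_000))  # 4000000
print(suggest_content_limit(1_000_000, 1_000_000))  # 750000
```

When the result is below the estimated need, as in the second call, expect long requests to be truncated.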

## Example traces and how to read them

### A Messages API request

Under the API span for a request that [creates a message](https://platform.claude.com/docs/en/api/messages/create), the API adds a span for each model request and a tool span for each use of a server tool or an MCP connector tool that the API runs.

In this example, your application calls the [tool runner](https://platform.claude.com/docs/en/agents-and-tools/tool-use/tool-runner), the SDK helper that runs your tools and sends their results back to Claude. Each request that the tool runner sends has a client span from the SDK and a server span from the API. The spans appear in the following order:

1. Your application starts the `answer_question` span and calls the Messages tool runner inside it (shown as the [`anthropic.messages.tool_runner`](https://platform.claude.com/docs/en/api/opentelemetry/spans#anthropic-messages-tool-runner) span).
2. The tool runner sends the first request (shown as the first [`anthropic.messages.create`](https://platform.claude.com/docs/en/api/opentelemetry/spans#anthropic-messages-create) client span and the spans under it). In this request, the API runs the web search tool between two model requests.
3. In the second model request, the model asks to use the custom `get_weather` tool, so the first request ends.
4. The tool runner runs `get_weather` (shown as the `anthropic.custom_tool_use get_weather` span).
5. The tool runner sends the second request with the tool result (shown as the second `anthropic.messages.create` client span and the spans under it).
6. In the second request, the model gives the final answer.

![Example Messages tool runner trace: two requests with client and server spans, model requests, web\_search, and get\_weather](https://platform.claude.com/docs/images/opentelemetry-sdk-trace-shape.svg)

The image is a timeline with one row per span, indented under its parent span. The root span `answer_question`, from your code, lasts the whole trace. Under it, `anthropic.messages.tool_runner` from the SDK runs for most of that time and holds three spans, one after another:

1. An `anthropic.messages.create` `CLIENT` span from the SDK, which asks to use a tool. It holds a `SERVER` span of the same name from the API, and that holds, in order, an `anthropic.model_request`, an `anthropic.tool_use web_search` where the API runs the tool, and a second `anthropic.model_request`.
2. A short `anthropic.custom_tool_use get_weather` span from the SDK, which runs your tool.
3. Another `anthropic.messages.create` `CLIENT` span, for the final answer, holding a `SERVER` span with one `anthropic.model_request`. This span ends just before `tool_runner` does.

The SDK in your application emits the [`anthropic.messages.tool_runner`](https://platform.claude.com/docs/en/api/opentelemetry/spans#anthropic-messages-tool-runner) span, the [`anthropic.custom_tool_use`](https://platform.claude.com/docs/en/api/opentelemetry/spans#anthropic-tool-use-anthropic-mcp-tool-use-and-anthropic-custom-tool-use) span, and each request’s client span. To get these spans, [set up SDK tracing](https://platform.claude.com/docs/en/manage-claude/opentelemetry/sdk).
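
The nesting comes from each span’s parent span ID. If you work with exported spans directly, you can rebuild the tree as in this sketch, which covers the start of the example trace. The flat record shape (`id`, `parent`, `start`, `name`), the IDs, and the start times are assumptions for illustration.

```python
def render_trace(spans):
    """Hypothetical helper: indent each span under its parent, by start time."""
    children = {}
    for span in sorted(spans, key=lambda s: s["start"]):
        children.setdefault(span["parent"], []).append(span)

    lines = []

    def visit(parent_id, depth):
        for span in children.get(parent_id, []):
            lines.append("  " * depth + span["name"])
            visit(span["id"], depth + 1)

    visit(None, 0)  # Root spans have no parent.
    return "\n".join(lines)


# Assumed record shape and placeholder values.
spans = [
    {"id": "a", "parent": None, "start": 0, "name": "answer_question"},
    {"id": "b", "parent": "a", "start": 1, "name": "anthropic.messages.tool_runner"},
    {"id": "e", "parent": "b", "start": 9, "name": "anthropic.custom_tool_use get_weather"},
    {"id": "c", "parent": "b", "start": 2, "name": "anthropic.messages.create (CLIENT)"},
    {"id": "d", "parent": "c", "start": 3, "name": "anthropic.messages.create (SERVER)"},
]
print(render_trace(spans))
```

Sorting by start time first means the input order of the spans doesn’t matter.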

Each request records its token usage on several spans. To count each token once, see [Counting tokens](https://platform.claude.com/docs/en/manage-claude/opentelemetry#count-tokens).

With [Full content](https://platform.claude.com/docs/en/manage-claude/opentelemetry#choose-a-content-mode), the `anthropic.messages.create` server span has the prompt and the response. The system prompt is in `gen_ai.system_instructions`, the request’s messages in `gen_ai.input.messages`, and the response in `gen_ai.output.messages`.
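
This sketch pulls the text out of those three attributes. It assumes that each value arrives as a JSON string in the shape used by the GenAI semantic conventions (messages with a `role` and `parts`, text parts with a `type` and `content`). Check the span reference and your platform’s export format before relying on it. The helper names and sample values are hypothetical.

```python
import json


def text_of(parts):
    """Join the text parts and skip other part types."""
    return " ".join(p["content"] for p in parts if p.get("type") == "text")


def read_exchange(attrs):
    """Hypothetical helper: return (role, text) pairs from a server span."""
    system = json.loads(attrs.get("gen_ai.system_instructions", "[]"))
    rows = [("system", text_of(system))] if system else []
    for key in ("gen_ai.input.messages", "gen_ai.output.messages"):
        for message in json.loads(attrs.get(key, "[]")):
            rows.append((message["role"], text_of(message["parts"])))
    return rows


# Assumption: values are JSON strings in this shape.
attrs = {
    "gen_ai.system_instructions": '[{"type": "text", "content": "Be brief."}]',
    "gen_ai.input.messages": '[{"role": "user", "parts": [{"type": "text", "content": "Hi"}]}]',
    "gen_ai.output.messages": '[{"role": "assistant", "parts": [{"type": "text", "content": "Hello"}]}]',
}
for role, text in read_exchange(attrs):
    print(f"{role}: {text}")
```

The `"[]"` defaults let the same code handle Metadata only spans, where it returns an empty list.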

For each span and its attributes, see the [OpenTelemetry span reference](https://platform.claude.com/docs/en/api/opentelemetry/spans).

### A Managed Agents session

A session has a span for each Sessions API request and a turn span for each agent turn. A turn that a request starts is a child of that request’s span. A turn contains a span for each model request and each tool that the API runs, except in the [cases listed in the tool span reference](https://platform.claude.com/docs/en/api/opentelemetry/spans#anthropic-tool-use-anthropic-mcp-tool-use-and-anthropic-custom-tool-use). It also contains a span for each outcome evaluation.

This example follows one chat request, in which your application sends a message to a session and runs a custom tool. The trace has spans from both your application and the API, in the following order:

1. Your application receives a `POST /chat` request from a user.
2. Your application starts the SDK’s session tool runner, which lists and streams the session’s events (shown as the `anthropic.sessions.events.stream` and `anthropic.sessions.events.list` spans).
3. Your application sends the user’s message to the session by calling `sessions.events.send`.
4. A turn starts and includes model requests, a `bash` tool use, and a turn on another thread (shown as the first `anthropic.session.turn` span and the spans under it).
5. The model asks to use the [custom tool](https://platform.claude.com/docs/en/managed-agents/tools) `list_issues`, so the turn ends with the stop reason `requires_action`.
6. The session tool runner runs `list_issues` (shown as the `anthropic.custom_tool_use list_issues` span) and sends its result by calling `sessions.events.send`.
7. A second turn starts with the tool result (shown as the last `anthropic.session.turn` span).

![Example Managed Agents session trace: POST /chat, four session event requests, three turns, a bash tool use, and list\_issues](https://platform.claude.com/docs/images/opentelemetry-trace-shape.svg)

The image is a timeline with one row per span, indented under its parent span. `POST /chat`, a `SERVER` span from your code, lasts the whole trace. Under it are SDK `CLIENT` spans for four requests, each with an API `SERVER` span of the same name as its child, and one SDK tool span:

1. `anthropic.sessions.events.stream` runs nearly the whole trace.
2. `anthropic.sessions.events.list` runs briefly at the start.
3. `anthropic.sessions.events.send` sends a user message. Its server span starts an `anthropic.session.turn` that runs on after that span ends, and stops with stop reason `requires_action`. The turn holds, in order, an `anthropic.model_request`, an `anthropic.tool_use bash` with `gen_ai.tool.name = bash`, an `anthropic.session.turn` on another thread with its own `anthropic.model_request`, and a last `anthropic.model_request`.
4. After the turn, the SDK span `anthropic.custom_tool_use list_issues` runs your tool, with a `list_issues` span from your code inside it.
5. Last, a second `anthropic.sessions.events.send` sends the tool result. Its server span starts a second `anthropic.session.turn`, which also runs on after that span ends and holds one long `anthropic.model_request` that runs almost to the end of the trace.

The SDK in your application emits the [`anthropic.custom_tool_use`](https://platform.claude.com/docs/en/api/opentelemetry/spans#anthropic-tool-use-anthropic-mcp-tool-use-and-anthropic-custom-tool-use) span and each request’s client span. To get these spans, [set up SDK tracing](https://platform.claude.com/docs/en/manage-claude/opentelemetry/sdk).

A session’s spans can be spread across several traces, for example when you send a later request from a new root trace. With [multiagent orchestration](https://platform.claude.com/docs/en/managed-agents/multiagent-orchestration) on, a session can also have several threads. To find the spans you need, group them by an ID:

* **One thread:** Group spans by `gen_ai.conversation.id`, which holds the session thread ID. Sort them by start time to read the thread as a transcript.
* **A whole session, with all its threads:** Group spans by `anthropic.session.id`, across traces.
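
Both groupings can be sketched with one helper. The attribute names come from the list above. The record shape, the helper, and the placeholder IDs are assumptions.

```python
from collections import defaultdict


def group_spans(spans, attribute):
    """Hypothetical helper: group by an attribute, each group in start order."""
    groups = defaultdict(list)
    for span in sorted(spans, key=lambda s: s["start"]):
        key = span["attributes"].get(attribute)
        if key is not None:  # Skip spans that don't carry this ID.
            groups[key].append(span)
    return dict(groups)


def make_span(trace_id, start, thread_id):
    """Build a placeholder span for one session (assumed record shape)."""
    return {
        "trace_id": trace_id,
        "start": start,
        "attributes": {
            "gen_ai.conversation.id": thread_id,
            "anthropic.session.id": "session-1",
        },
    }


spans = [
    make_span("trace-2", 30, "thread-a"),
    make_span("trace-1", 10, "thread-a"),
    make_span("trace-1", 20, "thread-b"),
]
threads = group_spans(spans, "gen_ai.conversation.id")
sessions = group_spans(spans, "anthropic.session.id")
print([s["start"] for s in threads["thread-a"]])  # [10, 30]
print(len(sessions["session-1"]))  # 3
```

The helper ignores the trace ID, so `thread-a` is reassembled even though its spans are in two traces.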

With [Full content](https://platform.claude.com/docs/en/manage-claude/opentelemetry#choose-a-content-mode), you can read a session’s content from its spans:

* To read a turn’s content, use its [turn span](https://platform.claude.com/docs/en/api/opentelemetry/spans#anthropic-session-turn). The system prompt is in `gen_ai.system_instructions` on a thread’s first turn span, the input in `gen_ai.input.messages` (your messages and tool results, `system.message` events, and messages from other threads), and the output in `gen_ai.output.messages` (the agent’s messages, tool uses, and tool results).
* To see the arguments and result of a tool use, read its [tool span](https://platform.claude.com/docs/en/api/opentelemetry/spans#anthropic-tool-use-anthropic-mcp-tool-use-and-anthropic-custom-tool-use). The arguments are in `gen_ai.tool.call.arguments`, and the result is in `anthropic.tool_result.content`.
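
A minimal sketch that collects this content for one thread follows. It assumes that you pass in only that thread’s spans and that a span’s type is the part of its name before the first space. The record shape, the helper, and the sample values are hypothetical, and attribute values are returned as is.

```python
TOOL_SPANS = {"anthropic.tool_use", "anthropic.mcp_tool_use", "anthropic.custom_tool_use"}


def thread_content(spans):
    """Hypothetical helper: gather one thread's prompt, turns, and tool uses."""
    ordered = sorted(spans, key=lambda s: s["start"])
    # Assumption: names look like "<span type>" or "<span type> <tool name>".
    typed = [(s["name"].split(" ")[0], s["attributes"]) for s in ordered]
    turns = [a for kind, a in typed if kind == "anthropic.session.turn"]
    tools = [a for kind, a in typed if kind in TOOL_SPANS]
    return {
        # The system prompt is on the thread's first turn span.
        "system": turns[0].get("gen_ai.system_instructions") if turns else None,
        "turns": [
            (a.get("gen_ai.input.messages"), a.get("gen_ai.output.messages"))
            for a in turns
        ],
        "tools": [
            (a.get("gen_ai.tool.call.arguments"), a.get("anthropic.tool_result.content"))
            for a in tools
        ],
    }


# Placeholder values stand in for real content.
spans = [
    {"name": "anthropic.session.turn", "start": 5, "attributes": {
        "gen_ai.input.messages": "in-2", "gen_ai.output.messages": "out-2"}},
    {"name": "anthropic.tool_use bash", "start": 2, "attributes": {
        "gen_ai.tool.call.arguments": "args", "anthropic.tool_result.content": "result"}},
    {"name": "anthropic.session.turn", "start": 1, "attributes": {
        "gen_ai.system_instructions": "sys",
        "gen_ai.input.messages": "in-1", "gen_ai.output.messages": "out-1"}},
]
content = thread_content(spans)
print(content["system"])  # sys
```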

For each span and its attributes, see the [OpenTelemetry span reference](https://platform.claude.com/docs/en/api/opentelemetry/spans).

## Counting tokens

A request’s token counts can appear on several of its spans. To count each token once, sum `gen_ai.usage.input_tokens` and `gen_ai.usage.output_tokens` on only the following spans:

* **API spans:** [`anthropic.model_request`](https://platform.claude.com/docs/en/api/opentelemetry/spans#anthropic-model-request), [`anthropic.compaction`](https://platform.claude.com/docs/en/api/opentelemetry/spans#anthropic-compaction), and [`anthropic.session.outcome_evaluation`](https://platform.claude.com/docs/en/api/opentelemetry/spans#anthropic-session-outcome-evaluation).
* **SDK spans:** [`anthropic.messages.create`](https://platform.claude.com/docs/en/api/opentelemetry/spans#anthropic-messages-create) with the kind `CLIENT`, but only for requests that have no API spans. If the API [compacts a request’s context](https://platform.claude.com/docs/en/build-with-claude/compaction), also add the span’s `anthropic.usage.compaction.input_tokens` and `anthropic.usage.compaction.output_tokens`.

The input tokens already include the tokens read from and written to the prompt cache, so don’t add the cache attributes. For all usage attributes, see [Token usage](https://platform.claude.com/docs/en/api/opentelemetry/spans#token-usage).
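
These rules can be sketched as follows. The span and attribute names come from this section. The record shape, the helpers, and the token values are hypothetical, and the sketch assumes that a request has API spans when its `CLIENT` span has a `SERVER` child.

```python
API_USAGE_SPANS = {
    "anthropic.model_request",
    "anthropic.compaction",
    "anthropic.session.outcome_evaluation",
}


def count_tokens(spans):
    """Hypothetical helper: return (input, output) with each token counted once."""
    # Assumption: a SERVER child marks a request that has API spans.
    has_api_spans = {
        (s["trace_id"], s["parent_id"]) for s in spans if s["kind"] == "SERVER"
    }
    total_in = total_out = 0
    for s in spans:
        base = s["name"].split(" ")[0]
        if base in API_USAGE_SPANS:
            prefixes = ["gen_ai.usage"]
        elif (
            base == "anthropic.messages.create"
            and s["kind"] == "CLIENT"
            and (s["trace_id"], s["span_id"]) not in has_api_spans
        ):
            # SDK-only request: also add any compaction usage.
            prefixes = ["gen_ai.usage", "anthropic.usage.compaction"]
        else:
            continue  # Other spans repeat usage that is counted elsewhere.
        for prefix in prefixes:
            total_in += s["attributes"].get(f"{prefix}.input_tokens", 0)
            total_out += s["attributes"].get(f"{prefix}.output_tokens", 0)
    return total_in, total_out


def make_span(trace_id, span_id, parent_id, name, kind, attributes):
    """Build a span record (assumed shape)."""
    return {"trace_id": trace_id, "span_id": span_id, "parent_id": parent_id,
            "name": name, "kind": kind, "attributes": attributes}


usage = {"gen_ai.usage.input_tokens": 100, "gen_ai.usage.output_tokens": 20}
spans = [
    # Trace 1 has SDK and API spans: only the model request counts.
    make_span("t1", "c1", None, "anthropic.messages.create", "CLIENT", usage),
    make_span("t1", "s1", "c1", "anthropic.messages.create", "SERVER", usage),
    make_span("t1", "m1", "s1", "anthropic.model_request", "INTERNAL", usage),  # Kind is a placeholder.
    # Trace 2 has only an SDK span, with compaction usage.
    make_span("t2", "c2", None, "anthropic.messages.create", "CLIENT", {
        "gen_ai.usage.input_tokens": 50, "gen_ai.usage.output_tokens": 10,
        "anthropic.usage.compaction.input_tokens": 30,
        "anthropic.usage.compaction.output_tokens": 5,
    }),
]
print(count_tokens(spans))  # (180, 35)
```

Summing every span in the first trace would count its 100 input tokens three times.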

Spans can arrive more than once, for example when a delivery is retried. If your observability platform doesn’t remove duplicates, count each span once by its trace ID and span ID.
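
One way to do this, sketched with an assumed record shape and a hypothetical helper, is to keep the first copy of each pair of IDs before you sum anything.

```python
def unique_spans(spans):
    """Hypothetical helper: keep the first copy of each (trace ID, span ID)."""
    seen = set()
    result = []
    for span in spans:
        key = (span["trace_id"], span["span_id"])
        if key not in seen:
            seen.add(key)
            result.append(span)
    return result


# Placeholder records: the second one is a retried delivery of the first.
delivered = [
    {"trace_id": "t1", "span_id": "a"},
    {"trace_id": "t1", "span_id": "a"},
    {"trace_id": "t2", "span_id": "a"},
]
print(len(unique_spans(delivered)))  # 2
```

The key includes the trace ID because a span ID identifies a span only within its trace.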

Don’t rely on spans for a complete record of your API usage. Their delivery is [best effort](https://platform.claude.com/docs/en/manage-claude/opentelemetry/api#delivery-and-health), and a caller can leave out a request’s spans by turning off the sampled flag in its [`traceparent` header](https://platform.claude.com/docs/en/manage-claude/opentelemetry/api#connect-api-spans-to-your-own-traces). The [Usage and Cost Analytics API](https://platform.claude.com/docs/en/manage-claude/usage-cost-analytics-api) also counts requests without spans, typically [within 4 hours](https://platform.claude.com/docs/en/manage-claude/usage-cost-analytics-api#data-freshness). To track each Developer API key’s usage there, for example to spot a leaked key, group by `api_key_id`.
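
To check whether a caller turned sampling off, you can inspect the header. In W3C Trace Context, `traceparent` has the form `version-traceid-parentid-flags`, and the sampled flag is the lowest bit of the hex-encoded flags. This minimal sketch uses a hypothetical helper and placeholder IDs, and doesn’t validate the header.

```python
SAMPLED_FLAG = 0x01  # Lowest bit of the trace flags (W3C Trace Context).


def is_sampled(traceparent):
    """Hypothetical helper: return True if the sampled flag is on."""
    flags = traceparent.split("-")[3]  # version, trace ID, parent ID, flags
    return bool(int(flags, 16) & SAMPLED_FLAG)


prefix = "00-4bf92f3577b34da6a3ce929d0e0e4736-00f067aa0ba902b7"
print(is_sampled(prefix + "-01"))  # True
print(is_sampled(prefix + "-00"))  # False
```

Masking the bit, rather than comparing the string to `01`, keeps the check correct when other flags are set.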

## Availability

OpenTelemetry tracing is available on every model.

### API support

#### Claude API, [Claude Platform on AWS](https://platform.claude.com/docs/en/build-with-claude/claude-platform-on-aws), [Claude Models on Google Cloud (Anthropic managed)](https://platform.claude.com/docs/en/build-with-claude/claude-models-on-google-cloud/anthropic-managed)

| API | Status | Models |
| ----- | ----- | ----- |
| [Messages API](https://platform.claude.com/docs/en/build-with-claude/working-with-messages) | Available | [All models](https://platform.claude.com/docs/en/models/overview) |
| [Managed Agents](https://platform.claude.com/docs/en/managed-agents/overview) | Available | All models |

#### [Amazon Bedrock](https://platform.claude.com/docs/en/build-with-claude/claude-in-amazon-bedrock), [Amazon Bedrock (bedrock-runtime)](https://platform.claude.com/docs/en/build-with-claude/claude-on-amazon-bedrock-legacy), [Claude Models on Google Cloud (Google managed)](https://platform.claude.com/docs/en/build-with-claude/claude-models-on-google-cloud/google-managed), [Microsoft Foundry](https://platform.claude.com/docs/en/build-with-claude/claude-in-microsoft-foundry)

| API | Status | Models |
| ----- | ----- | ----- |
| [Messages API](https://platform.claude.com/docs/en/build-with-claude/working-with-messages) | Available | All models |