---
title: API and data retention
url: https://platform.claude.com/docs/en/manage-claude/api-and-data-retention
description: Learn about how Anthropic's APIs and associated features retain data, including information about zero data retention (ZDR) and HIPAA-ready API access.
---

This page covers the Claude API (`api.anthropic.com`), Claude Platform on AWS, [Claude Models on Google Cloud (Anthropic managed)](https://platform.claude.com/docs/en/build-with-claude/claude-models-on-google-cloud/anthropic-managed), and [Claude in Microsoft Foundry](https://platform.claude.com/docs/en/build-with-claude/claude-in-microsoft-foundry), where Anthropic is the data processor. On Claude Models on Google Cloud (Google managed) and Amazon Bedrock, the cloud provider is the data processor; refer to those platforms’ data retention and compliance documentation for their equivalent controls.

Anthropic now offers three data handling arrangements for the Claude API: [legacy zero data retention (Legacy ZDR)](https://platform.claude.com/docs/en/manage-claude/api-and-data-retention#zero-data-retention-zdr-scope), [HIPAA readiness](https://platform.claude.com/docs/en/manage-claude/api-and-data-retention#hipaa-readiness), and [Enterprise Frontier Safeguards (EFS ZDR)](https://platform.claude.com/docs/en/manage-claude/enterprise-frontier-safeguards/overview). The [feature eligibility table](https://platform.claude.com/docs/en/manage-claude/api-and-data-retention#feature-eligibility) lists which API features each arrangement covers. For Anthropic’s standard retention policies outside these arrangements, see the [commercial data retention policy](https://privacy.claude.com/en/articles/7996866-how-long-do-you-store-my-organization-s-data) and the [consumer data retention policy](https://privacy.claude.com/en/articles/10023548-how-long-do-you-store-my-data).

<Warning>
  EFS ZDR is in beta. While it rolls out, references to “ZDR” in our documentation outside the Enterprise Frontier Safeguards guide mean Legacy ZDR.
</Warning>

## How Anthropic approaches data retention

Different APIs and features have different storage needs. A feature that does not need to store customer prompts or responses might be eligible for ZDR. Where a feature requires storage, Anthropic designs for the smallest possible retention footprint under the following commitments:

* Retained data is never used for model training without your express permission.
* Only what is technically necessary for the feature to work is retained. Conversation content (your prompts and Claude’s outputs) is not retained by default. The exception is [Covered Models](https://platform.claude.com/docs/en/manage-claude/api-and-data-retention#model-specific-data-retention-requirements), which require 30-day retention unless your organization qualifies to use them with zero data retention.
* Retained data is purged on the shortest practical time to live (TTL), and Anthropic aims to give customers control over how long data is retained. Each feature’s page documents what is held and, where a specific TTL applies, for how long.

Several retention models sit outside the Legacy ZDR and HIPAA arrangements described on this page. Data accessible through the [Compliance API](https://platform.claude.com/docs/en/manage-claude/compliance-api) follows its own retention model:

* **[Activity Feed](https://platform.claude.com/docs/en/manage-claude/compliance-activity-feed):** The feed retains data for 6 years.
* **Chat, file, and project content from claude.ai:** This content follows your organization’s retention policy unless a user deletes it sooner. The policy is set on the [Data and privacy](https://claude.ai/admin-settings/data-privacy-controls) page under **Organization settings** in claude.ai.
* **[Local session transcripts](https://platform.claude.com/docs/en/manage-claude/compliance-sessions#retrieve-local-sessions):** These transcripts come from sessions on users’ machines, in apps such as Cowork and Claude Code. They’re stored for 6 years by default. If your organization sets a finite custom conversation retention period (the same claude.ai setting), they’re stored for that period instead.
* **[Remote session transcripts](https://platform.claude.com/docs/en/manage-claude/compliance-sessions#retrieve-remote-sessions):** Transcripts from Cowork in the cloud and Claude Tag have no default retention period. See [Retention and deletion](https://platform.claude.com/docs/en/manage-claude/compliance-sessions#retention-and-deletion).

The Compliance API does not capture local sessions for which ZDR is in effect. For organizations with HIPAA readiness enabled, it captures Cowork and Claude Code local sessions only and stores their transcripts for 30 days.
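
The rules for local session transcripts depend on several settings at once, so the following minimal sketch puts them in one function. The function name and app labels are hypothetical.

```python
from typing import Optional

# Assumption: "6 years" is approximated in days, ignoring leap days.
SIX_YEARS_DAYS = 6 * 365
# Hypothetical labels for the apps captured when HIPAA readiness is enabled.
HIPAA_CAPTURED_APPS = {"cowork", "claude_code"}


def local_transcript_retention_days(
    app: str,
    zdr_in_effect: bool,
    hipaa_enabled: bool,
    custom_days: Optional[int] = None,
) -> Optional[int]:
    """Return the retention period in days, or None if the session is not captured."""
    if zdr_in_effect:
        return None  # Sessions under ZDR are not captured.
    if hipaa_enabled:
        # Only Cowork and Claude Code sessions are captured, stored for 30 days.
        return 30 if app in HIPAA_CAPTURED_APPS else None
    if custom_days is not None:
        return custom_days  # A finite custom period replaces the default.
    return SIX_YEARS_DAYS
```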

## Legacy zero data retention (Legacy ZDR)

Under a Legacy ZDR arrangement, Anthropic does not store customer prompts or responses at rest after the API response is returned, except where needed to comply with law or combat misuse. For what Anthropic still retains under a ZDR agreement, see Anthropic’s [zero data retention article](https://privacy.claude.com/en/articles/8956058-i-have-a-zero-data-retention-agreement-with-anthropic-what-products-does-it-apply-to).

Whom to contact for ZDR depends on your platform:

* **Claude API:** Contact the [Anthropic sales team](https://claude.com/contact-sales).
* **Claude Models on Google Cloud (Anthropic managed) and Claude Platform on AWS:** Contact your Anthropic account representative.
* **Claude in Microsoft Foundry:** See [Legacy ZDR on Claude in Microsoft Foundry](https://platform.claude.com/docs/en/manage-claude/microsoft-foundry-data-handling#legacy-zero-data-retention), which also explains where ZDR is enabled.

On the Claude API, Claude Platform on AWS, and Claude Models on Google Cloud (Anthropic managed), ZDR is enabled for each organization. Your Anthropic account team must enable it for each new organization. ZDR does not automatically extend to other organizations under the same account.

Organizations with a ZDR arrangement cannot call the Claude API directly from a browser: the API rejects their cross-origin (CORS) requests. To call the API from a web application, send the requests from your own back end. See [Browser-based applications](https://platform.claude.com/docs/en/manage-claude/authentication#browser-based-applications).
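
The following minimal sketch shows one way to relay browser requests through your own back end, using only the Python standard library. The `{"prompt": ...}` request shape, the `CLAUDE_MODEL` environment variable, the `max_tokens` value, and the port are assumptions for illustration.

```python
import json
import os
import urllib.error
import urllib.request
from http.server import BaseHTTPRequestHandler, HTTPServer

UPSTREAM_URL = "https://api.anthropic.com/v1/messages"


def build_upstream_request(prompt: str, api_key: str, model: str) -> urllib.request.Request:
    """Build the server-to-server request. The API key never reaches the browser."""
    body = {
        "model": model,
        "max_tokens": 1024,  # Assumption: arbitrary limit for this example.
        "messages": [{"role": "user", "content": prompt}],
    }
    return urllib.request.Request(
        UPSTREAM_URL,
        data=json.dumps(body).encode("utf-8"),
        headers={
            "x-api-key": api_key,
            "anthropic-version": "2026-10-21",
            "content-type": "application/json",
        },
        method="POST",
    )


class RelayHandler(BaseHTTPRequestHandler):
    def do_POST(self) -> None:
        # Assumption: the browser sends JSON shaped like {"prompt": "..."}.
        length = int(self.headers.get("Content-Length", 0))
        prompt = json.loads(self.rfile.read(length))["prompt"]
        request = build_upstream_request(
            prompt,
            os.environ["ANTHROPIC_API_KEY"],
            os.environ["CLAUDE_MODEL"],  # Hypothetical variable name.
        )
        try:
            with urllib.request.urlopen(request, timeout=60) as response:
                status, payload = response.status, response.read()
        except urllib.error.HTTPError as error:
            # Pass API errors through so the browser can show them.
            status, payload = error.code, error.read()
        self.send_response(status)
        self.send_header("Content-Type", "application/json")
        self.send_header("Content-Length", str(len(payload)))
        self.end_headers()
        self.wfile.write(payload)


def serve(port: int = 8000) -> None:
    """Listen on localhost only; the port is an arbitrary choice."""
    HTTPServer(("127.0.0.1", port), RelayHandler).serve_forever()
```

Call `serve()` to start the relay. A production relay would also need to authenticate its own users and validate input, which this sketch omits.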

### What Legacy ZDR covers

* **Claude Messages and Token Counting APIs:** Legacy ZDR applies to these endpoints for eligible features listed in the [feature eligibility table](https://platform.claude.com/docs/en/manage-claude/api-and-data-retention#feature-eligibility). Features that use `/v1/messages` but are marked “No” in the table (such as code execution) are not covered.
* **Claude Code with API keys:** Legacy ZDR applies when Claude Code is used with API keys from a Commercial organization (an organization under Anthropic’s Commercial Terms of Service, as distinct from a consumer Claude account). If metrics logging is enabled in Claude Code, productivity data such as usage statistics is exempted from Legacy ZDR and may be retained. Claude Code on Claude Enterprise is not covered by this arrangement and has a separate ZDR offering; see [What Legacy ZDR does not cover](https://platform.claude.com/docs/en/manage-claude/api-and-data-retention#what-zdr-does-not-cover).
* **Claude Platform on AWS:** [Claude Platform on AWS](https://platform.claude.com/docs/en/build-with-claude/claude-platform-on-aws) follows the same data retention policy as the first-party Claude API. ZDR is available on request.
* **Claude Models on Google Cloud (Anthropic managed):** [Claude Models on Google Cloud (Anthropic managed)](https://platform.claude.com/docs/en/build-with-claude/claude-models-on-google-cloud/anthropic-managed) follows the same data retention policy as the first-party Claude API. ZDR is available on request.
* **Claude in Microsoft Foundry:** Legacy ZDR is available on [Claude in Microsoft Foundry](https://platform.claude.com/docs/en/build-with-claude/claude-in-microsoft-foundry) to eligible customers, on request and subject to Anthropic’s approval. For details, see [Legacy ZDR on Claude in Microsoft Foundry](https://platform.claude.com/docs/en/manage-claude/microsoft-foundry-data-handling#legacy-zero-data-retention).

### What Legacy ZDR does not cover

* **Claude Console:** Any usage in the Claude Console, including the playground.
* **Claude Managed Agents:** Claude Managed Agents is a stateful resource; session transcripts persist until you delete them. The exception is self-hosted Claude Managed Agents, where you store the transcripts yourself, as [How long data is kept](https://platform.claude.com/docs/en/managed-agents/self-hosted-data-and-access#how-long-data-is-kept) describes.
* **Claude consumer products:** Claude Free, Pro, Max, and Ultra plans, including when customers on those plans use Claude’s web, desktop, or mobile apps or Claude Code.
* **Claude Teams and Claude Enterprise product interfaces:** These interfaces are not ZDR-eligible. The one exception is Claude Code on Claude Enterprise, which has its own ZDR offering, separate from the Legacy ZDR arrangement described on this page. That offering is available only to qualified accounts on Claude Enterprise and requires separate enablement by Anthropic. See the [Claude Code ZDR documentation](https://code.claude.com/docs/en/zero-data-retention), which applies to Claude Enterprise organizations only.
* **Claude for Excel:** Not currently ZDR-eligible.
* **Covered Models:** These models require 30-day data retention unless your organization qualifies to use them with zero data retention. For the models and the Legacy ZDR rule for each, see [Model-specific data retention requirements](https://platform.claude.com/docs/en/manage-claude/api-and-data-retention#model-specific-data-retention-requirements).
* **Third-party integrations:** Data processed by third-party websites, tools, or other integrations is not covered, though some may have similar offerings. Review each service’s data handling practices.
* **Flagged content and legal holds:** See [Retention regardless of arrangement](https://platform.claude.com/docs/en/manage-claude/api-and-data-retention#retention-regardless-of-arrangement).

<Note>
  For the most up-to-date information on which products and features are ZDR-eligible, refer to your contract terms or contact your Anthropic account representative.
</Note>
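
The product-level rules in these two lists can be sketched as a check that treats anything unlisted as not covered. The surface labels and parameter names are hypothetical, the sketch assumes your organization already has a Legacy ZDR arrangement, and it ignores the cloud platform entries, Covered Models, flagged content, and legal holds.

```python
def legacy_zdr_may_cover(
    surface: str,
    *,
    features_eligible: bool = False,
    commercial_api_key: bool = False,
    self_hosted: bool = False,
) -> bool:
    """Return True only for surfaces listed as covered (labels are hypothetical)."""
    if surface in {"messages", "token_counting"}:
        # Covered for eligible features listed in the feature eligibility table.
        return features_eligible
    if surface == "claude_code":
        # Covered with API keys from a Commercial organization.
        # Claude Enterprise usage passes False, because it has a separate offering.
        return commercial_api_key
    if surface == "managed_agents":
        # Covered only when you store the transcripts yourself.
        return self_hosted
    # Console, consumer plans, Claude for Excel, and anything unknown.
    return False
```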

## HIPAA readiness

The Claude API supports HIPAA-ready integrations for organizations that handle protected health information (PHI). With a signed Business Associate Agreement (BAA) and a HIPAA-enabled organization, you can use supported API features to process PHI in support of your organization’s HIPAA compliance. Eligible organizations can review and execute the BAA and enable HIPAA readiness directly from the Claude Console. Rather than requiring immediate deletion, HIPAA readiness applies a broader set of privacy and security safeguards than ZDR: encryption, access controls, and audit logging that protect PHI throughout its lifecycle. If your organization handles PHI, HIPAA readiness is the arrangement to use; you do not also need ZDR. See the [feature eligibility table](https://platform.claude.com/docs/en/manage-claude/api-and-data-retention#feature-eligibility) for which features each arrangement covers.

<Note>
  This page covers HIPAA readiness for the Claude API. For the full HIPAA Implementation Guide covering Claude Enterprise and configuration requirements, see the [Anthropic Trust Center](https://trust.anthropic.com/resources).
</Note>

### What HIPAA readiness covers

* **Claude API:** HIPAA readiness applies to the Claude API (`api.anthropic.com`) for eligible features listed in the [feature eligibility table](https://platform.claude.com/docs/en/manage-claude/api-and-data-retention#feature-eligibility).
* **Claude Platform on AWS:** HIPAA readiness applies to the [eligible features](https://platform.claude.com/docs/en/manage-claude/api-and-data-retention#feature-eligibility) that Claude Platform on AWS supports. For requirements and setup, see [HIPAA readiness on Claude Platform on AWS](https://platform.claude.com/docs/en/build-with-claude/claude-platform-on-aws#hipaa-readiness).
* **Claude Models on Google Cloud (Anthropic managed):** HIPAA readiness applies to the [eligible features](https://platform.claude.com/docs/en/manage-claude/api-and-data-retention#feature-eligibility) that Claude Models on Google Cloud (Anthropic managed) supports. For requirements and setup, see [HIPAA readiness on Claude Models on Google Cloud (Anthropic managed)](https://platform.claude.com/docs/en/build-with-claude/claude-models-on-google-cloud/anthropic-managed#hipaa-readiness).
* **Claude in Microsoft Foundry:** [Claude in Microsoft Foundry](https://platform.claude.com/docs/en/build-with-claude/claude-in-microsoft-foundry) is an eligible service when you meet the HIPAA readiness requirements for Microsoft Foundry. For those requirements, whom to ask, and where to find the covered features, see [HIPAA readiness on Claude in Microsoft Foundry](https://platform.claude.com/docs/en/manage-claude/microsoft-foundry-data-handling#hipaa-readiness).

### What HIPAA readiness does not cover

* **Claude consumer products:** Claude Free, Pro, Max, and Ultra plans.

* **Claude Console:** Usage through the Claude Console interface (enabling HIPAA readiness from Console settings is supported; processing PHI through the Console is not covered).

* **Partner-operated platforms:** Claude Models on Google Cloud (Google managed) and Amazon Bedrock. Refer to those platforms’ compliance documentation.

* **Third-party integrations:** Data processed by external tools or services connected to your application.

* **Claude Code:** Claude Code is not covered under HIPAA readiness.

* **[Enterprise Frontier Safeguards](https://platform.claude.com/docs/en/manage-claude/enterprise-frontier-safeguards/overview) (EFS):** EFS is not a [HIPAA-eligible service](https://platform.claude.com/docs/en/manage-claude/api-and-data-retention#hipaa-readiness) and is not covered under your Business Associate Agreement (BAA). Do not send protected health information (PHI) to a workspace that uses EFS.

* **Beta features:** Features in beta are generally not covered under the BAA unless explicitly listed as eligible in the [feature eligibility table](https://platform.claude.com/docs/en/manage-claude/api-and-data-retention#feature-eligibility).

* **Flagged content and legal holds:** See [Retention regardless of arrangement](https://platform.claude.com/docs/en/manage-claude/api-and-data-retention#retention-regardless-of-arrangement).

### PHI handling guidelines

Protected health information (PHI) includes any individually identifiable health information. In the context of the Claude API, PHI typically appears in message content (prompts and Claude’s responses), attached files (images, PDFs), and file names or metadata associated with message content. The following fields are not expected to contain PHI under the BAA: workspace names, user information (name, email, phone number), billing data, and support tickets.

When using [structured outputs](https://platform.claude.com/docs/en/build-with-claude/structured-outputs) or tools with `strict: true`, the API compiles JSON schemas into grammars that are cached separately from message content. These cached schemas do not receive the same PHI protections as prompts and responses. **Do not include PHI in JSON schema definitions.** This restriction applies to schema property names, `enum` values, `const` values, and `pattern` regular expressions. Patient-specific information should appear only in message content, where it is protected under HIPAA safeguards.
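
One way to catch mistakes early is to inspect those four schema locations before you send a request. The following minimal sketch collects them and compares them against identifiers you already know. The function names and the sample name are hypothetical, and simple string matching can’t detect all PHI, so treat it as a safety net rather than a compliance control.

```python
from typing import Any, Iterator


def restricted_strings(node: Any) -> Iterator[str]:
    """Yield property names and enum, const, and pattern values from a JSON schema."""
    if isinstance(node, list):
        for item in node:
            yield from restricted_strings(item)
    elif isinstance(node, dict):
        for key, value in node.items():
            if key == "properties" and isinstance(value, dict):
                for name, subschema in value.items():
                    yield name
                    yield from restricted_strings(subschema)
            elif key == "enum" and isinstance(value, list):
                yield from (str(option) for option in value)
            elif key in ("const", "pattern"):
                yield str(value)
            else:
                yield from restricted_strings(value)


def find_identifiers(schema: dict, identifiers: list[str]) -> list[str]:
    """Return schema strings that contain a known identifier (case-insensitive)."""
    return [
        text
        for text in restricted_strings(schema)
        if any(known.lower() in text.lower() for known in identifiers)
    ]


# Unsafe: the (fictional) patient name is part of the cached schema.
unsafe_schema = {
    "type": "object",
    "properties": {"patient_name": {"type": "string", "enum": ["Jane Example"]}},
    "additionalProperties": False,
}
# Safer: the schema is generic, and the name appears only in message content.
safer_schema = {
    "type": "object",
    "properties": {"patient_name": {"type": "string"}},
    "additionalProperties": False,
}
```

A generic schema can also be reused for every patient, so it never needs to be generated from patient records.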

### Getting started with HIPAA readiness

There are two ways to set up HIPAA-ready API access. Eligible organizations can enable it directly in the Claude Console with Anthropic’s standard BAA; organizations that require a negotiated BAA should work with their account team.

Neither path is available if Anthropic has a [record that the organization doesn’t process PHI](https://platform.claude.com/docs/en/manage-claude/enterprise-frontier-safeguards/setup-console#phi). Anthropic adds this record when your company confirms that the organization doesn’t process PHI in order to get EFS for it.

<Warning>
  HIPAA readiness is enforced at the organization level. If you need both HIPAA-ready and general-purpose API access, use separate organizations for each.
</Warning>
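
With two organizations, your application has to pick the right credentials for each workload. The following minimal sketch assumes one API key per organization, stored in hypothetical environment variables.

```python
import os
from typing import Mapping

# Hypothetical variable names, one for each organization.
HIPAA_KEY_VAR = "HIPAA_ORG_API_KEY"
GENERAL_KEY_VAR = "GENERAL_ORG_API_KEY"


def select_api_key(contains_phi: bool, env: Mapping[str, str] = os.environ) -> str:
    """Return the key for the matching organization, with no fallback."""
    name = HIPAA_KEY_VAR if contains_phi else GENERAL_KEY_VAR
    key = env.get(name)
    if not key:
        # Failing is safer than sending PHI through the general-purpose organization.
        raise RuntimeError(f"{name} is not set")
    return key
```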

#### Enable in the Console (standard BAA)

The self-serve HIPAA configuration isn’t available to an organization with a ZDR arrangement. For how the BAA applies to an organization with ZDR, see the [HIPAA Implementation Guide](https://trust.anthropic.com/resources).

For more requirements on cloud platforms, see [HIPAA readiness on Claude Models on Google Cloud (Anthropic managed)](https://platform.claude.com/docs/en/build-with-claude/claude-models-on-google-cloud/anthropic-managed#hipaa-readiness) or [HIPAA readiness on Claude Platform on AWS](https://platform.claude.com/docs/en/build-with-claude/claude-platform-on-aws#hipaa-readiness).

<Steps>
  <Step title="Open your organization’s HIPAA settings">
    In the Claude Console, go to the [Data privacy](https://platform.claude.com/data-controls/privacy) page (`platform.claude.com/data-controls/privacy`). Organization admins with the HIPAA management permission see a **HIPAA compliance** card there. If the address opens a different page, look for the card on that page. If you don’t see the card and the page has a dropdown menu at the top, select **Organization** from the menu. If your organization is eligible but you can’t open the page or find the option, ask an organization admin to complete these steps.
  </Step>

  <Step title="Review and execute the BAA">
    <Warning>
      After you enable HIPAA readiness for your organization, the configuration is permanent. An administrator can’t disable it.
    </Warning>

    Download the Business Associate Agreement and the HIPAA Implementation Guide, then accept the agreement as an authorized legal representative of your organization. Each step becomes available after you download the previous document. Your enablement is bound to the exact BAA version you downloaded.
  </Step>

  <Step title="Wait for HIPAA readiness to apply">
    HIPAA readiness controls can take up to an hour to apply after you accept the agreement.
  </Step>
</Steps>

#### Get help enabling in the Console

If you’re an organization admin, what to do depends on the **HIPAA compliance** card:

* If the **Enable** button is disabled, contact [Anthropic support](https://support.claude.com) or your account team.
* If your company confirmed that the organization doesn’t process PHI, the Claude Console hides the card. Use a separate organization for workloads that process PHI.
* If you can’t see the card for another reason, contact the [Anthropic sales team](https://claude.com/contact-sales). Anthropic executes the BAA and enables HIPAA readiness for your organization.

#### Contact sales (custom BAA)

If your organization requires a negotiated or custom BAA, contact the [Anthropic sales team](https://claude.com/contact-sales). Anthropic executes the BAA and enables HIPAA readiness for your organization.

#### Build with eligible features

Your signed BAA is the official source of truth for which features are covered. Whichever path you use, check your BAA and these sources before you send PHI through a feature:

* The [HIPAA Implementation Guide](https://trust.anthropic.com/resources), which shows what features are covered and gives detailed configuration and compliance requirements
* The [feature eligibility table](https://platform.claude.com/docs/en/manage-claude/api-and-data-retention#feature-eligibility), which shows whether each feature in it is eligible for HIPAA readiness

Also, review the [PHI handling guidelines](https://platform.claude.com/docs/en/manage-claude/api-and-data-retention#phi-handling-guidelines) for features that restrict where PHI can appear.

### HIPAA error handling

For a HIPAA-enabled organization, a `400` error with a message like the following means the request includes features that aren’t eligible under HIPAA readiness:

```json wrap
{
  "type": "error",
  "error": {
    "type": "invalid_request_error",
    "message": "The requested features are not available for HIPAA-configured organizations: code_execution."
  }
}
```

The message names the features that the API refused. Remove them from the request and retry. If a workload that doesn’t require HIPAA readiness needs those features, use a separate organization for it.

A request that succeeds isn’t proof of coverage, so don’t rely on this error to catch features that aren’t covered. To check what your BAA covers before you send PHI, see [Build with eligible features](https://platform.claude.com/docs/en/manage-claude/api-and-data-retention#build-with-eligible-features).
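
To log or surface the refused features, you could read them from the error body. The following minimal sketch matches the wording of the example message, and the function name is hypothetical.

```python
import json

# The message text from the documented example.
HIPAA_PREFIX = (
    "The requested features are not available for HIPAA-configured organizations:"
)


def refused_features(status: int, body: str) -> str:
    """Return the text that names the features in a HIPAA eligibility error, or an empty string."""
    if status != 400:
        return ""
    error = json.loads(body).get("error", {})
    message = error.get("message", "")
    if error.get("type") != "invalid_request_error" or not message.startswith(HIPAA_PREFIX):
        return ""
    return message[len(HIPAA_PREFIX):].strip().rstrip(".")
```

An empty string means only that this error wasn’t recognized. It says nothing about BAA coverage.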

## Model-specific data retention requirements

Covered Models require 30-day data retention unless your organization qualifies to use them with zero data retention. See the [Covered Models support article](https://support.claude.com/en/articles/15425695). The following models are designated Covered Models:

* Claude Fable 5.2, Claude Fable 5.1, and Claude Fable 5
* Claude Mythos 5.2, Claude Mythos 5.1, and Claude Mythos 5
* Claude Opus 5.6

You can use a Covered Model in the following ways:

* **With 30-day retention:** If your organization has a Legacy ZDR arrangement, [enable retention for a workspace](https://platform.claude.com/docs/en/manage-claude/api-and-data-retention#enable-30-day-retention-for-a-workspace).

* **Under EFS ZDR:** Set up [Enterprise Frontier Safeguards](https://platform.claude.com/docs/en/manage-claude/enterprise-frontier-safeguards/overview) if your organization qualifies for it. Don’t send protected health information (PHI) to a workspace that uses EFS.

* **Under Legacy ZDR:** The rule depends on the model:

  * The listed Claude Fable and Claude Mythos models are not available unless expressly authorized by Anthropic.
  * For Claude Opus 5.6, [check whether your organization is eligible](https://platform.claude.com/docs/en/manage-claude/api-and-data-retention#legacy-zdr-eligibility).

A Claude API organization with standard data retention already meets the 30-day requirement.
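
These options can be sketched as a single check on the retention requirement. The retention labels and parameter names are hypothetical, the model names are display names rather than API model IDs, and the sketch doesn’t check whether you have access to the model.

```python
FABLE_AND_MYTHOS = {
    f"Claude {family} {version}"
    for family in ("Fable", "Mythos")
    for version in ("5.2", "5.1", "5")
}
OPUS = "Claude Opus 5.6"
COVERED_MODELS = FABLE_AND_MYTHOS | {OPUS}


def meets_retention_requirement(
    model: str,
    retention: str,  # Hypothetical labels: "30_day", "efs_zdr", or "legacy_zdr".
    *,
    expressly_authorized: bool = False,
    opus_eligible: bool = False,
) -> bool:
    if model not in COVERED_MODELS:
        return True  # The model-specific requirement doesn't apply.
    if retention in ("30_day", "efs_zdr"):
        # Assumption: "efs_zdr" means your EFS setup is approved and in effect.
        return True
    if retention == "legacy_zdr":
        return opus_eligible if model == OPUS else expressly_authorized
    raise ValueError(f"Unknown retention setting: {retention}")
```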

On the Claude API, if your data retention configuration doesn’t meet a Covered Model’s requirement, requests to that model return a 400 `invalid_request_error`:

```json
{
  "type": "error",
  "error": {
    "type": "invalid_request_error",
    "message": "In order to access this model, your organization or workspace must have data retention enabled."
  }
}
```

For Claude Mythos models, the error is a 404 `not_found_error` instead. A 404 can also mean that you don’t have access to the model, so ask your account team to confirm your access before you turn on retention.
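
Because the two errors call for different responses, a client might separate them before suggesting a fix. In the following minimal sketch, the function name and return labels are hypothetical, and matching on message text or on “mythos” in the model name is an assumption that could break if either changes.

```python
import json


def diagnose_retention_error(status: int, body: str, model: str) -> str:
    """Map a failed Covered Model request to a suggested next step."""
    error = json.loads(body).get("error", {})
    error_type = error.get("type")
    # Assumption: this phrase from the documented message is stable.
    mentions_retention = "data retention enabled" in error.get("message", "")
    if status == 400 and error_type == "invalid_request_error" and mentions_retention:
        return "check_retention_settings"
    # Assumption: Claude Mythos model names contain "mythos".
    if status == 404 and error_type == "not_found_error" and "mythos" in model.lower():
        # Ambiguous: retention or access. Confirm access before changing retention.
        return "confirm_access_first"
    return "unrelated"
```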

The 30-day data retention requirement applies wherever Covered Models are offered. On the Claude API (including Claude Platform on AWS), Anthropic handles retained data. On Amazon Bedrock and Google Cloud’s Agent Platform, retained data stays within your cloud provider’s environment; review each platform’s documentation for enablement steps.

An organization that already has Legacy ZDR can [apply for a data retention exemption](https://platform.claude.com/docs/en/manage-claude/enterprise-frontier-safeguards/apply) to use supported Covered Models under Legacy ZDR for internal use. The application covers the Claude API, Claude Platform on AWS, and Claude Models on Google Cloud (Anthropic managed).

### Enable 30-day retention for a workspace

Organizations with a Legacy ZDR arrangement can use [Covered Models](https://platform.claude.com/docs/en/manage-claude/api-and-data-retention#model-specific-data-retention-requirements) in a workspace by enabling 30-day retention for that workspace. The setting covers the workspace’s requests to every model, not only to Covered Models. Other workspaces in the organization keep Legacy ZDR.

In some organizations, such as those approved for Enterprise Frontier Safeguards, the **Standard data retention** option in these steps is named **Anthropic managed**.

<Steps>
  <Step title="Open the workspace’s data retention settings">
    In the Claude Console, go to the [Data retention](https://platform.claude.com/data-controls/retention) page (`platform.claude.com/data-controls/retention`) and select the workspace from the dropdown menu at the top of the page.

    In the default workspace, 30-day retention can also cover [requests from people who didn’t choose a workspace](https://platform.claude.com/docs/en/manage-claude/api-and-data-retention#retention-in-the-default-workspace).
  </Step>

  <Step title="Turn on 30-day data retention">
    <Warning>
      If your [Business Associate Agreement (BAA)](https://support.claude.com/en/articles/15455031) covers protected health information (PHI) only when you use ZDR, don’t send PHI through a workspace with 30-day retention.
    </Warning>

    Select **Standard data retention** (30-day retention) and click **Save**. A confirmation dialog box then asks you to review and accept the terms that apply to data retention for the workspace. Data retention turns on for the workspace only after you accept them.

    To process PHI with a model that requires 30-day retention, contact [Anthropic support](https://support.claude.com) or your account team about a separate [HIPAA-ready organization](https://platform.claude.com/docs/en/manage-claude/api-and-data-retention#hipaa-readiness). Don’t send PHI until they confirm that the organization is ready.
  </Step>

  <Step title="Verify">
    Reload the page and confirm that the workspace has **Standard data retention** selected. Requests to Covered Models from this workspace then succeed.
  </Step>
</Steps>

#### Retention in the default workspace

Some apps allow people to sign in with a Claude Console account without choosing a workspace. Their requests then fall back to the [default workspace](https://platform.claude.com/docs/en/manage-claude/workspaces#how-workspaces-work). If you enable 30-day retention there, it covers those requests too. To avoid retaining those requests, enable 30-day retention for a different workspace instead.

If the Claude Console says that the default workspace’s retention is managed at the organization level, use a different workspace.
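
The following minimal sketch models this fallback for an organization with Legacy ZDR. The workspace names and return labels are hypothetical. The function takes no model argument because the setting covers a workspace’s requests to every model.

```python
from typing import Optional

DEFAULT_WORKSPACE = "default"  # Hypothetical label for the default workspace.


def effective_retention(workspace: Optional[str], retention_enabled: set[str]) -> str:
    """Return the retention that applies to a request."""
    # Requests without a chosen workspace fall back to the default workspace.
    resolved = workspace if workspace is not None else DEFAULT_WORKSPACE
    return "30_day" if resolved in retention_enabled else "legacy_zdr"
```

With retention enabled only for a dedicated workspace, such as `{"covered-models"}`, a request with no workspace resolves to `"legacy_zdr"`. With retention enabled for `{"default"}`, the same request resolves to `"30_day"`.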

### Use Claude Opus 5.6 under Legacy ZDR

A Legacy ZDR arrangement doesn’t make every organization eligible to use Claude Opus 5.6 under Legacy ZDR. This section doesn’t apply to [requests that use EFS](https://platform.claude.com/docs/en/manage-claude/enterprise-frontier-safeguards/overview) or to [apps that use App Attest](https://platform.claude.com/docs/en/manage-claude/app-attest#models-and-data-retention).

Follow the first case that describes you:

* **You run a platform that offers Claude to your own customers:** Ask your account team to confirm your eligibility. You must also accept the Platform Zero Data Retention terms, unless terms that you signed earlier cover the model. See [Check which end customers are eligible](https://platform.claude.com/docs/en/manage-claude/user-profiles/check-eligibility). If your account team confirms that you have only [non-promptable offerings](https://platform.claude.com/docs/en/manage-claude/user-profiles/promptable-offerings), you don’t need the Platform Zero Data Retention terms for those offerings.
* **You use Claude through a cloud provider:** Ask your account team whether you can use the model there with zero data retention. Unless Anthropic has confirmed you’re eligible, use the model with 30-day retention. On Amazon Bedrock, [AWS can also confirm your eligibility](https://platform.claude.com/docs/en/build-with-claude/claude-on-amazon-bedrock-legacy#data-retention). If your Anthropic account team confirms you’re eligible, you don’t need to sign additional terms with Anthropic for your own internal use or for [non-promptable offerings](https://platform.claude.com/docs/en/manage-claude/user-profiles/promptable-offerings). For promptable offerings, you must first accept the Platform Zero Data Retention terms, unless terms you already signed cover the model.
* **You have an Anthropic account team:** Ask them to confirm your eligibility. You can use the model under Legacy ZDR for your own internal use and for [non-promptable offerings](https://platform.claude.com/docs/en/manage-claude/user-profiles/promptable-offerings) once they confirm you’re eligible. You don’t need to sign additional terms for these uses. For promptable offerings, you must first accept the Platform Zero Data Retention terms, unless terms you already signed cover the model.
* **You have no account team:** Unless you already qualify for Enterprise Frontier Safeguards, [apply in the Verification Portal](https://platform.claude.com/docs/en/manage-claude/enterprise-frontier-safeguards/apply). Not every applicant is approved. If you need to apply, your existing arrangement covers the model only after Anthropic approves your application.

Your eligibility might not extend to requests that you make under the Cyber Verification Program. See the [program’s rules for Legacy ZDR](https://platform.claude.com/docs/en/manage-claude/enterprise-frontier-safeguards/cyber-verification-program#legacy-zdr).
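
The order of the cases matters: a platform that also has an account team follows the platform case. The following minimal sketch shows that first-match order and a simplified version of the terms rule from the first three cases. All names and labels are hypothetical, and the sketch doesn’t determine eligibility.

```python
from dataclasses import dataclass


@dataclass(frozen=True)
class Situation:
    """Hypothetical summary of how you use Claude."""
    runs_platform: bool = False
    uses_cloud_provider: bool = False
    has_account_team: bool = False
    qualifies_for_efs: bool = False


def matching_case(situation: Situation) -> str:
    """Return the first case that applies, in the documented order."""
    if situation.runs_platform:
        return "platform"
    if situation.uses_cloud_provider:
        return "cloud_provider"
    if situation.has_account_team:
        return "account_team"
    return "no_application_needed" if situation.qualifies_for_efs else "apply_in_portal"


def needs_platform_terms(promptable_offering: bool, covered_by_signed_terms: bool) -> bool:
    """Simplified rule: assumes your account team has confirmed the offering type."""
    return promptable_offering and not covered_by_signed_terms
```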

## Feature eligibility

The following tables list which Claude API features are eligible for the Legacy ZDR, [Enterprise Frontier Safeguards ZDR (EFS ZDR)](https://platform.claude.com/docs/en/manage-claude/enterprise-frontier-safeguards/overview), and HIPAA readiness arrangements. They group features the same way as the [Features overview](https://platform.claude.com/docs/en/build-with-claude/overview).

Each eligibility column uses three values:

* **Yes:** The feature is fully eligible under the arrangement. For Legacy ZDR, “Yes” applies to a [Covered Model](https://platform.claude.com/docs/en/manage-claude/api-and-data-retention#model-specific-data-retention-requirements) only if your organization qualifies to use that model under Legacy ZDR.

* **Yes (qualified):** Your prompts and Claude’s outputs are not stored, but a bounded technical artifact (named in the Details column) is retained briefly for the feature to function. See [How Anthropic approaches data retention](https://platform.claude.com/docs/en/manage-claude/api-and-data-retention#how-anthropic-approaches-data-retention) for the commitments that govern these features.

* **No:** The feature is not eligible. If your organization has HIPAA readiness enabled, don’t send PHI through a feature marked “No” for HIPAA. The following rules apply unless the Details column says otherwise:

  * Under HIPAA readiness, don’t rely on the API to block the feature. If a request returns a `400` error, see [HIPAA error handling](https://platform.claude.com/docs/en/manage-claude/api-and-data-retention#hipaa-error-handling).
  * Under Legacy ZDR and EFS ZDR, don’t rely on the API to block the feature. Any data that the feature handles falls outside your arrangement and follows the feature’s documented retention policy.
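
The following minimal sketch shows one way to read a table cell under these definitions. The arrangement labels and function name are hypothetical.

```python
from enum import Enum


class Eligibility(Enum):
    YES = "Yes"
    QUALIFIED = "Yes (qualified)"
    NO = "No"


def is_eligible(
    cell: str,
    arrangement: str,  # Hypothetical labels: "legacy_zdr", "efs_zdr", or "hipaa".
    *,
    covered_model: bool = False,
    qualifies_for_model: bool = False,
) -> bool:
    value = Eligibility(cell)  # Raises ValueError for any other text.
    if value is Eligibility.NO:
        return False
    if arrangement == "legacy_zdr" and covered_model:
        # Covered Models require 30-day retention unless your organization qualifies.
        return qualifies_for_model
    return True
```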

For EFS ZDR, the tables cover `api.anthropic.com` only. Under EFS ZDR, “not stored” means not stored by Anthropic: [Sealed Safety Data](https://platform.claude.com/docs/en/manage-claude/enterprise-frontier-safeguards/customer-owned-storage#what-is-stored) goes to your own storage. EFS ZDR applies once your setup takes effect. See [How long changes take](https://platform.claude.com/docs/en/manage-claude/enterprise-frontier-safeguards/faq#how-long-changes-take).

ZDR eligibility is not the same as coverage under your BAA. For example, the web fetch tool is marked “Yes” for ZDR and “No” for HIPAA, and the [HIPAA Implementation Guide](https://trust.anthropic.com/resources) marks it as not covered. A ZDR arrangement doesn’t block such a feature, so a request that succeeds isn’t proof of coverage. Before you send PHI through a feature, check the guide, not only these tables, for what your BAA covers.
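
Because the API might not block an ineligible feature, you could run your own check before sending a request. The following minimal sketch uses a few eligibility values from this page. The feature labels and function name are hypothetical, and `baa_covered` is a set that you would maintain from your BAA and the HIPAA Implementation Guide.

```python
from typing import Iterable, Mapping

# Hypothetical label -> (ZDR eligible, HIPAA eligible). A partial copy that can go stale.
ELIGIBILITY = {
    "advisor": (True, False),
    "agent_skills": (False, False),
    "batch_processing": (False, False),
    "browser_use": (True, False),
    "web_fetch": (True, False),
}


def blocked_features(
    features: Iterable[str],
    *,
    requires_zdr: bool,
    contains_phi: bool,
    baa_covered: frozenset[str] = frozenset(),
    table: Mapping[str, tuple[bool, bool]] = ELIGIBILITY,
) -> list[str]:
    """Return the features that should stop the request from being sent."""
    blocked = []
    for feature in features:
        # Unknown features are treated as ineligible under both arrangements.
        zdr_ok, hipaa_ok = table.get(feature, (False, False))
        fails_zdr = requires_zdr and not zdr_ok
        # PHI needs both the table entry and your own BAA check.
        fails_phi = contains_phi and not (hipaa_ok and feature in baa_covered)
        if fails_zdr or fails_phi:
            blocked.append(feature)
    return blocked
```

In this sketch, `web_fetch` passes a ZDR-only check and is blocked as soon as the request contains PHI.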

### Platform features

This section lists features that relate to both the [Messages API](https://platform.claude.com/docs/en/build-with-claude/working-with-messages) and [Claude Managed Agents](https://platform.claude.com/docs/en/managed-agents/overview), although some are available in only one of the two. The table gives each feature’s eligibility in the Messages API. In Claude Managed Agents, no feature is eligible for Legacy ZDR or HIPAA readiness, except for self-hosted Managed Agents under Legacy ZDR. See the Claude Managed Agents row under [Managed Agents features](https://platform.claude.com/docs/en/manage-claude/api-and-data-retention#managed-agents-features).

| Feature | Endpoint | ZDR eligible (Legacy and EFS) | HIPAA eligible | Details |
| :---- | :---- | :---- | :---- | :---- |
| [Advisor tool](https://platform.claude.com/docs/en/agents-and-tools/tool-use/advisor-tool) | `/v1/messages` with `advisor` tool | Yes | No | Advisor model output is returned in the API response; nothing is stored server-side after the response. |
| [Agent Skills](https://platform.claude.com/docs/en/agents-and-tools/agent-skills/overview) | `/v1/skills`, `/v1/messages` with `skills` | No | No | Skill data is retained according to standard policy. [Learn more](https://platform.claude.com/docs/en/agents-and-tools/agent-skills/overview#data-retention) |
| [Batch processing](https://platform.claude.com/docs/en/build-with-claude/batch-processing) | `/v1/messages/batches` | No | No | Asynchronous processing requires storage; data is retained for 29 days. [Learn more](https://platform.claude.com/docs/en/build-with-claude/batch-processing#data-retention). Under EFS ZDR or with Anthropic Human Review off, the Batch API refuses new batches for some organizations. [Learn more](https://platform.claude.com/docs/en/manage-claude/enterprise-frontier-safeguards/human-review-and-access-transparency#turn-off-anthropic-human-review) |
| [Browser use tool](https://platform.claude.com/docs/en/agents-and-tools/tool-use/browser-use-tool) | `/v1/messages` with `browser` toolset | Yes | No | Client-side tool. Anthropic does not run browser actions or retain page content beyond standard API handling. [Learn more](https://platform.claude.com/docs/en/agents-and-tools/tool-use/browser-use-tool#data-retention). The tool is not covered under HIPAA readiness, but requests that include it are not blocked. |
| [Citations](https://platform.claude.com/docs/en/build-with-claude/citations) | `/v1/messages` | Yes | Yes |  |
| [Computer use tool](https://platform.claude.com/docs/en/agents-and-tools/tool-use/computer-use-tool) | `/v1/messages` with `computer` toolset or tool | Yes | Yes | Client-side tool. Screenshots and files are captured and stored in your environment, not by Anthropic. [Learn more](https://platform.claude.com/docs/en/agents-and-tools/tool-use/computer-use-tool#data-retention) |
| [Data residency](https://platform.claude.com/docs/en/manage-claude/data-residency) | `/v1/messages` with `inference_geo` | Yes | Yes |  |
| [Effort](https://platform.claude.com/docs/en/build-with-claude/effort) | `/v1/messages` with `effort` | Yes | Yes |  |
| [Fast mode](https://platform.claude.com/docs/en/build-with-claude/fast-mode) | `/v1/messages` with `speed: "fast"` | Yes | Yes | Same Messages API endpoint with faster inference. ZDR applies regardless of speed setting. |
| [Files API](https://platform.claude.com/docs/en/build-with-claude/files) | `/v1/files` | No | No | Files are retained until they are explicitly deleted or reach their configured expiration. [Learn more](https://platform.claude.com/docs/en/build-with-claude/files#data-retention) |
| [MCP connector](https://platform.claude.com/docs/en/agents-and-tools/mcp-connector) | `/v1/messages` with `mcp_servers` | No | No | Data is retained according to standard policy. [Learn more](https://platform.claude.com/docs/en/agents-and-tools/mcp-connector#data-retention) |
| [MCP tunnels](https://platform.claude.com/docs/en/agents-and-tools/mcp-tunnels/claude-platform/overview) | `/v1/tunnels` | No | No | Research preview. The Security model section of the MCP tunnels on Claude Platform page describes the data-flow boundary and subprocessor details. |
| [Mid-conversation system messages](https://platform.claude.com/docs/en/build-with-claude/mid-conversation-system-messages) | `/v1/messages` with `role: "system"` messages | Yes | Yes | Request-shape capability of the Messages API; mid-conversation system messages flow through the standard inference path and nothing is stored server-side after the response. |
| [PDF support](https://platform.claude.com/docs/en/build-with-claude/pdf-support) | `/v1/messages` | Yes | Yes | HIPAA eligibility applies to PDFs sent inline through the Messages API, not through the Files API. |
| [Programmatic tool calling](https://platform.claude.com/docs/en/agents-and-tools/tool-use/programmatic-tool-calling) | `/v1/messages` with `code_execution` tool | No | No | Built on code execution containers; data is retained for up to 30 days. [Learn more](https://platform.claude.com/docs/en/agents-and-tools/tool-use/programmatic-tool-calling#data-retention) |
| [Prompt caching](https://platform.claude.com/docs/en/build-with-claude/prompt-caching) | `/v1/messages` | Yes | Yes | Your prompts and Claude’s outputs are not stored. KV cache representations and cryptographic hashes are held in memory for the cache TTL and promptly deleted after expiry. [Learn more](https://platform.claude.com/docs/en/build-with-claude/prompt-caching#data-retention) |
| ↳ [Cache diagnostics](https://platform.claude.com/docs/en/build-with-claude/cache-diagnostics) | `/v1/messages` with `diagnostics` | Yes (qualified) | No | Your prompts and Claude’s outputs are not stored. A fingerprint of cryptographic hashes and token-count estimates is retained briefly to allow comparison against the next request. [Learn more](https://platform.claude.com/docs/en/build-with-claude/cache-diagnostics#data-retention) |
| [Search results](https://platform.claude.com/docs/en/build-with-claude/search-results) | `/v1/messages` with `search_results` source | Yes | Yes |  |
| [Structured outputs](https://platform.claude.com/docs/en/build-with-claude/structured-outputs) | `/v1/messages` | Yes (qualified) | Yes | Your prompts and Claude’s outputs are not stored. Only the JSON schema is cached, for up to 24 hours after its last use. This also covers strict tool use (`strict: true` on tools), which uses the same grammar pipeline. [Learn more](https://platform.claude.com/docs/en/build-with-claude/structured-outputs#data-retention). Under EFS ZDR, a customer-managed key turns off structured outputs with Claude Fable and Claude Mythos models. [Learn more](https://platform.claude.com/docs/en/manage-claude/cmek-coverage-claude-platform#turned-off-or-changed). PHI must not be included in JSON schema definitions; see [PHI handling guidelines](https://platform.claude.com/docs/en/manage-claude/api-and-data-retention#phi-handling-guidelines). |
| [Thinking](https://platform.claude.com/docs/en/build-with-claude/thinking) | `/v1/messages` with `thinking` | Yes | Yes | Thinking titles aren’t HIPAA eligible. A request from a HIPAA-enabled organization that sends the `thinking-display-titles-2026-12-01` beta header returns a `400` error. |
| ↳ [Adaptive thinking](https://platform.claude.com/docs/en/build-with-claude/thinking/adaptive) | `/v1/messages` | Yes | Yes |  |
| ↳ [Thinking titles](https://platform.claude.com/docs/en/build-with-claude/thinking/titles) | `/v1/messages` with `display: "titles"` | Yes | No | A request from a HIPAA-enabled organization that sends the `thinking-display-titles-2026-12-01` beta header returns a `400` error. |
| [Threshold compaction](https://platform.claude.com/docs/en/build-with-claude/compaction-threshold) | `/v1/messages` with `context_management` | Yes | No | Server-side compaction results are returned in the API response and round-tripped statelessly. |
| [Token counting](https://platform.claude.com/docs/en/build-with-claude/token-counting) | `/v1/messages/count_tokens` | Yes | Yes | Count tokens before sending requests. |
| [Tool search tool](https://platform.claude.com/docs/en/agents-and-tools/tool-use/tool-search-tool) | `/v1/messages` with `tool_search` tool | Yes | No | Server-side tool run by Anthropic; the tool definitions in the request are searched in memory per call and nothing is stored after the response. |
| [Web fetch tool](https://platform.claude.com/docs/en/agents-and-tools/tool-use/web-fetch-tool) | `/v1/messages` with `web_fetch` tool | Yes | No | `web_fetch_20260209` and later versions are not eligible for Legacy ZDR or EFS ZDR by default because they use dynamic filtering. To turn off dynamic filtering, set `"allowed_callers": ["direct"]` on the tool. Fetched web content is returned in the API response. Website publishers might retain request data (such as fetched URLs and request metadata) according to their own policies. [Learn more](https://platform.claude.com/docs/en/agents-and-tools/tool-use/server-tools#zdr-and-allowed-callers) |
| ↳ [Dynamic filtering](https://platform.claude.com/docs/en/agents-and-tools/tool-use/web-fetch-tool#dynamic-filtering) | `/v1/messages` with `web_fetch_20260209` or later | No | No | Relies on code execution. [Learn more](https://platform.claude.com/docs/en/agents-and-tools/tool-use/code-execution-tool#data-retention) |
| [Web search tool](https://platform.claude.com/docs/en/agents-and-tools/tool-use/web-search-tool) | `/v1/messages` with `web_search` tool | Yes | Yes | `web_search_20260209` and later versions are not eligible for Legacy ZDR, EFS ZDR, or HIPAA readiness by default because they use dynamic filtering. To turn off dynamic filtering, set `"allowed_callers": ["direct"]` on the tool. Real-time web search results are returned in the API response. [Learn more](https://platform.claude.com/docs/en/agents-and-tools/tool-use/server-tools#zdr-and-allowed-callers) |
| ↳ [Dynamic filtering](https://platform.claude.com/docs/en/agents-and-tools/tool-use/web-search-tool#dynamic-filtering) | `/v1/messages` with `web_search_20260209` or later | No | No | Relies on code execution. [Learn more](https://platform.claude.com/docs/en/agents-and-tools/tool-use/code-execution-tool#data-retention) |
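
The web fetch and web search rows say to set `"allowed_callers": ["direct"]` to turn off dynamic filtering. The following is a minimal sketch that applies this setting to a `tools` list before the request is sent. It assumes each server tool carries its version in a `type` string such as `web_fetch_20260209`. The `disable_dynamic_filtering` helper and the `lookup_order` tool are hypothetical.

```python
# First tool version that uses dynamic filtering by default, per the table above.
DYNAMIC_FILTERING_SINCE = 20260209


def disable_dynamic_filtering(tools):
    """Hypothetical helper: return a new list with dynamic filtering turned off."""
    result = []
    for tool in tools:
        # Assumption: "web_fetch_20260209" splits into a family and a date version.
        family, _, version = tool.get("type", "").rpartition("_")
        if (
            family in ("web_fetch", "web_search")
            and version.isdigit()
            and int(version) >= DYNAMIC_FILTERING_SINCE
        ):
            # Copy the definition so the caller's dict is not modified.
            tool = {**tool, "allowed_callers": ["direct"]}
        result.append(tool)
    return result


tools = [
    {"type": "web_fetch_20260209", "name": "web_fetch"},
    {"type": "web_search_20260209", "name": "web_search"},
    # Hypothetical custom tool with no "type"; it is passed through unchanged.
    {"name": "lookup_order", "input_schema": {"type": "object"}},
]
safe_tools = disable_dynamic_filtering(tools)
print(safe_tools[0]["allowed_callers"])  # ['direct']
```

Turning off dynamic filtering doesn’t make the web fetch tool HIPAA eligible; its row is marked “No” for HIPAA either way.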

### Messages API features

| Feature | Endpoint | ZDR eligible (Legacy and EFS) | HIPAA eligible | Details |
| :---- | :---- | :---- | :---- | :---- |
| [Async tools](https://platform.claude.com/docs/en/agents-and-tools/tool-use/async-tools) | `/v1/messages` with the wait tool or `status: "running"` tool results | Yes | No | Without a message thread, async tools add no storage of their own. On a message thread, which isn’t ZDR eligible, the thread’s own retention applies to the whole conversation, running calls included. |
| [Bash tool](https://platform.claude.com/docs/en/agents-and-tools/tool-use/bash-tool) | `/v1/messages` with `bash` tool | Yes | Yes | Client-side tool run in your environment. |
| [Code execution tool](https://platform.claude.com/docs/en/agents-and-tools/tool-use/code-execution-tool) | `/v1/messages` with `code_execution` tool | No | No | Container data is retained for up to 30 days. [Learn more](https://platform.claude.com/docs/en/agents-and-tools/tool-use/code-execution-tool#data-retention) |
| [Context editing](https://platform.claude.com/docs/en/build-with-claude/context-editing) | `/v1/messages` with `context_management` | Yes | No | Context edits (tool use clearing and thinking clearing) are applied in real time. |
| [Fine-grained tool streaming](https://platform.claude.com/docs/en/agents-and-tools/tool-use/fine-grained-tool-streaming) | `/v1/messages` | Yes | Yes |  |
| [Memory tool](https://platform.claude.com/docs/en/agents-and-tools/tool-use/memory-tool) | `/v1/messages` with `memory` tool | Yes | Yes | Client-side memory storage where you control data retention. |
| [Message threads](https://platform.claude.com/docs/en/build-with-claude/message-threads) | `/v1/messages` with `thread` | No | No | A thread’s contents (the conversation, system prompt, and tools) are held in memory, encrypted under a server-managed key, never written to durable storage, and deleted no more than 1 hour after the thread’s last use. Using this feature does not affect your use of ZDR-eligible features. [Learn more](https://platform.claude.com/docs/en/build-with-claude/message-threads#data-retention). Under Legacy ZDR and EFS ZDR, the API blocks some requests that include `thread` and returns a `400` `thread_unsupported_request` error. In that case, send the full conversation without `thread` instead. |
| [Messages API](https://platform.claude.com/docs/en/build-with-claude/working-with-messages) | `/v1/messages` | Yes | Yes | Standard API calls for generating Claude responses. |
| [Text editor tool](https://platform.claude.com/docs/en/agents-and-tools/tool-use/text-editor-tool) | `/v1/messages` with `text_editor` tool | Yes | Yes | Client-side tool run in your environment. |
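
The message threads row describes a fallback: when the API rejects a request with `thread_unsupported_request`, resend the full conversation without `thread`. The following is a minimal sketch of that control flow. `ApiError`, `send_message`, `fake_send`, and the placeholder `thread` value are hypothetical stand-ins; how your client exposes the status and error code depends on the SDK you use.

```python
class ApiError(Exception):
    """Hypothetical error type carrying the HTTP status and error code."""

    def __init__(self, status, code):
        super().__init__(f"{status} {code}")
        self.status = status
        self.code = code


def send_message(send, full_request, thread_request=None):
    """Try thread_request if given; otherwise, or on rejection, send full_request."""
    if thread_request is None:
        return send(full_request)
    try:
        return send(thread_request)
    except ApiError as err:
        # Only this specific rejection triggers the fallback.
        if (err.status, err.code) != (400, "thread_unsupported_request"):
            raise
        return send(full_request)


def fake_send(request):
    """Hypothetical transport that rejects any request containing `thread`."""
    if "thread" in request:
        raise ApiError(400, "thread_unsupported_request")
    return len(request["messages"])


history = [
    {"role": "user", "content": "Hello"},
    {"role": "assistant", "content": "Hi"},
    {"role": "user", "content": "Summarize our chat"},
]
# full_request must also carry any system prompt and tools the thread held.
full_request = {"messages": history}
thread_request = {"thread": "PLACEHOLDER", "messages": history[-1:]}
print(send_message(fake_send, full_request, thread_request))  # 3
```

The API blocks only some requests that include `thread`, so the fallback alone doesn’t keep data inside a ZDR arrangement. To stay inside it, omit `thread_request` and always send the full conversation.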

### Managed Agents features

| Feature | Endpoint | ZDR eligible (Legacy and EFS) | HIPAA eligible | Details |
| :---- | :---- | :---- | :---- | :---- |
| [Claude Managed Agents](https://platform.claude.com/docs/en/managed-agents/overview) | `/v1/agents`, `/v1/sessions`, `/v1/environments` | No | No | Not eligible for ZDR, except for self-hosted Managed Agents under Legacy ZDR. Sessions are stateful resources; transcripts persist until you delete them. [Learn more](https://platform.claude.com/docs/en/managed-agents/self-hosted-data-and-access#how-long-data-is-kept). Under EFS ZDR or with Anthropic Human Review off, Anthropic’s Claude Managed Agents service runs sessions only in some workspaces. [Learn more](https://platform.claude.com/docs/en/manage-claude/enterprise-frontier-safeguards/human-review-and-access-transparency#managed-agents-limits). Not eligible for HIPAA readiness. This row applies to all Managed Agents sub-features. |
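
The row above has a single exception, which can be easy to miss next to the “No” in the ZDR column. The following sketch restates the rule as a check. The function name and the arrangement labels are hypothetical, not API values.

```python
# Hypothetical labels for the three data handling arrangements.
ARRANGEMENTS = ("legacy_zdr", "efs_zdr", "hipaa")


def managed_agents_eligible(arrangement, self_hosted):
    """Return True only for self-hosted Managed Agents under Legacy ZDR."""
    if arrangement not in ARRANGEMENTS:
        raise ValueError(f"unknown arrangement: {arrangement}")
    return arrangement == "legacy_zdr" and self_hosted


# List every (arrangement, self_hosted) pair that passes the check.
eligible = [
    (arrangement, self_hosted)
    for arrangement in ARRANGEMENTS
    for self_hosted in (True, False)
    if managed_agents_eligible(arrangement, self_hosted)
]
print(eligible)  # [('legacy_zdr', True)]
```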

### Other features

| Feature | Endpoint | ZDR eligible (Legacy and EFS) | HIPAA eligible | Details |
| :---- | :---- | :---- | :---- | :---- |
| [1M token context window](https://platform.claude.com/docs/en/build-with-claude/context-windows) | `/v1/messages` | Yes | Yes |  |
| [OpenTelemetry export](https://platform.claude.com/docs/en/manage-claude/opentelemetry) | `/v1/messages` | Yes | No | Spans have the same ZDR eligibility as the feature that produces them. HIPAA-enabled organizations can export metadata. SDK spans go directly from your environment to your exporter. After delivery, the service that you chose holds the data outside Anthropic, under its own retention and access controls. |
| [User profiles](https://platform.claude.com/docs/en/manage-claude/user-profiles) | `/v1/user_profiles` | No | No | Profiles are metadata about your end customers and don’t contain prompts or outputs. The profile data you send is retained according to standard policy until you delete the profile. HIPAA-enabled organizations can use user profiles, but the user profiles API is not a HIPAA-eligible service and PHI must not be included in the profile data you send. See [What a profile contains and how Anthropic uses it](https://platform.claude.com/docs/en/manage-claude/user-profiles#what-a-profile-contains-and-how-anthropic-uses-it). |
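
Because profile data must not include PHI, one option is to build it from an allowlist instead of forwarding a whole customer record. The following is a minimal sketch. All field names and the `build_profile_data` helper are hypothetical and don’t reflect the user profiles API schema.

```python
# Hypothetical fields that your own review has cleared as free of PHI.
ALLOWED_FIELDS = frozenset({"customer_ref", "plan_tier"})


def build_profile_data(record):
    """Copy only allowlisted fields; every other field is dropped."""
    return {key: value for key, value in record.items() if key in ALLOWED_FIELDS}


# Hypothetical internal record with a field that must not be sent.
record = {"customer_ref": "c-001", "plan_tier": "basic", "clinical_notes": "..."}
print(build_profile_data(record))  # {'customer_ref': 'c-001', 'plan_tier': 'basic'}
```

An allowlist drops new fields by default, but it doesn’t inspect values. You still need to confirm that the allowed fields never hold PHI.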

## Retention regardless of arrangement

Even with ZDR or HIPAA arrangements in place, Anthropic may retain data where required by law or where it has been flagged by Anthropic’s automated trust and safety systems. As a result, if a chat or session is flagged, Anthropic may retain inputs and outputs for up to 2 years.

## Frequently asked questions

<AccordionGroup>
  <Accordion title="How do I know if my organization has a Legacy ZDR arrangement?">
    Check your contract terms or contact your Anthropic account representative to confirm whether a Legacy ZDR arrangement is in place.
  </Accordion>

  <Accordion title="Can I use ZDR-eligible (qualified) features under my Legacy ZDR arrangement?">
    Yes. These features retain a minimal, documented set of technical data, not your prompts or Claude’s outputs. See the [feature eligibility table](https://platform.claude.com/docs/en/manage-claude/api-and-data-retention#feature-eligibility) legend for what “Yes (qualified)” means and [How Anthropic approaches data retention](https://platform.claude.com/docs/en/manage-claude/api-and-data-retention#how-anthropic-approaches-data-retention) for the commitments that govern these features.
  </Accordion>

  <Accordion title="What happens if I use a feature marked &#x22;No&#x22; under Legacy ZDR?">
    Nothing blocks the request unless the [feature eligibility table](https://platform.claude.com/docs/en/manage-claude/api-and-data-retention#feature-eligibility) says otherwise. Features marked “No” for Legacy ZDR are fundamentally stateful: the Batch API stores your jobs, the Files API stores your files, and code execution runs in persistent containers. Data for these features is retained according to the feature’s documented policy. Using them is a choice to step outside your Legacy ZDR arrangement for that specific data.
  </Accordion>

  <Accordion title="Can I request deletion of data from features that are not ZDR-eligible?">
    Contact your Anthropic account representative to discuss deletion options for non-ZDR features.
  </Accordion>

  <Accordion title="How does HIPAA readiness differ from ZDR?">
    ZDR prevents customer prompts and responses from being stored at rest after the API response is returned, except where needed to comply with law or combat misuse. Under [HIPAA readiness](https://platform.claude.com/docs/en/manage-claude/api-and-data-retention#hipaa-readiness), data can be retained with safeguards that protect PHI. The two arrangements cover different feature sets. See the [feature eligibility table](https://platform.claude.com/docs/en/manage-claude/api-and-data-retention#feature-eligibility).
  </Accordion>

  <Accordion title="Do I still need ZDR if I have HIPAA readiness?">
    No. HIPAA-ready API access is designed as an alternative to ZDR for organizations handling PHI. With HIPAA readiness enabled, you get access to supported API features while maintaining the privacy and security protections that HIPAA requires.
  </Accordion>

  <Accordion title="What happens if I use a non-eligible feature under HIPAA?">
    The feature remains outside HIPAA readiness, even if the request succeeds, so don’t send PHI through it. If the request returns a `400` error, see [HIPAA error handling](https://platform.claude.com/docs/en/manage-claude/api-and-data-retention#hipaa-error-handling).
  </Accordion>

  <Accordion title="Can I use the same organization for HIPAA and non-HIPAA workloads?">
    No. HIPAA readiness is enforced at the organization level, so your non-HIPAA workloads might get the `400` error that [HIPAA error handling](https://platform.claude.com/docs/en/manage-claude/api-and-data-retention#hipaa-error-handling) describes. Use a separate organization for workloads that do not require HIPAA readiness.
  </Accordion>

  <Accordion title="How do I request HIPAA-ready API access?">
    Eligible organizations can enable HIPAA readiness directly in the Claude Console: an organization admin reviews and executes Anthropic’s standard BAA on the [Data privacy](https://platform.claude.com/data-controls/privacy) page (`platform.claude.com/data-controls/privacy`). If you can’t open that page or find the option, ask an organization admin to enable HIPAA readiness for you. For the steps, see [Getting started with HIPAA readiness](https://platform.claude.com/docs/en/manage-claude/api-and-data-retention#getting-started-with-hipaa-readiness). If your organization requires a negotiated BAA, contact the [Anthropic sales team](https://claude.com/contact-sales). If an organization admin can’t enable HIPAA readiness in the Console, see [Get help enabling in the Console](https://platform.claude.com/docs/en/manage-claude/api-and-data-retention#get-help-enabling-in-the-console).
  </Accordion>

  <Accordion title="Does this apply to Amazon Bedrock or Google Cloud?">
    It depends on who the data processor is:

    * **[Claude Models on Google Cloud (Anthropic managed)](https://platform.claude.com/docs/en/build-with-claude/claude-models-on-google-cloud/anthropic-managed):** Anthropic is the data processor, and the data retention policy is the same as for the first-party Claude API. ZDR is available on request. HIPAA readiness is also available. For its requirements, see [HIPAA readiness on Claude Models on Google Cloud (Anthropic managed)](https://platform.claude.com/docs/en/build-with-claude/claude-models-on-google-cloud/anthropic-managed#hipaa-readiness).
    * **Claude Models on Google Cloud (Google managed) and Amazon Bedrock:** The cloud provider is the data processor. Refer to those platforms’ data retention and compliance policies for their equivalent controls.
  </Accordion>

  <Accordion title="Is Claude Platform on AWS eligible for ZDR or HIPAA readiness?">
    Claude Platform on AWS follows the same data retention policy as the first-party Claude API. ZDR is available on request; contact your Anthropic account representative to enable it. HIPAA readiness is also available. For its requirements, see [HIPAA readiness on Claude Platform on AWS](https://platform.claude.com/docs/en/build-with-claude/claude-platform-on-aws#hipaa-readiness).
  </Accordion>

  <Accordion title="Is Claude Code eligible for ZDR?">
    Claude Code is eligible for ZDR under two separate offerings:

    * **API keys:** Claude Code used with pay-as-you-go API keys from a Commercial organization is covered when that organization has a Legacy ZDR arrangement for the Claude API, which this page describes.
    * **Claude Enterprise:** Claude Code used through Claude Enterprise is covered by a separate offering, ZDR for Claude Code on Claude Enterprise, when Anthropic has enabled it for the organization.

    ZDR is enabled per organization. It does not automatically apply to new organizations created under the same account; your account team must enable it separately for each one.

    If you have metrics logging enabled in Claude Code, productivity data (such as usage statistics) is exempt from ZDR and may be retained.

    For full details on ZDR for Claude Code on Claude Enterprise, including disabled features and how to request enablement, see the [Claude Code ZDR documentation](https://code.claude.com/docs/en/zero-data-retention). That documentation applies to Claude Enterprise organizations only and does not describe the Legacy ZDR arrangement for the Claude API.
  </Accordion>

  <Accordion title="Does Claude for Excel support ZDR?">
    No, Claude for Excel is not currently ZDR-eligible.
  </Accordion>

  <Accordion title="How do I request ZDR?">
    On the Claude API, contact the [Anthropic sales team](https://claude.com/contact-sales). For other platforms, see [Legacy zero data retention (Legacy ZDR)](https://platform.claude.com/docs/en/manage-claude/api-and-data-retention#zero-data-retention-zdr-scope).
  </Accordion>
</AccordionGroup>
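
Because HIPAA readiness is enforced at the organization level, an application that runs both kinds of workload might route each request to the API key of the matching organization. The following is a minimal sketch. The environment variable names and the `api_key_for` helper are hypothetical.

```python
import os

# Hypothetical variable names, one per organization.
HIPAA_KEY_VAR = "HIPAA_ORG_API_KEY"
GENERAL_KEY_VAR = "GENERAL_ORG_API_KEY"


def api_key_for(contains_phi, env=os.environ):
    """Return the API key of the organization that should handle the workload."""
    name = HIPAA_KEY_VAR if contains_phi else GENERAL_KEY_VAR
    key = env.get(name)
    if not key:
        # Fail instead of falling back to the other organization's key.
        raise RuntimeError(f"{name} is not set")
    return key


# Placeholder values so the example runs without real credentials.
demo_env = {HIPAA_KEY_VAR: "hipaa-key", GENERAL_KEY_VAR: "general-key"}
print(api_key_for(True, demo_env))   # hipaa-key
print(api_key_for(False, demo_env))  # general-key
```

Raising an error when a key is missing keeps PHI from being sent through the organization that doesn’t have HIPAA readiness enabled.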

## Related resources

* [Privacy Policy](https://www.anthropic.com/legal/privacy)
* [Enterprise Frontier Safeguards](https://platform.claude.com/docs/en/manage-claude/enterprise-frontier-safeguards/overview)
* [Structured outputs](https://platform.claude.com/docs/en/build-with-claude/structured-outputs)
* [Prompt caching](https://platform.claude.com/docs/en/build-with-claude/prompt-caching)
* [Batch processing](https://platform.claude.com/docs/en/build-with-claude/batch-processing)
* [Files API reference](https://platform.claude.com/docs/en/api/files/upload)
* [Trust Center](https://trust.anthropic.com/resources)