---
title: Data handling on Claude in Microsoft Foundry
url: https://platform.claude.com/docs/en/manage-claude/microsoft-foundry-data-handling
description: Data use terms, account identifiers, retention settings, legacy zero data retention, and HIPAA readiness for calls to Claude through Microsoft Foundry.
---

This page covers calls to Claude through [Microsoft Foundry](https://platform.claude.com/docs/en/build-with-claude/claude-in-microsoft-foundry) under both hosting options: Hosted on Azure and Hosted on Anthropic. For where inference runs under each option and where Hosted on Azure stores data, see [Hosting options for Claude in Microsoft Foundry](https://platform.claude.com/docs/en/build-with-claude/claude-in-microsoft-foundry#hosting-options).

For the data handling arrangements that Anthropic offers, such as legacy zero data retention (Legacy ZDR), and the features each one covers, see [API and data retention](https://platform.claude.com/docs/en/manage-claude/api-and-data-retention).

## Data use terms

Anthropic’s [data use terms](https://www.anthropic.com/legal) apply to these calls, and Microsoft’s terms also apply to your use of Foundry.

For Anthropic’s data use terms, see the [Commercial Terms of Service](https://www.anthropic.com/legal/commercial-terms) and the [Data Processing Addendum](https://www.anthropic.com/legal/data-processing-addendum). If you negotiated an agreement with Anthropic that covers Foundry, see that agreement instead.

## Account identifiers

On each Microsoft Foundry call, Microsoft sends Anthropic identifiers for your Azure account. These include identifiers for the tenant, the subscription, and the Foundry resource that received the call.
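
To see which of your own values these identifiers correspond to, you can read the subscription and resource name from a resource’s Azure resource ID. The following is a minimal sketch. It assumes the standard Azure resource ID layout for a top-level resource. The `AccountIds` and `account_ids` names and all sample values are hypothetical, and the sketch doesn’t show the format in which Microsoft sends the identifiers.

```python
from dataclasses import dataclass


@dataclass(frozen=True)
class AccountIds:
    """Hypothetical record of the three identifiers."""

    tenant_id: str
    subscription_id: str
    resource_name: str


def account_ids(tenant_id: str, resource_id: str) -> AccountIds:
    """Hypothetical helper: read identifiers from an Azure resource ID."""
    # Assumed layout (8 segments):
    # /subscriptions/{id}/resourceGroups/{group}/providers/{namespace}/{type}/{name}
    parts = resource_id.strip("/").split("/")
    if len(parts) != 8 or parts[0].lower() != "subscriptions":
        raise ValueError(f"unexpected resource ID: {resource_id}")
    # The tenant isn't part of this layout, so the caller supplies it.
    return AccountIds(tenant_id, parts[1], parts[7])


# Placeholder values, not real identifiers.
ids = account_ids(
    "example-tenant",
    "/subscriptions/example-sub/resourceGroups/example-group"
    "/providers/Microsoft.CognitiveServices/accounts/example-foundry",
)
print(ids.subscription_id, ids.resource_name)  # example-sub example-foundry
```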

## Retention settings

Anthropic configures what it retains from Foundry calls separately for each Azure subscription. To ask about a subscription’s retention settings, contact either your Anthropic account team or your Microsoft seller.

If you also have a Claude Console organization, its data retention settings, including any kind of zero data retention (ZDR), don’t apply to Foundry calls.
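
Because the settings are per subscription, it can help to list the subscriptions you still need to ask about. The following is a minimal sketch, assuming you keep your own map of Foundry resources to subscriptions. The function name and sample data are hypothetical, and nothing here queries Anthropic or Azure.

```python
def subscriptions_to_ask_about(
    resource_to_subscription: dict[str, str], confirmed: set[str]
) -> list[str]:
    """Hypothetical helper: subscriptions whose settings you haven't confirmed."""
    # A set collapses resources that share a subscription into one entry.
    # Claude Console settings aren't an input, because they don't apply here.
    return sorted(set(resource_to_subscription.values()) - confirmed)


# Assumed inventory that you maintain yourself (placeholder names).
inventory = {
    "foundry-chat": "sub-prod",
    "foundry-batch": "sub-prod",
    "foundry-test": "sub-dev",
}
print(subscriptions_to_ask_about(inventory, confirmed={"sub-prod"}))  # ['sub-dev']
```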

For what Anthropic can retain under any arrangement, see [Retention regardless of arrangement](https://platform.claude.com/docs/en/manage-claude/api-and-data-retention#retention-regardless-of-arrangement).

## Legacy zero data retention

On Foundry, [Legacy ZDR](https://platform.claude.com/docs/en/manage-claude/api-and-data-retention#zero-data-retention-zdr-scope) is available under both hosting options to eligible customers, on request and subject to Anthropic’s approval. To request it, contact either your Anthropic account team or your Microsoft seller. Here’s how Legacy ZDR applies to these calls:

* **Where it’s enabled:** Legacy ZDR is off unless Anthropic has enabled it for your Azure subscription. ZDR enabled on a Claude Console organization or on another Azure subscription doesn’t carry over.
* **What it covers:** Legacy ZDR covers the features that the [feature eligibility table](https://platform.claude.com/docs/en/manage-claude/api-and-data-retention#feature-eligibility) marks as eligible. To check which of them Microsoft Foundry offers, see [Feature support on Claude in Microsoft Foundry](https://platform.claude.com/docs/en/build-with-claude/claude-in-microsoft-foundry#feature-support). For exclusions, see [What Legacy ZDR does not cover](https://platform.claude.com/docs/en/manage-claude/api-and-data-retention#what-zdr-does-not-cover).
* **[Self-hosted Claude Managed Agents](https://platform.claude.com/docs/en/managed-agents/self-hosted):** If Legacy ZDR is enabled for the subscription that holds your Foundry resource, it covers your server’s model calls in the same way as other Foundry calls.
* **[Covered Models](https://platform.claude.com/docs/en/manage-claude/api-and-data-retention#model-specific-data-retention-requirements):** These models require 30-day data retention unless you qualify to use them with zero data retention. Even if your subscription has Legacy ZDR, ask your Anthropic account team whether you qualify. To use these models on Foundry with 30-day retention, follow the [Data retention practices for Covered Models](https://support.claude.com/en/articles/15425996-data-retention-practices-for-covered-models) support article, not the [Claude Console steps](https://platform.claude.com/docs/en/manage-claude/api-and-data-retention#enable-30-day-retention-for-a-workspace).
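
The conditions above can be sketched as a single check against your own records. This is a simplified model, not an Anthropic API. The `ZdrRecords` and `legacy_zdr_covers` names and the subscription, feature, and model names are hypothetical. It assumes you fill in the records from your account team’s answers and the linked tables, and it treats qualifying for a Covered Model as an extra condition on top of Legacy ZDR.

```python
from dataclasses import dataclass


@dataclass(frozen=True)
class ZdrRecords:
    """Hypothetical records that you maintain yourself."""

    zdr_subscriptions: frozenset[str]  # Where Anthropic enabled Legacy ZDR
    eligible_features: frozenset[str]  # Marked eligible and not excluded
    covered_models: frozenset[str]  # Models that require 30-day retention
    qualified_models: frozenset[str]  # Covered Models you qualify to use with ZDR


def legacy_zdr_covers(
    records: ZdrRecords, subscription: str, feature: str, model: str
) -> bool:
    # Off unless enabled for this exact subscription; nothing carries over.
    if subscription not in records.zdr_subscriptions:
        return False
    if feature not in records.eligible_features:
        return False
    # Assumption: a Covered Model also needs a separate qualification.
    if model in records.covered_models:
        return model in records.qualified_models
    return True


# Placeholder names only.
records = ZdrRecords(
    zdr_subscriptions=frozenset({"sub-prod"}),
    eligible_features=frozenset({"feature-a"}),
    covered_models=frozenset({"model-covered"}),
    qualified_models=frozenset(),
)
print(legacy_zdr_covers(records, "sub-prod", "feature-a", "model-x"))  # True
print(legacy_zdr_covers(records, "sub-dev", "feature-a", "model-x"))  # False
print(legacy_zdr_covers(records, "sub-prod", "feature-a", "model-covered"))  # False
```

For a self-hosted agent’s model calls, you would pass the subscription that holds your Foundry resource.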

## HIPAA readiness

If your organization handles protected health information (PHI), [HIPAA readiness](https://platform.claude.com/docs/en/manage-claude/api-and-data-retention#hipaa-readiness) is the arrangement to use. You don’t also need Legacy ZDR.

Claude in Microsoft Foundry is an eligible service for HIPAA readiness if you have all of the following that apply to your deployment:

* A Business Associate Agreement (BAA) with Anthropic
* The HIPAA configuration enabled on your Azure subscription
* A BAA with Microsoft, for Hosted on Azure deployments

Request the HIPAA configuration through your Anthropic account team. For requirements and covered features, see the [HIPAA Implementation Guide](https://trust.anthropic.com/resources).

HIPAA readiness doesn’t cover Claude Code through Microsoft Foundry, so keep PHI out of those sessions. Before you send PHI, check [What HIPAA readiness does not cover](https://platform.claude.com/docs/en/manage-claude/api-and-data-retention#what-hipaa-readiness-does-not-cover) for other exclusions.
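
The requirements and the Claude Code exclusion in this section can be sketched as a checklist. This is a minimal sketch with hypothetical names (`Hosting`, `hipaa_blockers`, and its parameters), assuming you supply each value from your own records. It models only the conditions on this page, so an empty result doesn’t account for the other exclusions or the HIPAA Implementation Guide.

```python
from enum import Enum


class Hosting(Enum):
    AZURE = "Hosted on Azure"
    ANTHROPIC = "Hosted on Anthropic"


def hipaa_blockers(
    hosting: Hosting,
    *,
    anthropic_baa: bool,
    hipaa_config_enabled: bool,
    microsoft_baa: bool,
    claude_code_session: bool,
) -> list[str]:
    """Hypothetical helper: list unmet conditions from this page only."""
    blockers = []
    if not anthropic_baa:
        blockers.append("BAA with Anthropic")
    if not hipaa_config_enabled:
        blockers.append("HIPAA configuration on the subscription")
    # The Microsoft BAA is listed only for Hosted on Azure deployments.
    if hosting is Hosting.AZURE and not microsoft_baa:
        blockers.append("BAA with Microsoft")
    # Claude Code is excluded even when every other condition is met.
    if claude_code_session:
        blockers.append("Claude Code is not covered")
    return blockers


# Placeholder inputs: everything in place except the Microsoft BAA.
status = dict(
    anthropic_baa=True,
    hipaa_config_enabled=True,
    microsoft_baa=False,
    claude_code_session=False,
)
print(hipaa_blockers(Hosting.AZURE, **status))  # ['BAA with Microsoft']
print(hipaa_blockers(Hosting.ANTHROPIC, **status))  # []
```

Legacy ZDR isn’t a parameter, because HIPAA readiness doesn’t require it.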
