---
title: Data residency
url: https://platform.claude.com/docs/en/manage-claude/data-residency
description: Manage where model inference runs and where data is stored with geographic controls.
featureMetadata:
  status: stable
  zdr:
    eligibility: eligible
    note: Restrictions apply to [Covered Models](https://platform.claude.com/docs/en/manage-claude/api-and-data-retention#model-specific-data-retention-requirements).
  supportedModels:
    - claude-fable-5-2
    - claude-mythos-5-2
    - claude-fable-5-1
    - claude-mythos-5-1
    - claude-fable-5
    - claude-mythos-5
    - claude-mythos-preview
    - claude-opus-5-6
    - claude-opus-5-5
    - claude-opus-5
    - claude-sonnet-5-6
    - claude-sonnet-5-5
    - claude-sonnet-5
    - claude-haiku-5-5
    - claude-opus-4-8
    - claude-opus-4-7
    - claude-opus-4-6
    - claude-sonnet-4-6
  supportedPlatforms:
    Claude API: stable
    Claude Platform on AWS:
      availability: stable
      note: Workspace geo is not configurable; Managed Agents sessions there run with workspace geo "us".
    Claude Models on Google Cloud (Anthropic managed):
      availability: stable
      note: Workspace geo and the workspace's inference geo settings are not configurable.
---

**API support**: Usage differs by product.

* **Messages API**: Set `inference_geo` on each request, or set a default for the workspace.
* **Managed Agents**: Pin `inference_geo` in the agent’s model configuration; override it at session creation.

Data residency controls let you manage where your data is processed and stored. Two independent settings govern this:

* **Inference geo:** Controls where model inference runs, on a per-request basis. Set through the `inference_geo` API parameter or as a workspace default.
* **Workspace geo:** Controls where data is stored at rest and where endpoint processing (such as image transcoding and code execution) occurs. Configured at the workspace level in the [Claude Console](https://platform.claude.com/).

<Note>
  [Claude Managed Agents](https://platform.claude.com/docs/en/managed-agents/overview) supports geographic pinning at the agent level. Setting `inference_geo` on an [agent’s model configuration](https://platform.claude.com/docs/en/managed-agents/agent-setup#pin-the-inference-geo) pins the geography that serves model requests for sessions running that agent, and you can apply [per-session overrides](https://platform.claude.com/docs/en/managed-agents/sessions#pin-the-inference-geo-for-a-session) at session creation. Agents without a pin follow the workspace’s default inference geo on each request.

  Managed Agents also respects the workspace geo configured in the Console. With [self-hosted sandboxes](https://platform.claude.com/docs/en/managed-agents/self-hosted-sandboxes), tool execution and the sandbox filesystem stay on infrastructure you control. The contents of attached [memory stores](https://platform.claude.com/docs/en/managed-agents/self-hosted-sandboxes-memory) remain stored by Anthropic and are copied to your sandbox for the session.
</Note>
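The precedence for Managed Agents can be sketched as a small lookup. This is a local model of the rules, assuming a session override wins over the agent’s pin and the pin wins over the workspace default. The function `effective_session_geo` and its parameters are hypothetical names, not part of any SDK.

```python
from typing import Optional


# Hypothetical helper: models the precedence locally, not an SDK call.
def effective_session_geo(
    workspace_default: str,
    agent_pin: Optional[str] = None,
    session_override: Optional[str] = None,
) -> str:
    # Assumption: an override set at session creation takes priority.
    if session_override is not None:
        return session_override
    # Otherwise, use the geo pinned in the agent's model configuration.
    if agent_pin is not None:
        return agent_pin
    # Agents without a pin follow the workspace default.
    return workspace_default


print(effective_session_geo("global"))                  # global
print(effective_session_geo("global", agent_pin="us"))  # us
```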

## Inference geo

The `inference_geo` parameter controls where model inference runs for a specific API request. Add it to any `POST /v1/messages` call that uses a supported model.

| Value | Description |
| ----- | ----- |
| `"global"` | Default, unless the workspace sets a different `default_inference_geo`. Inference may run in any available geography for optimal performance and availability. |
| `"us"` | Inference runs only in US-based infrastructure. |

### API usage

<CodeGroup>
  ```bash cURL
  curl https://api.anthropic.com/v1/messages \
    -H "x-api-key: $ANTHROPIC_API_KEY" \
    -H "anthropic-version: 2026-10-21" \
    -H "content-type: application/json" \
    -d '{
      "model": "claude-opus-5-6",
      "max_tokens": 1024,
      "inference_geo": "us",
      "messages": [{
        "role": "user",
        "content": "Summarize the key points of this document."
      }]
    }'
  ```

  ```bash CLI
  ant messages create \
    --model claude-opus-5-6 \
    --max-tokens 1024 \
    --inference-geo us \
    --message '{role: user, content: "Summarize the key points of this document."}'
  ```

  ```python Python
  import anthropic

  client = anthropic.Anthropic()

  response = client.messages.create(
      model="claude-opus-5-6",
      max_tokens=1024,
      inference_geo="us",
      messages=[
          {"role": "user", "content": "Summarize the key points of this document."}
      ],
  )

  for block in response.content:
      if block.type == "text":
          print(block.text)
  # Check where inference actually ran
  print(f"Inference geo: {response.usage.inference_geo}")
  ```

  ```typescript TypeScript
  import Anthropic from "@anthropic-ai/sdk";

  const client = new Anthropic();

  const response = await client.messages.create({
    model: "claude-opus-5-6",
    max_tokens: 1024,
    inference_geo: "us",
    messages: [
      {
        role: "user",
        content: "Summarize the key points of this document."
      }
    ]
  });

  const textBlock = response.content.find((block) => block.type === "text");
  console.log(textBlock?.text);
  // Check where inference actually ran
  console.log(`Inference geo: ${response.usage.inference_geo}`);
  ```

  ```csharp C#
  using Anthropic;
  using Anthropic.Models.Messages;

  var client = new AnthropicClient();

  var response = await client.Messages.Create(
      new MessageCreateParams
      {
          Model = Model.ClaudeOpus5_6,
          MaxTokens = 1024,
          InferenceGeo = "us",
          Messages =
          [
              new UserMessageParam { Content = "Summarize the key points of this document." },
          ],
      }
  );

  foreach (var block in response.Content)
  {
      if (block.TryPickText(out var textBlock))
      {
          Console.WriteLine(textBlock.Text);
      }
  }

  // Check where inference actually ran
  Console.WriteLine($"Inference geo: {response.Usage.InferenceGeo}");
  ```

  ```go Go
  package main

  import (
  	"context"
  	"fmt"
  	"log"

  	"github.com/anthropics/anthropic-sdk-go/v2"
  )

  func main() {
  	client := anthropic.NewClient()

  	message, err := client.Messages.New(context.Background(), anthropic.MessageNewParams{
  		Model:        anthropic.ModelClaudeOpus5_6,
  		MaxTokens:    1024,
  		InferenceGeo: anthropic.String("us"),
  		Messages: []anthropic.MessageParam{
  			anthropic.NewUserMessage(anthropic.NewTextBlock("Summarize the key points of this document.")),
  		},
  	})
  	if err != nil {
  		log.Fatal(err)
  	}

  	for _, block := range message.Content {
  		if textBlock, ok := block.AsAny().(anthropic.TextBlock); ok {
  			fmt.Println(textBlock.Text)
  		}
  	}
  	// Check where inference actually ran
  	fmt.Printf("Inference geo: %s\n", message.Usage.InferenceGeo)
  }
  ```

  ```java Java
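  import com.anthropic.client.AnthropicClient;
  import com.anthropic.client.okhttp.AnthropicOkHttpClient;
  import com.anthropic.models.messages.Message;
  import com.anthropic.models.messages.MessageCreateParams;
  import com.anthropic.models.messages.Model;

  void main() {
      AnthropicClient client = AnthropicOkHttpClient.fromEnv();

      Message response = client.messages().create(
          MessageCreateParams.builder()
              .model(Model.CLAUDE_OPUS_5_6)
              .maxTokens(1024L)
              .inferenceGeo("us")
              .addUserMessage("Summarize the key points of this document.")
              .build());

      response.content().stream()
          .flatMap(block -> block.text().stream())
          .forEach(textBlock -> IO.println(textBlock.text()));
      // Check where inference actually ran
      IO.println("Inference geo: " + response.usage().inferenceGeo().get());
  }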
  ```

  ```php PHP
  <?php

  require_once __DIR__ . '/vendor/autoload.php';

  use Anthropic\Client;

  $client = new Client();

  $response = $client->messages->create(
      model: 'claude-opus-5-6',
      maxTokens: 1024,
      inferenceGeo: 'us',
      messages: [
          ['role' => 'user', 'content' => 'Summarize the key points of this document.'],
      ],
  );

  foreach ($response->content as $block) {
      if ($block->type === 'text') {
          echo $block->text, PHP_EOL;
      }
  }
  // Check where inference actually ran
  echo "Inference geo: {$response->usage->inferenceGeo}\n";
  ```

  ```ruby Ruby
  require "anthropic"

  client = Anthropic::Client.new

  response = client.messages.create(
    model: Anthropic::Model::CLAUDE_OPUS_5_6,
    max_tokens: 1024,
    inference_geo: "us",
    messages: [
      {role: "user", content: "Summarize the key points of this document."}
    ]
  )

  response.content.each do |block|
    puts block.text if block.type == :text
  end
  # Check where inference actually ran
  puts "Inference geo: #{response.usage.inference_geo}"
  ```

  ```rust Rust
  let client = Client::from_env()?;

  let question = MessageParam::user("Summarize the key points of this document.");
  let params = MessageCreateParams::builder()
      .model(Model::ClaudeOpus5_6)
      .max_tokens(1024)
      .messages([question])
      .inference_geo("us")
      .build();
  let response = client.messages().create(params).await?;

  println!("{}", response.text());
  // Check where inference actually ran
  if let Some(geo) = response.usage.inference_geo {
      println!("Inference geo: {geo}");
  }
  ```
</CodeGroup>

### Response

The response `usage` object includes an `inference_geo` field indicating where inference ran:

```json Output
{
  "usage": {
    "input_tokens": 25,
    "output_tokens": 150,
    "inference_geo": "us"
  }
}
```
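One way to use this field is to audit responses that must stay in the US. The following minimal sketch parses a response body shaped like the sample output and raises an error when the reported geo differs from the required one. `GeoMismatchError` and `check_inference_geo` are hypothetical names.

```python
import json


# Hypothetical exception type for this sketch.
class GeoMismatchError(Exception):
    pass


# Hypothetical helper: compares the reported geo with the required one.
def check_inference_geo(response_body: dict, required_geo: str) -> str:
    # A missing field is treated as a mismatch rather than a pass.
    actual = response_body.get("usage", {}).get("inference_geo")
    if actual != required_geo:
        raise GeoMismatchError(f"expected {required_geo!r}, got {actual!r}")
    return actual


body = json.loads(
    '{"usage": {"input_tokens": 25, "output_tokens": 150, "inference_geo": "us"}}'
)
print(check_inference_geo(body, "us"))  # us
```

The check runs after inference finishes, so it detects a mismatch but doesn’t prevent one. To enforce a geo before a request runs, restrict the workspace’s allowed geos.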

### Model availability

The `inference_geo` parameter is supported on Claude 4.6 and later models. Requests with `inference_geo` on earlier models return a 400 error.
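If your application calls both newer and earlier models, a client-side check can catch the unsupported combination before the request is sent. This sketch assumes you maintain your own list of supported model IDs. `GEO_CAPABLE_MODELS` (a partial list), `build_message_params`, and the ID `"example-older-model"` are hypothetical.

```python
from typing import Optional

# Hypothetical, partial list: extend it with the supported models you use.
GEO_CAPABLE_MODELS = {"claude-opus-5-6", "claude-sonnet-4-6", "claude-haiku-5-5"}


# Hypothetical helper: builds a Messages API request body.
def build_message_params(
    model: str, prompt: str, inference_geo: Optional[str] = None
) -> dict:
    params = {
        "model": model,
        "max_tokens": 1024,
        "messages": [{"role": "user", "content": prompt}],
    }
    if inference_geo is not None:
        # Raise instead of silently dropping the requested geo.
        if model not in GEO_CAPABLE_MODELS:
            raise ValueError(f"{model} is not listed as supporting inference_geo")
        params["inference_geo"] = inference_geo
    return params


print(build_message_params("claude-opus-5-6", "Hello", "us")["inference_geo"])  # us
print("inference_geo" in build_message_params("example-older-model", "Hello"))  # False
```

Raising an error keeps a residency requirement visible. Removing the parameter would avoid the 400 error but discard the geo the caller asked for.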

<Note>
  The `inference_geo` parameter is available on the Claude API (first-party), [Claude Platform on AWS](https://platform.claude.com/docs/en/build-with-claude/claude-platform-on-aws), and [Claude Models on Google Cloud (Anthropic managed)](https://platform.claude.com/docs/en/build-with-claude/claude-models-on-google-cloud/anthropic-managed). It is not applicable or not available in these cases:

  * **Claude Models on Google Cloud (Google managed) and Amazon Bedrock:** The inference region is determined by the endpoint URL or inference profile, so `inference_geo` is not applicable.
  * **[Claude in Microsoft Foundry](https://platform.claude.com/docs/en/build-with-claude/claude-in-microsoft-foundry):** `inference_geo` is not applicable. Deployments hosted on Azure can instead use the US Data Zone Standard deployment type, which keeps inference within the United States.
  * **[OpenAI SDK compatibility endpoint](https://platform.claude.com/docs/en/cli-sdks-libraries/libraries/openai-sdk):** `inference_geo` is not available.
</Note>

### Workspace-level restrictions

Two workspace settings control which inference geos requests can use and which geo applies by default:

* **`allowed_inference_geos`:** Restricts which geos a workspace can use. If a request specifies an `inference_geo` not in this list, the API returns a 400 error.
* **`default_inference_geo`:** Sets the fallback geo when `inference_geo` is omitted from a request. It must be one of the allowed geos. A request can override it with any other allowed geo.
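The interaction between these two settings can be sketched as follows. This is a local approximation of the rules, not the server’s implementation. `WorkspaceGeoPolicy` and its `resolve` method are hypothetical, and a `ValueError` stands in for the API’s 400 error.

```python
from dataclasses import dataclass
from typing import List, Optional


# Hypothetical model of a workspace's inference geo settings.
@dataclass
class WorkspaceGeoPolicy:
    allowed_inference_geos: List[str]
    default_inference_geo: str

    def __post_init__(self) -> None:
        # The default must be one of the allowed geos.
        if self.default_inference_geo not in self.allowed_inference_geos:
            raise ValueError("default geo must be an allowed geo")

    def resolve(self, requested: Optional[str] = None) -> str:
        # Omitting inference_geo falls back to the workspace default.
        if requested is None:
            return self.default_inference_geo
        # Stands in for the 400 error returned for a disallowed geo.
        if requested not in self.allowed_inference_geos:
            raise ValueError(f"inference_geo {requested!r} is not allowed")
        return requested


policy = WorkspaceGeoPolicy(["us", "global"], "us")
print(policy.resolve())          # us
print(policy.resolve("global"))  # global
```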

To change these settings in the Claude Console:

1. Go to the [Data residency](https://platform.claude.com/data-controls/residency) page (`platform.claude.com/data-controls/residency`). If the **Data controls** page opens instead, find its **Data residency** section.
2. Select the workspace from the dropdown menu beside the **Data residency** heading.
3. Under **Inference geo**, select the allowed geos from the **Allowed** dropdown menu and the fallback geo from the **Default** dropdown menu.
4. Click **Save**, then click **Confirm**.

If these menus are missing or disabled, your role might not allow the change. Ask an organization admin to make it.

To set them with the [Admin API](https://platform.claude.com/docs/en/manage-claude/admin-api), put both fields inside the `data_residency` object of a [Create Workspace](https://platform.claude.com/docs/en/api/organization/workspaces/create) or [Update Workspace](https://platform.claude.com/docs/en/api/organization/workspaces/update) request. In an update, a field that you leave out keeps its value.
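The sketch below builds a create body and a partial update body, then simulates how an omitted field keeps its value. It assumes the create request takes a top-level `name` field. The workspace name and the `apply_update` helper are hypothetical, and nothing is sent over the network.

```python
import json

# Create body: both fields go inside data_residency.
create_body = {
    "name": "example-workspace",  # hypothetical workspace name
    "data_residency": {
        "allowed_inference_geos": ["us", "global"],
        "default_inference_geo": "global",
    },
}

# Update body: changes only the default and omits the allowed list.
update_body = {"data_residency": {"default_inference_geo": "us"}}


# Hypothetical helper: simulates "a field you leave out keeps its value".
def apply_update(current: dict, update: dict) -> dict:
    return {**current, **update}


result = apply_update(create_body["data_residency"], update_body["data_residency"])
print(json.dumps(result))
# {"allowed_inference_geos": ["us", "global"], "default_inference_geo": "us"}
```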

<Note>
  **Claude Models on Google Cloud (Anthropic managed):** Every workspace allows all inference geos and uses `"global"` as its default inference geo. The Claude Console shows both settings as read-only. For US-only inference, set `inference_geo: "us"` on each request.
</Note>

## Workspace geo

Workspace geo is set when you create a workspace and can’t be changed afterward. Currently, `"us"` is the only available workspace geo.

To set workspace geo, create a new workspace in the [Console](https://platform.claude.com/):

1. Go to [Workspaces in the Claude Console](https://platform.claude.com/settings/workspaces) (`platform.claude.com/settings/workspaces`).
2. Click **Create workspace** to open the [Create workspace](https://platform.claude.com/settings/workspaces/new) page (`platform.claude.com/settings/workspaces/new`).
3. Enter a name, confirm the value in the **Workspace geo** field, and click **Create workspace**.

<Note>
  **Claude Platform on AWS:** Workspace geo is not configurable. Claude Managed Agents sessions on this platform run with an effective workspace geo of `"us"`, which is currently the only available workspace geo. See [Claude Platform on AWS](https://platform.claude.com/docs/en/build-with-claude/claude-platform-on-aws) for data residency considerations specific to that platform.
</Note>

<Note>
  **Claude Models on Google Cloud (Anthropic managed):** Workspace geo is not configurable. Every workspace uses `"us"` as its workspace geo, and the **Workspace geo** field doesn’t appear in the Claude Console.
</Note>

## Pricing

Data residency pricing varies by model generation and inference geo:

* **Claude 4.6 and later models:** US-only inference (`inference_geo: "us"`) is priced at 1.1x the standard rate across all token pricing categories (input tokens, output tokens, cache writes, and cache reads). On Claude Haiku 5.5, the multiplier also applies to the higher prices for prompts over 100,000 tokens (see [Long context pricing](https://platform.claude.com/docs/en/about-claude/pricing#long-context-pricing)).
* **Global routing (`inference_geo: "global"`):** Standard pricing applies.
* **Older models:** Standard pricing applies. These models don’t support `inference_geo`, and requests that include the parameter return a 400 error (see [Model availability](https://platform.claude.com/docs/en/manage-claude/data-residency#model-availability)).

This pricing applies to the Claude API (first-party), Claude Platform on AWS, and Claude Models on Google Cloud (Anthropic managed). On Claude in Microsoft Foundry, the same 1.1x multiplier applies to deployments hosted on Azure that use the US Data Zone Standard deployment type. The partner-operated platforms, Claude Models on Google Cloud (Google managed) and Amazon Bedrock, have their own regional pricing. See [Data residency pricing](https://platform.claude.com/docs/en/about-claude/pricing#data-residency-pricing) for details.

The same multiplier applies to [Claude Managed Agents](https://platform.claude.com/docs/en/managed-agents/overview): when an agent’s [model configuration](https://platform.claude.com/docs/en/managed-agents/agent-setup) pins `inference_geo` to `"us"`, model requests in sessions running that agent are priced at 1.1x the standard rate.
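As a rough illustration of the multiplier, the sketch below estimates the cost of one request under each geo. The rates and token counts are placeholders, not real prices, and `estimate_cost` and the category keys are hypothetical names. It ignores long context pricing and any other adjustments.

```python
from decimal import Decimal

# Placeholder rates in USD per million tokens, not actual prices.
RATES_PER_MTOK = {
    "input": Decimal("10"),
    "output": Decimal("50"),
    "cache_write": Decimal("12.5"),
    "cache_read": Decimal("1"),
}
GEO_MULTIPLIER = {"global": Decimal("1"), "us": Decimal("1.1")}


# Hypothetical helper: applies the geo multiplier to every token category.
def estimate_cost(tokens: dict, inference_geo: str) -> Decimal:
    base = sum(RATES_PER_MTOK[kind] * count for kind, count in tokens.items())
    return base / 1_000_000 * GEO_MULTIPLIER[inference_geo]


# Placeholder token counts for a single request.
tokens = {"input": 40_000, "output": 10_000, "cache_write": 8_000, "cache_read": 50_000}
print(f"{estimate_cost(tokens, 'global'):.3f}")  # 1.050
print(f"{estimate_cost(tokens, 'us'):.3f}")      # 1.155
```

Because the multiplier is the same for all four categories, applying it once to the total gives the same result as applying it to each rate.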

<Note>
  If you have a [Priority Tier](https://platform.claude.com/docs/en/api/service-tiers) commitment, the 1.1x multiplier for US-only inference also affects how tokens count against your Priority Tier capacity. Each token consumed with `inference_geo: "us"` draws down 1.1 tokens from your committed tokens per minute (TPM), consistent with how other pricing multipliers (such as prompt caching) affect burndown rates.
</Note>
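For Priority Tier capacity planning, the burndown arithmetic might look like the sketch below. It assumes a placeholder commitment of 100,000 TPM and considers only the geo multiplier, leaving out prompt caching and other multipliers. The function names are hypothetical.

```python
from decimal import Decimal

US_BURNDOWN = Decimal("1.1")


# Hypothetical helper: committed capacity drawn down by a mix of traffic.
def capacity_used(us_tokens: int, global_tokens: int) -> Decimal:
    return us_tokens * US_BURNDOWN + global_tokens


# Hypothetical helper: US-only tokens that fit in a commitment, rounded down.
def max_us_tokens(committed_tpm: int) -> int:
    return int(committed_tpm / US_BURNDOWN)


print(capacity_used(50_000, 20_000))  # 75000.0
print(max_us_tokens(100_000))         # 90909 (placeholder 100,000 TPM commitment)
```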

## Batch API support

The `inference_geo` parameter is supported on the [Batch API](https://platform.claude.com/docs/en/build-with-claude/batch-processing). Each request in a batch can specify its own `inference_geo` value.
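A minimal sketch of a batch body that mixes geos, assuming `inference_geo` goes inside each request’s `params` object alongside the other Messages API parameters. The `batch_request` helper, the `custom_id` values, and the prompts are hypothetical.

```python
import json


# Hypothetical helper: builds one entry of the batch's requests array.
def batch_request(custom_id: str, prompt: str, inference_geo: str) -> dict:
    return {
        "custom_id": custom_id,
        "params": {
            "model": "claude-opus-5-6",
            "max_tokens": 1024,
            # Assumption: the geo is set per request, inside params.
            "inference_geo": inference_geo,
            "messages": [{"role": "user", "content": prompt}],
        },
    }


batch_body = {
    "requests": [
        batch_request("us-only-1", "Summarize this contract.", "us"),
        batch_request("global-1", "Summarize this blog post.", "global"),
    ]
}
print(json.dumps(batch_body, indent=2))
```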

## Migration from legacy opt-outs

If your organization previously opted out of global routing to keep inference in the US, your workspace has been automatically configured with `allowed_inference_geos: ["us"]` and `default_inference_geo: "us"`. No code changes are needed: the new geo controls continue to enforce your existing data residency requirements.

### What changed

The legacy opt-out was an organization-level setting that restricted all requests to US-based infrastructure. The new data residency controls replace this with two mechanisms:

* **Per-request control:** The `inference_geo` parameter lets you specify `"us"` or `"global"` on each API call.
* **Workspace controls:** The `default_inference_geo` and `allowed_inference_geos` settings, configured in the Console or through the Admin API, let you enforce geo policies across all keys in a workspace.

### What happened to your workspace

Your workspace was migrated automatically:

| Legacy setting | New equivalent |
| ----- | ----- |
| Global routing opt-out (US only) | `allowed_inference_geos: ["us"]`, `default_inference_geo: "us"` |

All API requests using keys from your workspace continue to run on US-based infrastructure. No action is needed to maintain your current behavior.

### If you want to use global routing

If your data residency requirements have changed and you want global routing for better performance and availability, add `"global"` to your workspace’s `allowed_inference_geos` and set `default_inference_geo` to `"global"`. See [Workspace-level restrictions](https://platform.claude.com/docs/en/manage-claude/data-residency#workspace-level-restrictions) for details.
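A migrated workspace allows only `"us"`, and the default must be an allowed geo, so changing the default alone isn’t enough. The sketch below derives an Update Workspace body from the migrated settings and changes both fields together. The `enable_global_routing` helper is hypothetical, and no request is sent.

```python
import json

# Settings applied by the automatic migration.
migrated = {"allowed_inference_geos": ["us"], "default_inference_geo": "us"}


# Hypothetical helper: adds "global" and makes it the default.
def enable_global_routing(current: dict) -> dict:
    allowed = list(current["allowed_inference_geos"])  # copy, don't mutate input
    if "global" not in allowed:
        allowed.append("global")
    return {
        "data_residency": {
            "allowed_inference_geos": allowed,
            "default_inference_geo": "global",
        }
    }


update_body = enable_global_routing(migrated)
print(json.dumps(update_body["data_residency"]))
# {"allowed_inference_geos": ["us", "global"], "default_inference_geo": "global"}
```

Keeping `"us"` in the allowed list lets individual requests still opt into US-only inference with `inference_geo: "us"`.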

### Pricing impact

Pricing for models earlier than Claude 4.6 is unaffected by this migration. On Claude 4.6 and later models, US-only inference is priced at 1.1x the standard rate. For details, see [Pricing](https://platform.claude.com/docs/en/manage-claude/data-residency#pricing).

## Current limitations

* **Shared rate limits:** Rate limits are shared across all geos.
* **Inference geo:** Only `"us"` and `"global"` are available.
* **Workspace geo:** Only `"us"` is currently available. Workspace geo can’t be changed after workspace creation.

## Next steps

<CardGroup>
  <Card title="Data residency pricing" icon="dollar-sign" href="https://platform.claude.com/docs/en/about-claude/pricing#data-residency-pricing">
    View data residency pricing details.
  </Card>

  <Card title="Workspaces" icon="building" href="https://platform.claude.com/docs/en/manage-claude/workspaces">
    Learn about workspace configuration.
  </Card>

  <Card title="Usage and Cost Analytics API" icon="chart" href="https://platform.claude.com/docs/en/manage-claude/usage-cost-analytics-api">
    Track usage and costs by inference geo.
  </Card>
</CardGroup>

## Availability

Data residency is available on select models and is eligible for zero data retention and HIPAA readiness.

### API support

* **[Messages API](https://platform.claude.com/docs/en/build-with-claude/working-with-messages)**: Set `inference_geo` on each request, or set a default for the workspace.
* **[Managed Agents](https://platform.claude.com/docs/en/managed-agents/overview)**: Pin `inference_geo` in the agent’s model configuration, and override it per session at session creation. An agent with no pin follows the workspace default.

#### Claude API

| API | Status | Models |
| ----- | ----- | ----- |
| [Messages API](https://platform.claude.com/docs/en/build-with-claude/working-with-messages) | Available | [Claude Fable 5.2](https://platform.claude.com/docs/en/models/fable-5-2/overview), [Claude Mythos 5.2](https://platform.claude.com/docs/en/models/mythos-5-2/overview), [Claude Fable 5.1](https://platform.claude.com/docs/en/models/fable-5-1/overview), [Claude Mythos 5.1](https://platform.claude.com/docs/en/models/mythos-5-1/overview), [Claude Fable 5](https://platform.claude.com/docs/en/models/fable-5/overview), [Claude Mythos 5](https://platform.claude.com/docs/en/models/mythos-5/overview), Claude Mythos Preview, [Claude Opus 5.6](https://platform.claude.com/docs/en/models/opus-5-6/overview), [Claude Opus 5.5](https://platform.claude.com/docs/en/models/opus-5-5/overview), [Claude Opus 5](https://platform.claude.com/docs/en/models/opus-5/overview), [Claude Opus 4.8](https://platform.claude.com/docs/en/models/opus-4-8/overview), [Claude Opus 4.7](https://platform.claude.com/docs/en/models/opus-4-7/overview), [Claude Opus 4.6](https://platform.claude.com/docs/en/models/opus-4-6/overview), [Claude Sonnet 5.6](https://platform.claude.com/docs/en/models/sonnet-5-6/overview), [Claude Sonnet 5.5](https://platform.claude.com/docs/en/models/sonnet-5-5/overview), [Claude Sonnet 5](https://platform.claude.com/docs/en/models/sonnet-5/overview), [Claude Sonnet 4.6](https://platform.claude.com/docs/en/models/sonnet-4-6/overview), [Claude Haiku 5.5](https://platform.claude.com/docs/en/models/haiku-5-5/overview) |
| [Managed Agents](https://platform.claude.com/docs/en/managed-agents/overview) | Available | Claude Fable 5.2, Claude Mythos 5.2, Claude Fable 5.1, Claude Mythos 5.1, Claude Fable 5, Claude Mythos 5, Claude Mythos Preview, Claude Opus 5.6, Claude Opus 5.5, Claude Opus 5, Claude Opus 4.8, Claude Opus 4.7, Claude Opus 4.6, Claude Sonnet 5.6, Claude Sonnet 5.5, Claude Sonnet 5, Claude Sonnet 4.6, Claude Haiku 5.5 |

#### [Claude Platform on AWS](https://platform.claude.com/docs/en/build-with-claude/claude-platform-on-aws)

| API | Status | Models |
| ----- | ----- | ----- |
| [Messages API](https://platform.claude.com/docs/en/build-with-claude/working-with-messages) | Available<sup>1</sup> | Claude Fable 5.2, Claude Fable 5.1, Claude Fable 5, Claude Opus 5.6, Claude Opus 5.5, Claude Opus 5, Claude Opus 4.8, Claude Opus 4.7, Claude Opus 4.6, Claude Sonnet 5.6, Claude Sonnet 5.5, Claude Sonnet 5, Claude Sonnet 4.6, Claude Haiku 5.5 |
| [Managed Agents](https://platform.claude.com/docs/en/managed-agents/overview) | Available<sup>2</sup> | Claude Fable 5.2, Claude Fable 5.1, Claude Fable 5, Claude Opus 5.6, Claude Opus 5.5, Claude Opus 5, Claude Opus 4.8, Claude Opus 4.7, Claude Opus 4.6, Claude Sonnet 5.6, Claude Sonnet 5.5, Claude Sonnet 5, Claude Sonnet 4.6, Claude Haiku 5.5 |

1. Workspace geo is not configurable.
2. Workspace geo is not configurable; Managed Agents sessions there run with workspace geo `"us"`.

#### [Claude Models on Google Cloud (Anthropic managed)](https://platform.claude.com/docs/en/build-with-claude/claude-models-on-google-cloud/anthropic-managed)

| API | Status | Models |
| ----- | ----- | ----- |
| [Messages API](https://platform.claude.com/docs/en/build-with-claude/working-with-messages) | Available<sup>1</sup> | Claude Fable 5.2, Claude Mythos 5.2, Claude Fable 5.1, Claude Mythos 5.1, Claude Fable 5, Claude Mythos 5, Claude Opus 5.6, Claude Opus 5.5, Claude Opus 5, Claude Opus 4.8, Claude Opus 4.7, Claude Opus 4.6, Claude Sonnet 5.6, Claude Sonnet 5.5, Claude Sonnet 5, Claude Sonnet 4.6, Claude Haiku 5.5 |

1. Workspace geo and the workspace’s inference geo settings are not configurable.

### Data handling

[Data handling overview](https://platform.claude.com/docs/en/manage-claude/api-and-data-retention#feature-eligibility)

| Item | Zero data retention | HIPAA |
| ----- | ----- | ----- |
| Status | Eligible (restrictions apply to [Covered Models](https://platform.claude.com/docs/en/manage-claude/api-and-data-retention#model-specific-data-retention-requirements)) | Eligible |

Applicable endpoints:

* `/v1/messages` with `inference_geo`