---
title: IP allowlisting
url: https://platform.claude.com/docs/en/manage-claude/ip-allowlist
description: Secure your organization by limiting access to specific IP addresses that you trust.
featureMetadata:
  status: beta
---

IP allowlisting protects your organization by accepting [covered requests](https://platform.claude.com/docs/en/manage-claude/ip-allowlist#where-the-allowlist-applies) only from IP ranges that you specify. If an API key leaks, it is much harder for an attacker to use it, which can prevent data leaks and reduce the likelihood that you are charged for abusive use.

<Note>
  IP allowlisting is available in beta under your agreement with Anthropic, such as the [Commercial Terms of Service](https://www.anthropic.com/legal/commercial-terms) and the [Service Specific Terms](https://www.anthropic.com/legal/service-specific-terms). Settings and behavior can change during the beta.
</Note>

## How it works

An organization admin or owner sets up a list of IP ranges in settings. The list covers your entire organization. For each covered request, Anthropic compares the request’s public IP address with your list and denies the request if the address is not on it. To change the list from your own systems, see [Manage the IP allowlist with the Admin API](https://platform.claude.com/docs/en/manage-claude/ip-allowlist-api).

* **API requests** to [covered endpoints](https://platform.claude.com/docs/en/manage-claude/ip-allowlist#where-the-allowlist-applies) from an address outside the list are rejected. For example, the Messages API returns a 403 `permission_error` with the message `Your IP address isn't in this organization's allowed range.`
* **People** who connect from a disallowed address see a page titled **Your current network can’t access this organization**. Organization admins are also blocked. To avoid lockout, you can [give admins a way back in](https://platform.claude.com/docs/en/manage-claude/ip-allowlist#avoid-locking-yourself-out), which lets them access only the allowlist settings.
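
The comparison itself can be pictured as a CIDR membership test. The following is a minimal sketch of that idea using Python’s standard `ipaddress` module, not Anthropic’s implementation. The `is_allowed` helper is hypothetical, and the addresses come from ranges reserved for documentation.

```python
from ipaddress import ip_address, ip_network


def is_allowed(public_ip: str, allowlist: list[str]) -> bool:
    """Hypothetical helper: True if public_ip falls inside any allowlist entry."""
    addr = ip_address(public_ip)
    # A bare address parses as a single-host network (/32 for IPv4, /128 for IPv6).
    # An IPv4 address is never inside an IPv6 network, and vice versa.
    return any(addr in ip_network(entry) for entry in allowlist)


# Example entries (assumed): an IPv4 range, a single IPv4 address, and an IPv6 range.
allowlist = ["203.0.113.0/24", "198.51.100.7", "2001:db8::/32"]

print(is_allowed("203.0.113.5", allowlist))   # True
print(is_allowed("198.51.100.8", allowlist))  # False
print(is_allowed("2001:db8::1", allowlist))   # True
```

In this model IPv4 and IPv6 entries match independently, so a host that can connect over both needs both of its public addresses on the list.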

## Claude Platform organizations

### Where the allowlist applies

* **The Claude Console:** UI access is restricted.
* **The following Claude API endpoints:** [Messages](https://platform.claude.com/docs/en/api/messages), [Message Batches](https://platform.claude.com/docs/en/build-with-claude/batch-processing), [Token counting](https://platform.claude.com/docs/en/build-with-claude/token-counting), [Models](https://platform.claude.com/docs/en/api/models/list), [Files](https://platform.claude.com/docs/en/build-with-claude/files), and [Skills](https://platform.claude.com/docs/en/build-with-claude/skills-guide), with an API key or a Workload Identity Federation token.
* **The following Claude Managed Agents endpoints:** [Agents](https://platform.claude.com/docs/en/managed-agents/agent-setup), [Sessions](https://platform.claude.com/docs/en/managed-agents/sessions), [Environments](https://platform.claude.com/docs/en/managed-agents/environments), [Vaults](https://platform.claude.com/docs/en/managed-agents/vaults), and [Memory stores](https://platform.claude.com/docs/en/managed-agents/memory), with an API key or a Workload Identity Federation token.
* **The following organization APIs:** the [Admin API](https://platform.claude.com/docs/en/manage-claude/admin-api) and the [Compliance API](https://platform.claude.com/docs/en/manage-claude/compliance-api), with a key that covers only this organization.

See also [Limitations](https://platform.claude.com/docs/en/manage-claude/ip-allowlist#limitations).
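
A client that calls these endpoints may want to tell an allowlist rejection apart from other 403 responses. The sketch below assumes a JSON error body with a nested `error` object that has `type` and `message` fields, and it matches the message that the Messages API returns. Other endpoints might word the message differently. The `is_ip_allowlist_block` helper is hypothetical.

```python
import json

# Message returned by the Messages API for an address outside the list.
IP_BLOCK_MESSAGE = "Your IP address isn't in this organization's allowed range."


def is_ip_allowlist_block(status: int, body: str) -> bool:
    """Hypothetical helper: True if a response looks like an allowlist rejection."""
    if status != 403:
        return False
    try:
        payload = json.loads(body)
    except json.JSONDecodeError:
        return False  # Not JSON, for example an HTML page from a proxy.
    # Assumed body shape: {"error": {"type": ..., "message": ...}}
    error = payload.get("error") if isinstance(payload, dict) else None
    if not isinstance(error, dict):
        return False
    return (
        error.get("type") == "permission_error"
        and error.get("message") == IP_BLOCK_MESSAGE
    )


sample = json.dumps(
    {"error": {"type": "permission_error", "message": IP_BLOCK_MESSAGE}}
)
print(is_ip_allowlist_block(403, sample))  # True
```

Retrying from the same address is unlikely to help, so raising an alert is usually more useful than a retry loop. Message text can change during the beta, so treat the match as a hint.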

## Claude Enterprise organizations

A Claude Enterprise organization has its own IP allowlist, which allows access to the [apps that it covers](https://platform.claude.com/docs/en/manage-claude/ip-allowlist#apps-that-the-allowlist-covers) only from IP ranges that you specify. If a user’s sign-in is stolen, it is much harder for an attacker to use it. The list covers your entire organization, owners included. Owners and primary owners can set it up. Before you [turn on the allowlist](https://platform.claude.com/docs/en/manage-claude/ip-allowlist#turn-on-the-allowlist), read [Avoid locking yourself out](https://platform.claude.com/docs/en/manage-claude/ip-allowlist#avoid-locking-yourself-out).

### Apps that the allowlist covers

Users outside the list lose access to your organization in:

* Claude in a browser, the desktop apps, and the mobile apps
* [Claude Code](https://code.claude.com/docs/en/overview), when users sign in with their Claude account
* Claude in Chrome, the [Office add-ins](https://claude.com/docs/office-agents/overview), [Cowork](https://claude.com/docs/cowork/overview), and Remote Tools

The block extends to connectors and artifacts in these apps, except artifacts that a user shared outside the organization. For Claude Science, see [Identity and access in the Claude Science admin controls](https://claude.com/docs/claude-science/admin-controls#identity-and-access).

The allowlist also covers the [Admin API](https://platform.claude.com/docs/en/manage-claude/admin-api) and the [Compliance API](https://platform.claude.com/docs/en/manage-claude/compliance-api), with a [key that covers only this organization](https://platform.claude.com/docs/en/manage-claude/enterprise-admin-api-key-scopes#which-organizations-a-key-reaches).

See also [Limitations](https://platform.claude.com/docs/en/manage-claude/ip-allowlist#limitations).

### What users can expect

On the web and in the desktop apps, blocked users see a page titled **Your current network can’t access this organization**. Owners are also blocked. To avoid lockout, you can [give owners a way back in](https://platform.claude.com/docs/en/manage-claude/ip-allowlist#avoid-locking-yourself-out), which lets them access only the allowlist settings. In Claude Code, blocked users see a 403 API error with the message `Your IP address isn't in this organization's allowed range.`

* **Other accounts:** Blocked users can still sign in and use other organizations or a personal account.
* **Remote users:** Phones on mobile data, devices on home Wi-Fi, and laptops off the VPN are blocked until they connect through a listed network.
* **Proxies:** Some features connect through `bridge.claudeusercontent.com`: Claude in Chrome, Cowork, Remote Tools, and [work across apps](https://claude.com/docs/office-agents/work-across-apps) in the Office add-ins. If your proxy sends traffic for that host out through a different address than it uses for `claude.ai` and `api.anthropic.com`, list that address too.
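
One way to catch the proxy case is to compare the outbound address for each host against the list. This is a minimal sketch that assumes you can read the host-to-address mapping from your own proxy configuration. The `unlisted_egress` helper and the example addresses are hypothetical.

```python
from ipaddress import ip_address, ip_network


def unlisted_egress(egress: dict[str, str], allowlist: list[str]) -> dict[str, str]:
    """Hypothetical helper: hosts whose outbound address is not on the list."""
    networks = [ip_network(entry) for entry in allowlist]
    return {
        host: ip
        for host, ip in egress.items()
        if not any(ip_address(ip) in net for net in networks)
    }


# Assumed proxy routing: the public address used for each destination host.
egress_by_host = {
    "claude.ai": "203.0.113.10",
    "api.anthropic.com": "203.0.113.10",
    "bridge.claudeusercontent.com": "198.51.100.20",
}

print(unlisted_egress(egress_by_host, ["203.0.113.0/24"]))
# {'bridge.claudeusercontent.com': '198.51.100.20'}
```

With this routing, traffic to `claude.ai` would come from a listed address, while the features that connect through the bridge host would not.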

## Limitations

* **Claude Platform:** The allowlist covers requests to the [Claude Managed Agents](https://platform.claude.com/docs/en/managed-agents/overview) endpoints, not the agents themselves. It doesn’t apply to any networking in the Claude Managed Agents runtime. The allowlist doesn’t apply to [Claude in Amazon Bedrock](https://platform.claude.com/docs/en/build-with-claude/claude-in-amazon-bedrock), [Claude Platform on AWS](https://platform.claude.com/docs/en/build-with-claude/claude-platform-on-aws), [Claude Models on Google Cloud](https://platform.claude.com/docs/en/build-with-claude/claude-models-on-google-cloud/overview), or [Claude in Microsoft Foundry](https://platform.claude.com/docs/en/build-with-claude/claude-in-microsoft-foundry).

* **Claude Enterprise:** The allowlist has these limits:

  * Claude Design, Claude in Slack, and Claude Academy aren’t covered.
  * If Claude is working on a task in a chat when a user is blocked, the task can continue for up to 24 hours. The user can’t open or control that chat from outside the list.
  * A blocked user’s cloud scheduled tasks keep starting runs on schedule or on GitHub events, with no time limit. This applies to scheduled tasks in Cowork and in the unified Claude experience, and to [Claude Code cloud scheduled tasks](https://code.claude.com/docs/en/routines). The user can’t open or change these scheduled tasks in the Claude apps from outside the list.
  * To stop new runs for one user, remove them from the organization or take away any custom roles that give them the scheduled tasks permission. To stop new runs for every member, an owner can turn off the **Scheduled tasks** setting. It’s in the **Remote sessions** section of the [Capabilities settings](https://claude.ai/admin-settings/capabilities) page under **Organization settings** in claude.ai. Scheduled tasks that belong to Claude in Slack can keep running.

* **Key lifetime:** The allowlist limits where a key works, but not for how long. In a Claude Platform organization, set a short [key expiration](https://platform.claude.com/docs/en/manage-claude/api-keys#key-expiration) or move to [Workload Identity Federation](https://platform.claude.com/docs/en/manage-claude/workload-identity-federation), which uses short-lived tokens instead of keys. This is safer than allowlisting alone. In a Claude Enterprise organization, an Enterprise Admin API key doesn’t expire.
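
The key lifetime limit comes from location and expiration being two separate conditions. The sketch below is a simplified model of that reasoning, not how Anthropic evaluates keys. The `key_usable` helper, the dates, and the addresses are all hypothetical.

```python
from datetime import datetime, timedelta, timezone
from ipaddress import ip_address, ip_network
from typing import Optional


def key_usable(
    source_ip: str,
    now: datetime,
    allowlist: list[str],
    expires_at: Optional[datetime],
) -> bool:
    """Simplified model (assumption): a key works from a listed address until it expires."""
    listed = any(ip_address(source_ip) in ip_network(e) for e in allowlist)
    unexpired = expires_at is None or now < expires_at  # None means no expiration.
    return listed and unexpired


allowlist = ["203.0.113.0/24"]
issued = datetime(2025, 1, 1, tzinfo=timezone.utc)
later = issued + timedelta(days=90)
short_expiry = issued + timedelta(days=7)

# A leaked key used from a listed address 90 days after it was issued:
print(key_usable("203.0.113.10", later, allowlist, None))          # True
print(key_usable("203.0.113.10", later, allowlist, short_expiry))  # False
```

In this model the allowlist does nothing once an attacker reaches a listed network, and only the expiration ends the exposure.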

## Turn on the allowlist

<Steps>
  <Step title="Turn on the toggle">
    Go to your organization’s settings page:

    * **Claude Platform:** the [Security](https://platform.claude.com/settings/security) page in the Claude Console
    * **Claude Enterprise:** the [Organization and access settings](https://claude.ai/admin-settings/organization#ip-allowlist) page in claude.ai (**Organization and access** under **Organization settings**)

    Turn on the **IP allowlist** toggle. Nothing changes until you save.
  </Step>

  <Step title="Add your ranges and save">
    Click **Add entry** (Claude Console) or **Add IP range** (claude.ai), enter one or more addresses or ranges separated by commas, and press Enter. List each network that your servers, CI, and users connect from, including the one you’re connecting from now. To [avoid lockout](https://platform.claude.com/docs/en/manage-claude/ip-allowlist#avoid-locking-yourself-out), Anthropic recommends making sure the **Allow admins to access this settings page from any IP address** (Claude Console) or **Allow owners to access this settings page from any IP address** (claude.ai) checkbox is selected. Then click **Save** and confirm.
  </Step>

  <Step title="Check your traffic">
    Changes can take up to 15 minutes to apply. Watch your applications, including jobs that run only daily or weekly, for 403 `permission_error` responses, and add any address that you missed. In a Claude Enterprise organization, ask users on each network to confirm that they can still open Claude. In these organizations, changes can take longer to reach connections that are already open, the Office add-ins, and Remote Tools.
  </Step>
</Steps>
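
The traffic check can be sketched as a pass over your own request logs that answers two questions: which addresses were rejected, and which jobs haven’t run since the change had time to apply. The `JobRun` record, the `review_rollout` helper, and the sample data are hypothetical stand-ins for whatever your logging captures.

```python
from dataclasses import dataclass
from datetime import datetime, timedelta, timezone

# Changes can take up to 15 minutes to apply.
PROPAGATION = timedelta(minutes=15)


@dataclass
class JobRun:
    """Hypothetical log record for one API call made by a job."""
    job: str
    egress_ip: str
    at: datetime
    status: int
    error_type: str = ""


def review_rollout(
    runs: list[JobRun], jobs: list[str], saved_at: datetime
) -> tuple[list[str], list[str]]:
    """Return (addresses rejected since the save, jobs not yet exercised)."""
    rejected = {
        r.egress_ip
        for r in runs
        if r.at >= saved_at and r.status == 403 and r.error_type == "permission_error"
    }
    # A run inside the propagation window may predate enforcement, so it doesn't count.
    exercised = {r.job for r in runs if r.at >= saved_at + PROPAGATION}
    return sorted(rejected), sorted(set(jobs) - exercised)


saved_at = datetime(2025, 1, 1, 12, 0, tzinfo=timezone.utc)
jobs = ["api-server", "ci", "nightly-report", "weekly-export"]
runs = [
    JobRun("nightly-report", "203.0.113.11", saved_at + timedelta(minutes=5), 200),
    JobRun("api-server", "203.0.113.10", saved_at + timedelta(minutes=20), 200),
    JobRun("ci", "198.51.100.20", saved_at + timedelta(minutes=30), 403, "permission_error"),
]

rejected, pending = review_rollout(runs, jobs, saved_at)
print(rejected)  # ['198.51.100.20']
print(pending)   # ['nightly-report', 'weekly-export']
```

A 403 `permission_error` can have other causes, so check the error message and confirm that an address is yours before adding it.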

### Entry format

* **Format:** You can allowlist IPv4 or IPv6 addresses. Each entry can be a single address (`203.0.113.5`) or a CIDR range (`203.0.113.0/24`, `2001:db8::/32`) no broader than `/8` for IPv4 or `/32` for IPv6. The list holds up to 1,000 entries.
* **Public addresses only:** List the addresses that your traffic leaves your network from, not private ranges such as `10.0.0.0/8`. If you add a shared proxy address, an attacker who can connect through that proxy could use a leaked key or a stolen sign-in.
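
These rules can be checked locally before you paste entries into the settings page. The following is a minimal sketch, and the `check_entries` helper is hypothetical. It assumes that “private” means the RFC 1918 IPv4 ranges plus IPv6 unique local addresses, and it accepts ranges with host bits set (such as `203.0.113.5/24`), which the Admin API normalizes to `203.0.113.0/24`.

```python
from ipaddress import ip_network

MAX_ENTRIES = 1000
MIN_PREFIX = {4: 8, 6: 32}  # Broadest allowed prefix length per IP version.

# Assumed definition of "private": RFC 1918 ranges and IPv6 unique local addresses.
PRIVATE = [
    ip_network(n)
    for n in ("10.0.0.0/8", "172.16.0.0/12", "192.168.0.0/16", "fc00::/7")
]


def check_entries(entries: list[str]) -> list[str]:
    """Hypothetical helper: return one message per problem found."""
    problems = []
    if len(entries) > MAX_ENTRIES:
        problems.append(f"too many entries: {len(entries)}")
    for entry in entries:
        try:
            net = ip_network(entry, strict=False)  # Non-strict mode accepts ranges with host bits set.
        except ValueError:
            problems.append(f"{entry}: not a valid address or CIDR range")
            continue
        if net.prefixlen < MIN_PREFIX[net.version]:
            problems.append(f"{entry}: broader than /{MIN_PREFIX[net.version]}")
        elif any(net.version == p.version and net.subnet_of(p) for p in PRIVATE):
            problems.append(f"{entry}: private range")
    return problems


print(check_entries(["203.0.113.5", "2001:db8::/32", "10.0.0.0/8", "2001::/16"]))
# ['10.0.0.0/8: private range', '2001::/16: broader than /32']
```

The sketch lists private ranges explicitly because Python’s `is_private` attribute also returns `True` for documentation ranges such as `203.0.113.0/24`.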

## Avoid locking yourself out

When you save, the settings page checks your current address against the list to make sure you aren’t about to lock yourself out. It doesn’t check the addresses of your servers or teammates, or the address you might connect from tomorrow.

* **List every network first:** Include data centers, CI systems, offices, VPNs, proxies, and the workers of any [self-hosted sandboxes](https://platform.claude.com/docs/en/managed-agents/self-hosted-sandboxes), with their public IPv4 and IPv6 addresses. Home and mobile addresses often change without notice.
* **Keep a way back in:** Anthropic recommends selecting the **Allow admins to access this settings page from any IP address** (Claude Console) or **Allow owners to access this settings page from any IP address** (claude.ai) checkbox. Then an admin (an owner in claude.ai) can fix the list from anywhere. The downside is that an attacker who compromises an admin’s or owner’s session could update the allowlist from a remote location. If you [set up the Compliance API](https://platform.claude.com/docs/en/manage-claude/compliance-api-access) for your organization, its [Activity Feed](https://platform.claude.com/docs/en/manage-claude/compliance-activity-feed) records changes to the allowlist, so you can audit them.
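
Because the save check covers only your current address, it can help to compare a proposed list with an inventory of all your networks first. This is a minimal sketch that assumes you maintain such an inventory. The `uncovered` helper, the network names, and the ranges are hypothetical.

```python
from ipaddress import collapse_addresses, ip_network


def uncovered(
    inventory: dict[str, list[str]], proposed: list[str]
) -> list[tuple[str, str]]:
    """Hypothetical helper: inventory ranges not fully inside the proposed list."""
    entries = [ip_network(e) for e in proposed]
    # Merge adjacent entries per IP version, so that two /25s count as their /24.
    merged = {
        version: list(collapse_addresses([n for n in entries if n.version == version]))
        for version in (4, 6)
    }
    gaps = []
    for name, ranges in inventory.items():
        for cidr in ranges:
            net = ip_network(cidr)
            if not any(net.subnet_of(m) for m in merged[net.version]):
                gaps.append((name, cidr))
    return gaps


# Assumed inventory of public ranges, keyed by network name.
inventory = {
    "office": ["203.0.113.0/24", "2001:db8:1::/48"],
    "ci": ["198.51.100.7"],
    "vpn": ["192.0.2.0/28"],
}
proposed = ["203.0.113.0/25", "203.0.113.128/25", "198.51.100.7", "192.0.2.0/28"]

print(uncovered(inventory, proposed))  # [('office', '2001:db8:1::/48')]
```

Here every IPv4 range is covered, but the office’s IPv6 range is missing. The result is only as complete as the inventory.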

### If you are locked out

In a Claude Enterprise organization, admins can’t change the list, so “admin or owner” in these steps means an owner or primary owner.

1. **Reconnect from a listed network:** Connect to your office network or VPN, and then click **Try again**. If there is no **Try again** button, reload the page.
2. **Ask another admin or owner:** An admin or owner on a listed network can add your address.
3. **Fix the list from where you are:** If you are an admin or owner and the checkbox under [Keep a way back in](https://platform.claude.com/docs/en/manage-claude/ip-allowlist#avoid-locking-yourself-out) is selected, you can still reach the settings page. Open the Claude Console or Claude in a browser and click **Open IP allowlist**, or go to the [Security](https://platform.claude.com/settings/security) page ([Organization and access](https://claude.ai/admin-settings/organization#ip-allowlist) in claude.ai). Click **Add it** to add your current address, or turn off the allowlist, and then click **Save** and confirm. Access can take up to 15 minutes to return.
4. **Contact Anthropic:** If no admin or owner can reach the page, ask [Anthropic support](https://support.claude.com) to turn off the allowlist.