---
title: Manage the IP allowlist with the Admin API
url: https://platform.claude.com/docs/en/manage-claude/ip-allowlist-api
description: Read and replace your organization's IP allowlist from the systems that manage your networks.
featureMetadata:
  status: beta
  betaHeader: admin-ip-allowlist-2026-10-22
---

Suppose your organization’s [IP allowlist](https://platform.claude.com/docs/en/manage-claude/ip-allowlist) is on and your office moves to a new IP address. The allowlist blocks requests from that address until someone adds it. With the Admin API, your own systems can make that change or any other change to the list, such as removing ranges that you no longer use. They can also read the list to audit it.

The API changes the same list as the settings page in the Claude Console or claude.ai. It can’t turn the allowlist on or off. Someone who manages the allowlist, such as an admin or owner, does that in settings: see [Turn on the allowlist](https://platform.claude.com/docs/en/manage-claude/ip-allowlist#turn-on-the-allowlist).

## Before you begin

Get a credential for the organization whose list you want to manage. The credential depends on the type of organization.

### Claude Console organizations

If you have an individual account in the Claude Console, first [set up an organization](https://platform.claude.com/docs/en/manage-claude/admin-api#availability). Then, use any of the [Admin API credentials](https://platform.claude.com/docs/en/manage-claude/admin-api#authentication) to read the list:

* An [access token with the `org:admin` scope](https://platform.claude.com/docs/en/manage-claude/admin-api-keys#get-a-token-with-the-org-admin-scope), which the examples on this page use
* A [personal key or service account key](https://platform.claude.com/docs/en/manage-claude/api-keys#key-types)
* A [Console Admin API key](https://platform.claude.com/docs/en/manage-claude/admin-api-keys#create-a-key-for-a-claude-console-organization)

If you use a personal key or service account key, choose one that isn’t scoped to a workspace and whose linked account has the admin role.

To replace the list, use an access token with the `org:admin` scope.

### Claude Enterprise organizations

Your primary owner [creates an Enterprise Admin API key](https://platform.claude.com/docs/en/manage-claude/admin-api-keys#create-a-key-for-a-claude-enterprise-organization) in claude.ai, in the organization whose list you want to manage. The key reaches only that organization’s list and needs one of these scopes:

| Scope | What it allows |
| ----- | ----- |
| `read:ip_allowlist` | Read the list |
| `write:ip_allowlist` | Read and replace the list |
| `read:org_audit` | Read the list and [other organization data](https://platform.claude.com/docs/en/manage-claude/enterprise-admin-api-key-scopes#across-several-apis) |

## Update the list

A write replaces the whole list, so read the list first, and then send the full list that you want. If you’re replacing a range that is in use, follow the steps in [If you move traffic to a new range](https://platform.claude.com/docs/en/manage-claude/ip-allowlist-api#if-you-move-traffic-to-a-new-range) instead.

Every request must include the [`anthropic-version` header](https://platform.claude.com/docs/en/api/versioning) and the [beta header](https://platform.claude.com/docs/en/api/beta-headers) `anthropic-beta: admin-ip-allowlist-2026-10-22`. While the allowlist is on, send requests from an address that is on the list. IPv4 and IPv6 addresses each need their own range.

The SDKs and the `ant` CLI send the beta header for you. They read a token from `ANTHROPIC_AUTH_TOKEN` or a key from `ANTHROPIC_API_KEY`. When both are set, they send the key, so unset `ANTHROPIC_API_KEY` to use a token.
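
If you call the endpoints over plain HTTP, you set these headers yourself. The following minimal sketch builds them and picks a credential in the order described here. The `build_headers` helper is hypothetical and isn’t part of any SDK. The header names and values come from the cURL examples on this page.

```python
import os
from collections.abc import Mapping


def build_headers(env: Mapping[str, str] = os.environ) -> dict[str, str]:
    """Hypothetical helper: build headers for a raw HTTP request."""
    headers = {
        "anthropic-version": "2026-10-21",
        "anthropic-beta": "admin-ip-allowlist-2026-10-22",
    }
    api_key = env.get("ANTHROPIC_API_KEY")
    token = env.get("ANTHROPIC_AUTH_TOKEN")
    if api_key:
        # A key takes precedence when both variables are set.
        headers["x-api-key"] = api_key
    elif token:
        headers["authorization"] = f"Bearer {token}"
    else:
        raise RuntimeError("Set ANTHROPIC_AUTH_TOKEN or ANTHROPIC_API_KEY")
    return headers
```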

<Steps>
  <Step title="Read the current list">
    Send `GET /v1/organizations/ip_allowlist`:

    <CodeGroup>
      <CodeGroupItem>
        Set the `ANTHROPIC_AUTH_TOKEN` environment variable to your [access token](https://platform.claude.com/docs/en/manage-claude/admin-api-keys#get-a-token-with-the-org-admin-scope). To use a key, such as an Enterprise Admin API key, send it in the `x-api-key` header in place of `authorization`.

        ```bash cURL
        curl "https://api.anthropic.com/v1/organizations/ip_allowlist" \
          -H "authorization: Bearer $ANTHROPIC_AUTH_TOKEN" \
          -H "anthropic-version: 2026-10-21" \
          -H "anthropic-beta: admin-ip-allowlist-2026-10-22"
        ```
      </CodeGroupItem>

      ```bash CLI
      ant beta:organization:ip-allowlist retrieve
      ```

      ```python Python
      import anthropic

      client = anthropic.Anthropic()

      allowlist = client.beta.organization.ip_allowlist.retrieve()

      print(f"ranges: {', '.join(allowlist.ip_ranges)}")
      print(f"version: {allowlist.ip_ranges_version}")
      ```

      ```typescript TypeScript
      import Anthropic from "@anthropic-ai/sdk";

      const client = new Anthropic();

      const allowlist = await client.beta.organization.ipAllowlist.retrieve();

      console.log(`ranges: ${allowlist.ip_ranges.join(", ")}`);
      console.log(`version: ${allowlist.ip_ranges_version}`);
      ```

      ```csharp C#
      using System;
      using Anthropic;

      AnthropicClient client = new();

      var allowlist = await client.Beta.Organization.IPAllowlist.Retrieve();

      Console.WriteLine($"ranges: {string.Join(", ", allowlist.IPRanges)}");
      Console.WriteLine($"version: {allowlist.IPRangesVersion}");
      ```

      ```go Go
      package main

      import (
      	"context"
      	"fmt"
      	"github.com/anthropics/anthropic-sdk-go/v2"
      	"log"
      	"strings"
      )

      func main() {
      	client := anthropic.NewClient()
      	allowlist, err := client.Beta.Organization.IPAllowlist.Get(context.Background(), anthropic.BetaOrganizationIPAllowlistGetParams{})
      	if err != nil {
      		log.Fatal(err)
      	}
      	fmt.Printf("ranges: %s\n", strings.Join(allowlist.IPRanges, ", "))
      	fmt.Printf("version: %s\n", allowlist.IPRangesVersion)
      }
      ```

      ```java Java
      import com.anthropic.client.AnthropicClient;
      import com.anthropic.client.okhttp.AnthropicOkHttpClient;

      void main() {
          AnthropicClient client = AnthropicOkHttpClient.fromEnv();

          var allowlist = client.beta().organization().ipAllowlist().retrieve();

          IO.println("ranges: " + String.join(", ", allowlist.ipRanges()));
          IO.println("version: " + allowlist.ipRangesVersion());
      }
      ```

      ```php PHP
      use Anthropic\Client;

      $client = new Client();

      $allowlist = $client->beta->organization->ipAllowlist->retrieve();

      echo 'ranges: ' . implode(', ', $allowlist->ipRanges) . "\n";
      echo "version: {$allowlist->ipRangesVersion}\n";
      ```

      ```ruby Ruby
      require "anthropic"

      client = Anthropic::Client.new

      allowlist = client.beta.organization.ip_allowlist.retrieve

      puts "ranges: #{allowlist.ip_ranges.join(", ")}"
      puts "version: #{allowlist.ip_ranges_version}"
      ```

      ```rust Rust
      // cargo add anthropic --features admin
      let client = Client::from_env()?;

      let params = IpAllowlistRetrieveParams::new();
      let allowlist = client
          .beta()
          .organization()
          .ip_allowlist()
          .retrieve(params)
          .await?;

      println!("ranges: {}", allowlist.ip_ranges.join(", "));
      println!("version: {}", allowlist.ip_ranges_version);
      ```
    </CodeGroup>

    The response contains the ranges, a version that identifies this list, and the state of the allowlist:

    ```json
    {
      "type": "ip_allowlist",
      "ip_ranges": ["198.51.100.0/24", "203.0.113.0/24"],
      "ip_ranges_version": "09b7842f4c2732d8848f1d4c2fa72b037903aaa8568c48d3db55a3c7bed395a8",
      "enforcement": {
        "type": "enabled",
        "admin_access": { "type": "any_address" }
      }
    }
    ```

    `enforcement.type` is `enabled` when the allowlist is on. When the allowlist is off, `enforcement` is `{ "type": "disabled" }`. Before your first write, use `admin_access` to check that you have [a way back in](https://platform.claude.com/docs/en/manage-claude/ip-allowlist-api#keep-a-way-back-in).
  </Step>

  <Step title="Send the new list">
    <Warning>
      Any range that you leave out is removed, so one request can block your users and your other systems.
    </Warning>

    The API’s only lockout check is that the new list still covers the address you send the request from, and it runs that check only while the allowlist is on. If you remove a range that is already over the [allowlist limits](https://platform.claude.com/docs/en/manage-claude/ip-allowlist-api#limits), you can’t add it back.

    Send `POST /v1/organizations/ip_allowlist` with every range that the list should hold and the `ip_ranges_version` from your read. Both fields are required. Write each range in the allowlist’s [entry format](https://platform.claude.com/docs/en/manage-claude/ip-allowlist#entry-format). This example keeps both ranges and adds one:

    <CodeGroup>
      ```bash cURL
      curl "https://api.anthropic.com/v1/organizations/ip_allowlist" \
        -H "authorization: Bearer $ANTHROPIC_AUTH_TOKEN" \
        -H "anthropic-version: 2026-10-21" \
        -H "anthropic-beta: admin-ip-allowlist-2026-10-22" \
        -H "content-type: application/json" \
        -d '{
          "ip_ranges": ["198.51.100.0/24", "203.0.113.0/24", "2001:db8::/48"],
          "ip_ranges_version": "09b7842f4c2732d8848f1d4c2fa72b037903aaa8568c48d3db55a3c7bed395a8"
        }'
      ```

      ```bash CLI
      ant beta:organization:ip-allowlist update \
        --ip-range 198.51.100.0/24 \
        --ip-range 203.0.113.0/24 \
        --ip-range 2001:db8::/48 \
        --ip-ranges-version 09b7842f4c2732d8848f1d4c2fa72b037903aaa8568c48d3db55a3c7bed395a8
      ```

      ```python Python
      import anthropic

      client = anthropic.Anthropic()

      allowlist = client.beta.organization.ip_allowlist.update(
          ip_ranges=["198.51.100.0/24", "203.0.113.0/24", "2001:db8::/48"],
          ip_ranges_version="09b7842f4c2732d8848f1d4c2fa72b037903aaa8568c48d3db55a3c7bed395a8",
      )

      print(f"ranges: {', '.join(allowlist.ip_ranges)}")
      print(f"version: {allowlist.ip_ranges_version}")
      ```

      ```typescript TypeScript
      import Anthropic from "@anthropic-ai/sdk";

      const client = new Anthropic();

      const allowlist = await client.beta.organization.ipAllowlist.update({
        ip_ranges: ["198.51.100.0/24", "203.0.113.0/24", "2001:db8::/48"],
        ip_ranges_version: "09b7842f4c2732d8848f1d4c2fa72b037903aaa8568c48d3db55a3c7bed395a8"
      });

      console.log(`ranges: ${allowlist.ip_ranges.join(", ")}`);
      console.log(`version: ${allowlist.ip_ranges_version}`);
      ```

      ```csharp C#
      using System;
      using Anthropic;

      AnthropicClient client = new();

      var allowlist = await client.Beta.Organization.IPAllowlist.Update(new()
      {
          IPRanges = ["198.51.100.0/24", "203.0.113.0/24", "2001:db8::/48"],
          IPRangesVersion = "09b7842f4c2732d8848f1d4c2fa72b037903aaa8568c48d3db55a3c7bed395a8"
      });

      Console.WriteLine($"ranges: {string.Join(", ", allowlist.IPRanges)}");
      Console.WriteLine($"version: {allowlist.IPRangesVersion}");
      ```

      ```go Go
      package main

      import (
      	"context"
      	"fmt"
      	"github.com/anthropics/anthropic-sdk-go/v2"
      	"log"
      	"strings"
      )

      func main() {
      	client := anthropic.NewClient()

      	allowlist, err := client.Beta.Organization.IPAllowlist.Update(context.Background(), anthropic.BetaOrganizationIPAllowlistUpdateParams{
      		IPRanges:        []string{"198.51.100.0/24", "203.0.113.0/24", "2001:db8::/48"},
      		IPRangesVersion: "09b7842f4c2732d8848f1d4c2fa72b037903aaa8568c48d3db55a3c7bed395a8",
      	})
      	if err != nil {
      		log.Fatal(err)
      	}

      	fmt.Printf("ranges: %s\n", strings.Join(allowlist.IPRanges, ", "))
      	fmt.Printf("version: %s\n", allowlist.IPRangesVersion)
      }
      ```

      ```java Java
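      import com.anthropic.client.AnthropicClient;
      import com.anthropic.client.okhttp.AnthropicOkHttpClient;
      import com.anthropic.models.beta.organization.ipallowlist.IpAllowlistUpdateParams;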

      void main() {
          AnthropicClient client = AnthropicOkHttpClient.fromEnv();

          var params = IpAllowlistUpdateParams.builder()
              .addIpRange("198.51.100.0/24")
              .addIpRange("203.0.113.0/24")
              .addIpRange("2001:db8::/48")
              .ipRangesVersion("09b7842f4c2732d8848f1d4c2fa72b037903aaa8568c48d3db55a3c7bed395a8")
              .build();
          var allowlist = client.beta().organization().ipAllowlist().update(params);

          IO.println("ranges: " + String.join(", ", allowlist.ipRanges()));
          IO.println("version: " + allowlist.ipRangesVersion());
      }
      ```

      ```php PHP
      use Anthropic\Client;

      $client = new Client();

      $allowlist = $client->beta->organization->ipAllowlist->update(
          ipRanges: ['198.51.100.0/24', '203.0.113.0/24', '2001:db8::/48'],
          ipRangesVersion: '09b7842f4c2732d8848f1d4c2fa72b037903aaa8568c48d3db55a3c7bed395a8',
      );

      echo 'ranges: ' . implode(', ', $allowlist->ipRanges) . "\n";
      echo "version: {$allowlist->ipRangesVersion}\n";
      ```

      ```ruby Ruby
      require "anthropic"

      client = Anthropic::Client.new

      allowlist = client.beta.organization.ip_allowlist.update(
        ip_ranges: ["198.51.100.0/24", "203.0.113.0/24", "2001:db8::/48"],
        ip_ranges_version: "09b7842f4c2732d8848f1d4c2fa72b037903aaa8568c48d3db55a3c7bed395a8"
      )

      puts "ranges: #{allowlist.ip_ranges.join(", ")}"
      puts "version: #{allowlist.ip_ranges_version}"
      ```

      ```rust Rust
      let client = Client::from_env()?;

      let params = IpAllowlistUpdateParams::builder()
          .ip_ranges(["198.51.100.0/24", "203.0.113.0/24", "2001:db8::/48"])
          .ip_ranges_version("09b7842f4c2732d8848f1d4c2fa72b037903aaa8568c48d3db55a3c7bed395a8")
          .build();
      let allowlist = client
          .beta()
          .organization()
          .ip_allowlist()
          .update(params)
          .await?;

      println!("ranges: {}", allowlist.ip_ranges.join(", "));
      println!("version: {}", allowlist.ip_ranges_version);
      ```
    </CodeGroup>

    The request saves all of its changes or none of them. The response contains the new list, sorted as text, and its new version:

    ```json
    {
      "type": "ip_allowlist",
      "ip_ranges": ["198.51.100.0/24", "2001:db8::/48", "203.0.113.0/24"],
      "ip_ranges_version": "689c039da40902589d41bbc4bfddb1afce63a936dfdc53d9a5243dd68cab4c91",
      "enforcement": {
        "type": "enabled",
        "admin_access": { "type": "any_address" }
      }
    }
    ```

    If the version that you send no longer matches the stored list and the request would change the list, the API returns 409 `ip_allowlist_version_mismatch` and saves nothing. Read the list again, apply your change to it, and send the result.
  </Step>

  <Step title="Wait for the change to apply">
    Changes, including removals, can take up to 15 minutes to reach your traffic. In Claude Enterprise, some connections take longer: see [Turn on the allowlist](https://platform.claude.com/docs/en/manage-claude/ip-allowlist#turn-on-the-allowlist). Watch your applications for 403 responses, and add any address that you missed.
  </Step>
</Steps>
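
The read and write steps can be combined into one loop that starts over when the version no longer matches. This is a minimal sketch over plain HTTP, not the only way to do it. The `send` and `add_range` helpers and the limit of three attempts are hypothetical. It assumes an access token in `ANTHROPIC_AUTH_TOKEN`, JSON error bodies, and a new range written in the normalized form that the list holds.

```python
import json
import os
import urllib.error
import urllib.request

URL = "https://api.anthropic.com/v1/organizations/ip_allowlist"


def send(body=None):
    """Hypothetical helper: GET without a body, POST with one.

    Returns the status code and the parsed JSON response.
    """
    request = urllib.request.Request(
        URL,
        data=None if body is None else json.dumps(body).encode(),
        headers={
            "authorization": f"Bearer {os.environ['ANTHROPIC_AUTH_TOKEN']}",
            "anthropic-version": "2026-10-21",
            "anthropic-beta": "admin-ip-allowlist-2026-10-22",
            "content-type": "application/json",
        },
    )
    try:
        with urllib.request.urlopen(request, timeout=30) as response:
            return response.status, json.load(response)
    except urllib.error.HTTPError as error:
        # Assumption: error responses have a JSON body.
        return error.code, json.load(error)


def add_range(new_range, transport=send, attempts=3):
    """Hypothetical helper: add one range and keep every existing range."""
    for _ in range(attempts):
        status, current = transport()
        if not 200 <= status < 300:
            raise RuntimeError(f"Read failed with {status}: {current}")
        # Assumption: new_range is normalized, so a text match is enough.
        if new_range in current["ip_ranges"]:
            return current

        status, result = transport({
            "ip_ranges": [*current["ip_ranges"], new_range],
            "ip_ranges_version": current["ip_ranges_version"],
        })
        if 200 <= status < 300:
            return result

        # Start over from a new read only when the version didn't match.
        details = result.get("error", {}).get("details") or {}
        if details.get("error_code") != "ip_allowlist_version_mismatch":
            raise RuntimeError(f"Write failed with {status}: {result}")
    raise RuntimeError("The list kept changing between reads and writes")
```

For example, `add_range("2001:db8::/48")` makes the same change as the write example. Each attempt builds its list from a new read, so it keeps a range that someone else added in the meantime.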

## Keep a way back in

While the allowlist is on, `enforcement.admin_access.type` shows where the people who manage it, such as admins or owners, can open the settings page to fix a bad write. To change this setting, see [Avoid locking yourself out](https://platform.claude.com/docs/en/manage-claude/ip-allowlist#avoid-locking-yourself-out).

| Value | Where they can open the settings page |
| ----- | ----- |
| `any_address` | From any address, if the page is available to your organization. Test this from outside the list before you rely on it. |
| `listed_addresses_only` | Only from an address on the list |

A credential that can replace the list can also fix it, from an address that is still on the list. If neither the settings page nor such a credential works, contact [Anthropic support](https://support.claude.com).
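
A script can use this value to check a list before sending it. The following sketch reports which admin addresses would lose access to the settings page. The `admins_locked_out` helper and the sample addresses are hypothetical, and it assumes that you keep your own record of the addresses your admins use.

```python
import ipaddress


def admins_locked_out(allowlist, new_ranges, admin_addresses):
    """Hypothetical helper: admin addresses that new_ranges would shut out."""
    enforcement = allowlist["enforcement"]
    if enforcement["type"] == "disabled":
        return []
    if enforcement["admin_access"]["type"] == "any_address":
        return []

    # Treat any other value as listed_addresses_only, the stricter case.
    networks = [ipaddress.ip_network(r, strict=False) for r in new_ranges]
    return [
        address
        for address in admin_addresses
        if not any(ipaddress.ip_address(address) in n for n in networks)
    ]


# Hypothetical response fragment and admin addresses.
allowlist = {
    "enforcement": {
        "type": "enabled",
        "admin_access": {"type": "listed_addresses_only"},
    }
}
admins = ["198.51.100.7", "203.0.113.9"]
print(admins_locked_out(allowlist, ["203.0.113.0/24"], admins))
# ['198.51.100.7']
```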

## Protect the write credential

A credential that can replace the list can widen it to admit every IPv4 address. It can also block every system that the allowlist covers except the one that sends the request. In a Claude Console organization, that includes your production API traffic. An Enterprise Admin API key with `write:ip_allowlist` [keeps working after its creator changes role or leaves](https://platform.claude.com/docs/en/manage-claude/user-management#what-happens-to-an-admin-api-key-when-the-person-who-created-it-leaves). To reduce these risks, follow these practices:

* **Store fewer keys:** In a Claude Console organization, an automated job whose platform has an identity provider can use a short-lived token instead of a stored key. See [Manage WIF with the Admin API](https://platform.claude.com/docs/en/manage-claude/wif-admin-api#workload-ci-and-automation).
* **Limit who holds a key:** Store each key in a secrets manager, and delete it when you no longer use it. That includes Console Admin API keys that you created before you used this API. In Claude Enterprise, give `read:ip_allowlist` to tools that only read the list.
* **Review the list before you turn on the allowlist:** While the allowlist is off, a stolen credential can change the list from any address, and that list applies when someone turns on the allowlist.
* **Watch for changes:** If you [set up the Compliance API](https://platform.claude.com/docs/en/manage-claude/compliance-api-access), its [Activity Feed](https://platform.claude.com/docs/en/manage-claude/compliance-activity-feed) records each range that a request adds or removes. Without it, a Claude Console organization has no record of who changed the list. A write can also block the system that reads the feed, so alert when that system gets a 403.
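
One way to watch for changes, in addition to the Activity Feed, is to read the list on a schedule and compare it with a copy that you approved. This sketch turns one read into alerts. It can show what changed but not who changed it. The `audit_read` helper and the alert text are hypothetical, and it assumes that the approved ranges use the same form as the API response.

```python
def audit_read(status, body, approved_ranges):
    """Hypothetical helper: return alerts for one read of the list."""
    if status == 403:
        # A write might have removed this monitor's own address.
        return ["read refused with 403"]
    if not 200 <= status < 300:
        return [f"read failed with {status}"]

    current = set(body["ip_ranges"])
    approved = set(approved_ranges)  # Assumption: already normalized.
    alerts = [f"unexpected range: {r}" for r in sorted(current - approved)]
    alerts += [f"missing range: {r}" for r in sorted(approved - current)]
    return alerts


# Hypothetical read in which one approved range was swapped for another.
body = {"ip_ranges": ["192.0.2.0/24", "198.51.100.0/24"]}
print(audit_read(200, body, ["198.51.100.0/24", "203.0.113.0/24"]))
# ['unexpected range: 192.0.2.0/24', 'missing range: 203.0.113.0/24']
```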

## Rules and special cases

### Limits

These limits apply to the list and to your requests:

| Limit | Value |
| ----- | ----- |
| Ranges in the list | 1,000 |
| Ranges added plus ranges removed in one request | 450 |
| Broadest range that you can add | `/8` for IPv4, `/32` for IPv6 |
| Reads | 300 requests per minute for each organization |
| Writes | 60 requests per minute for each organization |

The read and write rate limits are separate from those of other Admin API endpoints. A write that changes nothing still counts toward the write limit. A range or list that is already over these limits can stay.
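
You can check a list against the size limits before you spend a write on it. This minimal sketch labels each problem with the matching error code. The `check_limits` helper is hypothetical. It assumes normalized ranges without duplicates, and it assumes that a list over 1,000 ranges is refused only when it grows.

```python
import ipaddress

MAX_RANGES = 1000
MAX_CHANGES = 450
MIN_PREFIX = {4: 8, 6: 32}  # Broadest prefix you can add, by IP version.


def check_limits(current, proposed):
    """Hypothetical helper: list the limits that a write would break."""
    added = set(proposed) - set(current)
    removed = set(current) - set(proposed)
    problems = []

    if len(added) + len(removed) > MAX_CHANGES:
        problems.append("ip_allowlist_too_many_changes")

    # Assumption: an oversized list is refused only when it grows.
    if len(proposed) > MAX_RANGES and len(proposed) > len(current):
        problems.append("ip_allowlist_too_many_ranges")

    # Only added ranges are checked, because existing broad ranges can stay.
    for entry in sorted(added):
        network = ipaddress.ip_network(entry, strict=False)
        if network.prefixlen < MIN_PREFIX[network.version]:
            problems.append(f"ip_allowlist_range_too_broad: {entry}")
    return problems


print(check_limits(["198.51.100.0/24"], ["198.51.100.0/24", "2001:db8::/31"]))
# ['ip_allowlist_range_too_broad: 2001:db8::/31']
```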

### If you move traffic to a new range

Keep both ranges on the list until the move is done:

1. Add the new range, and keep the old one.
2. Wait about 15 minutes, and confirm that the apps and traffic you’re moving work from the new range. The allowlist endpoints pick up a change within seconds, so a successful call to them doesn’t prove that the change has reached your other traffic.
3. Move the traffic.
4. Remove the old range with a request from an address that stays on the list.
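
Steps 1 and 4 are the two writes, and the lists they send can be sketched as follows. The `with_new_range` and `without_old_range` helpers and the sample addresses are hypothetical. The sketch assumes normalized ranges and that you know the public address you send the request from.

```python
import ipaddress


def with_new_range(current, new_range):
    """Hypothetical helper for step 1: keep every range and add the new one."""
    return sorted({*current, new_range})


def without_old_range(current, old_range, sender_ip):
    """Hypothetical helper for step 4: drop the old range if it's safe."""
    remaining = [r for r in current if r != old_range]
    sender = ipaddress.ip_address(sender_ip)
    # Refuse a list that leaves out the address that sends the request.
    if not any(sender in ipaddress.ip_network(r) for r in remaining):
        raise ValueError(f"{sender_ip} would not be on the new list")
    return remaining


during_move = with_new_range(["198.51.100.0/24"], "203.0.113.0/24")
print(during_move)  # ['198.51.100.0/24', '203.0.113.0/24']

after_move = without_old_range(during_move, "198.51.100.0/24", "203.0.113.9")
print(after_move)  # ['203.0.113.0/24']
```

In practice, pass the list from a new read to `without_old_range`, because the list might have changed during the move.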

### If you need more than 450 changes

Each range that you add or remove is one change. Every list that you save along the way takes effect, so keep your own address in each one.

1. Read the list, and choose up to 450 changes toward your target. Add ranges before you remove the ones they replace.
2. Send the list with those changes.
3. Repeat with the list and `ip_ranges_version` from each response until the list matches your target.

A full list has no room to hold old and new ranges together. First, remove ranges that nothing uses, or combine several into one broader range.
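
One way to choose each batch is to finish every addition before any removal. The `next_list` helper in this sketch is hypothetical, and so are the sample ranges. It assumes normalized ranges, and it simulates the writes instead of sending them.

```python
MAX_RANGES = 1000
MAX_CHANGES = 450


def next_list(current, target):
    """Hypothetical helper: the next list to send on the way to target."""
    current_set, target_set = set(current), set(target)
    to_add = sorted(target_set - current_set)
    if to_add:
        # Old and new ranges must fit on the list together.
        if len(current_set | target_set) > MAX_RANGES:
            raise ValueError("Remove or combine ranges first")
        return sorted(current_set.union(to_add[:MAX_CHANGES]))

    to_remove = sorted(current_set - target_set)
    return sorted(current_set.difference(to_remove[:MAX_CHANGES]))


# Hypothetical move from 500 old ranges to 500 new ones.
current = [f"2001:db8:{i:x}::/48" for i in range(1, 501)]
target = [f"2001:db8:{i:x}::/48" for i in range(501, 1001)]

sizes = []
while set(current) != set(target):
    # A real loop would send this list and continue from the response.
    current = next_list(current, target)
    sizes.append(len(current))
print(sizes)  # [950, 1000, 550, 500]
```

With this order, each saved list contains either the whole starting list or the whole target list. If both cover your address, every list along the way covers it too.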

### If you compare the list with your own copy

The API normalizes each range:

| You send | The list holds |
| ----- | ----- |
| `203.0.113.5/24` | `203.0.113.0/24` |
| `203.0.113.5` | `203.0.113.5/32` |
| `2001:DB8:0:0::/48` | `2001:db8::/48` |

`ip_ranges_version` depends only on the ranges, so identical lists have the same version, whether the allowlist is on or off.
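
To avoid false differences, normalize your copy before you compare it. Python’s `ipaddress` module produces the same results as the three rows in the table. The `normalize` and `same_list` helpers are hypothetical.

```python
import ipaddress


def normalize(entry):
    """Hypothetical helper: clear host bits, add the prefix, shorten IPv6."""
    return str(ipaddress.ip_network(entry, strict=False))


def same_list(local_entries, stored_ranges):
    """Hypothetical helper: compare the two lists, ignoring order."""
    return {normalize(e) for e in local_entries} == set(stored_ranges)


print(normalize("203.0.113.5/24"))  # 203.0.113.0/24
print(normalize("203.0.113.5"))  # 203.0.113.5/32
print(normalize("2001:DB8:0:0::/48"))  # 2001:db8::/48
```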

### If a request fails

A refused request saves nothing. After a timeout, a 503, or an automatic retry, an earlier attempt might have been saved. Wait a few seconds and read the list before you try again. If nothing else changed the list, repeating a write that was saved changes nothing.
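
The new read shows which of three cases you are in. The following sketch compares it with the write whose result you don’t know. The `resolve_uncertain_write` helper, its return values, and the short version strings are hypothetical, and it assumes that you sent normalized ranges.

```python
def resolve_uncertain_write(sent, fresh):
    """Hypothetical helper: sent is your request body, fresh is a new read."""
    if set(fresh["ip_ranges"]) == set(sent["ip_ranges"]):
        return "done"  # The stored list already matches what you sent.
    if fresh["ip_ranges_version"] == sent["ip_ranges_version"]:
        return "resend"  # The list is still the one you based the write on.
    return "reapply"  # The list differs from both; start from the new read.


# Hypothetical request body and read.
sent = {
    "ip_ranges": ["198.51.100.0/24", "203.0.113.0/24"],
    "ip_ranges_version": "v1",
}
fresh = {"ip_ranges": ["198.51.100.0/24"], "ip_ranges_version": "v1"}
print(resolve_uncertain_write(sent, fresh))  # resend
```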

Errors follow the format in [Claude API errors](https://platform.claude.com/docs/en/api/errors). The code is in `error.details.error_code`, and the other fields named here are beside it in `error.details`.

| Status and code | Cause and solution |
| ----- | ----- |
| 400 | The body, a range, a query parameter, or the `anthropic-version` header isn’t valid. Fix the field that the message names. |
| 400 `ip_allowlist_would_lock_out` | The allowlist is on, and the new list leaves out your address. Add a range that covers the address returned in `current_ip`. |
| 400 `ip_allowlist_cannot_remove_last_range` | The allowlist is on, and the new list is empty. Keep a range, or turn off the allowlist in settings first. |
| 400 `ip_allowlist_duplicate_range` | Two entries are the same network. Keep one entry for the network returned in `ip_range`. |
| 400 `ip_allowlist_range_too_broad` | A range that you add is broader than the [broadest allowed range](https://platform.claude.com/docs/en/manage-claude/ip-allowlist-api#limits). Split the range returned in `ip_range` into narrower ones. |
| 400 `ip_allowlist_too_many_ranges` | The list would grow past the [list size limit](https://platform.claude.com/docs/en/manage-claude/ip-allowlist-api#limits). Remove or combine ranges. |
| 400 `ip_allowlist_too_many_changes` | The request makes too many changes. [Use several requests](https://platform.claude.com/docs/en/manage-claude/ip-allowlist-api#if-you-need-more-than-450-changes). |
| 400 `organization_type_not_supported` | These endpoints don’t serve the organization’s type, such as an organization that is no longer on Claude Enterprise. Use a credential from a Claude Console or Claude Enterprise organization. |
| 401 | The credential is missing or not valid, it’s scoped to a workspace, or it was created for a parent organization and not in one of its organizations. Use a credential for this organization from [Before you begin](https://platform.claude.com/docs/en/manage-claude/ip-allowlist-api#before-you-begin). |
| 403 | The Enterprise Admin API key lacks the required scope, or the linked account’s role can’t manage the allowlist. Use a credential that has the required access. |
| 403 `sandbox_egress_restricted` | The request came from a Claude sandbox with restricted network access. Send the request from outside the sandbox. |
| 403 or 404 | A cloud platform manages the organization. These endpoints aren’t available there: see [IP allowlist limitations](https://platform.claude.com/docs/en/manage-claude/ip-allowlist#limitations). |
| 403 `ip_not_in_allowed_range` | The allowlist is on, and your address isn’t on it. Send the request from a listed address. If you just added its range, try again later. |
| 403 `ip_allowlist_changes_disabled` | Anthropic sets this organization’s list, so you can read it but not replace it. Contact [Anthropic support](https://support.claude.com). |
| 404 | The beta header is missing, the access token lacks the `org:admin` scope, or the credential doesn’t match your organization type. Individual Claude Console accounts and organizations that can’t use these endpoints also get this error. Send the header with a credential from [Before you begin](https://platform.claude.com/docs/en/manage-claude/ip-allowlist-api#before-you-begin). If that fails, contact [Anthropic support](https://support.claude.com). |
| 409 `ip_allowlist_version_mismatch` | The version doesn’t match the stored list. Read the list, apply your change, and send it again. |
| 409 `ip_allowlist_busy` | Another change to the organization was in progress. Wait a few seconds, and send the request again. |
| 429 | You are over a rate limit. Wait for the time in the `retry-after` header. |
| 503 | The list couldn’t be read or saved, or the save couldn’t be confirmed. Read the list, and then try again. |
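
An automated job needs to tell the errors it can retry from the ones that need a fix. This is a minimal sketch of that choice, based on the table. The `next_action` helper, its action names, and the five-second default wait are hypothetical. It assumes lowercase header names and a `retry-after` value in seconds.

```python
DEFAULT_WAIT = 5.0  # Assumption: stands in for "a few seconds".


def next_action(status, body, headers):
    """Hypothetical helper: return an action and a wait time in seconds."""
    details = body.get("error", {}).get("details") or {}
    code = details.get("error_code")

    if code == "ip_allowlist_version_mismatch":
        return "read_again", 0.0
    if code == "ip_allowlist_busy":
        return "resend", DEFAULT_WAIT
    if status == 429:
        # Assumption: retry-after holds a number of seconds.
        return "resend", float(headers.get("retry-after", DEFAULT_WAIT))
    if status == 503:
        # The write might have been saved, so read before trying again.
        return "read_again", DEFAULT_WAIT
    # Leave every other error for a person to review.
    return "stop", 0.0


print(next_action(429, {}, {"retry-after": "12"}))  # ('resend', 12.0)
```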
