---
title: Access Transparency
url: https://platform.claude.com/docs/en/manage-claude/access-transparency
description: Receive an audit record of human access to your organization's data by Anthropic personnel through the Compliance API.
---

Learn how Access Transparency creates a record of human access to your organization’s data by Anthropic personnel, what it covers, and how to receive events through the Compliance API.

<Note>
  When Access Transparency is enabled for your organization:

  * Each human view of your retained data (see [covered content](https://platform.claude.com/docs/en/manage-claude/access-transparency#what-access-transparency-covers)) by an Anthropic employee writes an `anthropic_access` activity to your [Compliance API Activity Feed](https://platform.claude.com/docs/en/manage-claude/compliance-activity-feed).
  * Access occurs only for safety review or incident response. See [Reason codes](https://platform.claude.com/docs/en/manage-claude/access-transparency#reason-codes).

  Access Transparency is available to eligible customers. For eligibility, refer to your contract terms or contact your Anthropic account representative. You can’t turn Access Transparency off in the Claude Console or through the API.
</Note>

## How Access Transparency works

Anthropic personnel access customer content only under defined conditions. Access Transparency is designed to make such access visible to you. The design rests on the following principles:

* **Human access occurs only under a published reason code.**
* **Human views of your covered content are recorded.** Anthropic’s internal tooling that can reach your covered content is instrumented to emit an event on each view.
* **Events represent human access, not automated processing.** Anthropic’s automated safety systems process your content in a secured pipeline with no interactive human access; that processing does not generate `anthropic_access` events. The one event automated processing can initiate is a `cmek_preserve` preservation record (see [CMEK content preservation](https://platform.claude.com/docs/en/manage-claude/access-transparency#cmek-content-preservation)).
* **Events arrive on your existing feed.** Activities are accessible through your [Compliance API Activity Feed](https://platform.claude.com/docs/en/manage-claude/compliance-activity-feed). Existing credentials, audit, export, and SIEM integrations for the Compliance API still apply.
* **Events are tamper-evident.** Each event recorded after your organization’s [transparency log](https://platform.claude.com/docs/en/manage-claude/access-transparency-log) (beta) is created is also committed to that log. The log is an append-only, signed record that you can verify independently of Anthropic’s serving systems.

## What Access Transparency covers

* **Covered content:** Access Transparency covers prompt and response content sent through the Claude Messages API or Claude Code sessions. The following two lists narrow this scope, and the exclusions in [What Access Transparency does not cover](https://platform.claude.com/docs/en/manage-claude/access-transparency#what-access-transparency-does-not-cover) also apply:

  * **APIs and features:** The same ones that zero data retention (ZDR) covers. The [feature eligibility table](https://platform.claude.com/docs/en/manage-claude/api-and-data-retention#feature-eligibility) in Anthropic’s data retention guide marks them as ZDR eligible.
  * **Products and platforms:** Only those that the [Surface eligibility](https://platform.claude.com/docs/en/manage-claude/access-transparency#surface-eligibility) table lists as covered.

* **Manual views by Anthropic personnel:** Manual views of your covered content by Anthropic reviewers generate events.

## What Access Transparency does not cover

* **Automated processing:** Model serving, safety classifiers, and abuse-detection pipelines process your content as part of normal operation and do not generate `anthropic_access` events. Preservation initiated by automated processing does generate a `cmek_preserve` event (see [CMEK content preservation](https://platform.claude.com/docs/en/manage-claude/access-transparency#cmek-content-preservation)).
* **Your own organization’s activity:** Your API calls, admin actions, and Compliance API reads are covered by standard [Activity Feed](https://platform.claude.com/docs/en/manage-claude/compliance-activity-feed) event types.
* **Claude for Enterprise and Claude Apps:** claude.ai Enterprise seats, Claude for Work, Cowork, and Claude in Chrome are not covered.
* **Claude consumer products:** Claude Free, Pro, Max, and Ultra plans are not covered.
* **Partner-operated platforms:** Claude Models on Google Cloud (Google managed) and Amazon Bedrock are not covered. Refer to those platforms’ transparency controls.
* **Anything ZDR does not cover:** APIs, features, and products outside ZDR, such as the Files API, Anthropic-hosted stateful applications, and the Message Batches API, are not covered.
* **Data in customer-owned storage:** On Claude Platform (the Claude API), Access Transparency has no record for data in [customer-owned storage](https://platform.claude.com/docs/en/manage-claude/enterprise-frontier-safeguards/customer-owned-storage).
* **Workspaces without Access Transparency:** If Access Transparency is on for only some of your workspaces, your other workspaces get no records.
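
The coverage rules combine as a conjunction: content must pass every check. The following is a minimal sketch of that logic for an internal checklist. The `at_covered` helper and its `yes`/`no` arguments are hypothetical, and you supply the answers from the eligibility tables and your own configuration.

```bash
# Hypothetical helper; every argument is "yes" or "no".
#   $1: the API or feature is ZDR eligible
#   $2: the surface is listed as covered
#   $3: the data is in customer-owned storage on Claude Platform
#   $4: Access Transparency is on for the workspace
at_covered() {
  if [ "$1" != "yes" ]; then
    echo "not covered: outside ZDR"
  elif [ "$2" != "yes" ]; then
    echo "not covered: surface"
  elif [ "$3" = "yes" ]; then
    echo "not covered: customer-owned storage"
  elif [ "$4" != "yes" ]; then
    echo "not covered: workspace"
  else
    echo "covered"
  fi
}

at_covered yes yes no yes   # covered
at_covered yes yes no no    # not covered: workspace
```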

## Getting started

If your organization has [Enterprise Frontier Safeguards](https://platform.claude.com/docs/en/manage-claude/enterprise-frontier-safeguards/overview) or Enterprise Data Controls, you don’t need to request Access Transparency. On Claude Platform, Claude Platform on AWS, and Claude Models on Google Cloud (Anthropic managed), it turns on automatically for a workspace when you take certain steps in that workspace. For the list of steps, see [Check Access Transparency](https://platform.claude.com/docs/en/manage-claude/enterprise-frontier-safeguards/human-review-and-access-transparency#check-access-transparency).

To enable Access Transparency for your whole organization:

<Steps>
  <Step title="Request Access Transparency">
    Contact your Anthropic account representative.
  </Step>

  <Step title="Anthropic reviews eligibility">
    Anthropic confirms your organization meets the eligibility criteria and enables the capability at the organization level.
  </Step>

  <Step title="Receive events through the Compliance API">
    `anthropic_access` activities appear in your existing Activity Feed, which you read with your current Compliance Access Key; no new endpoint or credentials are required. If the Compliance API is off for your organization, see [Set up the Compliance API](https://platform.claude.com/docs/en/manage-claude/compliance-api-access#set-up-the-compliance-api) to turn it on and create a key.
  </Step>
</Steps>

When Anthropic enables Access Transparency for your organization, it covers all workspaces.

### Access Transparency with customer-managed keys

Before you attach a [customer-managed encryption key](https://platform.claude.com/docs/en/manage-claude/cmek) (CMEK), [turn on the Compliance API](https://platform.claude.com/docs/en/manage-claude/compliance-api-access#set-up-the-compliance-api) and check that Anthropic has approved your organization for Access Transparency. If either is missing, Anthropic can refuse to attach the key. Enterprise Frontier Safeguards and Enterprise Data Controls include that approval. To request the approval without either product, contact your Anthropic account representative. The approval alone doesn’t turn on Access Transparency.

Attaching a key can turn on Access Transparency. The first of the following cases that fits your organization determines where it turns on:

* **Offering Enterprise Frontier Safeguards to your customers:** This case covers the organization that carries your customers’ traffic. Attaching a key doesn’t turn on Access Transparency for that whole organization. It turns on for one workspace at a time. See [When and where Access Transparency turns on](https://platform.claude.com/docs/en/manage-claude/enterprise-frontier-safeguards/platforms-workspace-rules#when-it-turns-on).
* **Claude Platform, Claude Platform on AWS, or Claude Models on Google Cloud (Anthropic managed):** It turns on only for the workspace that you attach the key to.
* **Claude Enterprise:** It turns on for your whole organization, but it doesn’t cover content in claude.ai. See [What Access Transparency does not cover](https://platform.claude.com/docs/en/manage-claude/access-transparency#what-access-transparency-does-not-cover).

Attaching a key doesn’t turn on Access Transparency for other organizations under your [parent organization](https://platform.claude.com/docs/en/manage-claude/compliance-api-access#which-key-do-you-need).
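
Because the first matching case wins, order matters: an organization that offers Enterprise Frontier Safeguards to its customers follows that rule even if it also runs on Claude Platform. The following minimal sketch encodes the order. The function name and the platform labels are hypothetical, not API values.

```bash
# Hypothetical helper: where attaching a key can turn on Access Transparency.
#   $1: "yes" if the organization carries customers' traffic under
#       Enterprise Frontier Safeguards, otherwise "no"
#   $2: a hypothetical platform label
scope_after_key() {
  # Checked first, so it overrides the platform cases.
  if [ "$1" = "yes" ]; then
    echo "one workspace at a time"
    return 0
  fi
  case "$2" in
    claude-platform | claude-platform-aws | google-cloud-anthropic-managed)
      echo "only the workspace the key is attached to" ;;
    claude-enterprise)
      echo "whole organization, excluding claude.ai content" ;;
    *)
      echo "no listed case"
      return 1 ;;
  esac
}

scope_after_key yes claude-platform    # one workspace at a time
scope_after_key no claude-enterprise   # whole organization, excluding claude.ai content
```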

If you already have a key attached, Access Transparency might not be on. To check, contact your Anthropic account representative.

Anthropic records Access Transparency events even while the Compliance API is off, but you can read them only while it’s on. To read them:

1. [Turn on the Compliance API](https://platform.claude.com/docs/en/manage-claude/compliance-api-access#set-up-the-compliance-api).
2. Read the [Activity Feed](https://platform.claude.com/docs/en/manage-claude/compliance-activity-feed) with a [Compliance Access Key or an Admin API key](https://platform.claude.com/docs/en/manage-claude/compliance-api-access#which-key-do-you-need). Create an Admin API key after you turn on the Compliance API, because a key created earlier can’t read the feed.

On Claude Platform on AWS, sign in to the Claude Console from the AWS Console with the Admin role. Turn on the **Compliance API** toggle on the [Compliance](https://platform.claude.com/data-controls/compliance) page. Then, read the feed. Your IAM policy must allow `UpdateComplianceSettings` for the toggle and [`ListComplianceActivities`](https://platform.claude.com/docs/en/api/claude-platform-on-aws-iam-actions#compliance) for the feed. The `AnthropicFullAccess` policy includes both.
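
If you prefer a narrower policy than `AnthropicFullAccess`, the following minimal sketch prints an IAM policy document that allows only those two actions. The service prefix is not given on this page, so `SERVICE_PREFIX` is a placeholder you replace with the value from the IAM actions reference. The `compliance_policy` name is hypothetical.

```bash
# Hypothetical helper: prints an IAM policy for the toggle and the feed.
#   $1: the IAM service prefix (look it up; it is not defined here)
compliance_policy() {
  cat <<EOF
{
  "Version": "2012-10-17",
  "Statement": [
    {
      "Effect": "Allow",
      "Action": [
        "$1:UpdateComplianceSettings",
        "$1:ListComplianceActivities"
      ],
      "Resource": "*"
    }
  ]
}
EOF
}

compliance_policy "SERVICE_PREFIX"
```

`UpdateComplianceSettings` is the action for the toggle, and `ListComplianceActivities` is the action for the feed.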

## Receiving Access Transparency events

Access Transparency events are delivered as the `anthropic_access` activity type on the Compliance API Activity Feed. Filter with `activity_types[]`:

```bash
# List up to 50 anthropic_access activities; -G sends the values as query parameters.
curl --fail-with-body -sS -G \
  "https://api.anthropic.com/v1/compliance/activities" \
  --data-urlencode "activity_types[]=anthropic_access" \
  --data-urlencode "limit=50" \
  -H "x-api-key: $ANTHROPIC_COMPLIANCE_ACCESS_KEY" \
  -H "anthropic-version: 2026-10-21"
```

Pagination, date-range filtering (`created_at.gte` / `.lt`), and the response envelope (`has_more`, `first_id`, `last_id`) are shared with the rest of the Activity Feed. See [Query the Activity Feed](https://platform.claude.com/docs/en/manage-claude/compliance-activity-feed).
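
The following minimal sketch combines a date range with cursor pagination and prints one activity per line. It assumes `jq` is installed, that activities are returned in a `data` array, and that the cursor parameter is named `after_id`. Neither name appears on this page, so confirm both in the Activity Feed reference. The function name is hypothetical.

```bash
# Hypothetical helper: prints every anthropic_access activity created in [$1, $2).
# Assumptions: results are in "data" and the cursor parameter is "after_id".
fetch_access_events() {
  start=$1
  end=$2
  cursor=""
  while :; do
    # The cursor argument is added only after the first page.
    page=$(curl --fail-with-body -sS -G \
      "https://api.anthropic.com/v1/compliance/activities" \
      --data-urlencode "activity_types[]=anthropic_access" \
      --data-urlencode "created_at.gte=$start" \
      --data-urlencode "created_at.lt=$end" \
      --data-urlencode "limit=50" \
      ${cursor:+--data-urlencode "after_id=$cursor"} \
      -H "x-api-key: $ANTHROPIC_COMPLIANCE_ACCESS_KEY" \
      -H "anthropic-version: 2026-10-21") || {
      printf '%s\n' "$page" >&2   # show the error body
      return 1
    }
    printf '%s\n' "$page" | jq -c '.data[]'
    # Stop when the envelope reports no further pages.
    [ "$(printf '%s\n' "$page" | jq -r '.has_more')" = "true" ] || break
    cursor=$(printf '%s\n' "$page" | jq -r '.last_id')
  done
}
```

For example, `fetch_access_events 2026-06-01T00:00:00Z 2026-06-08T00:00:00Z` requests one week of events.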

Turning the Compliance API off stops your access to Access Transparency events, not their recording. The Activity Feed returns them after the Compliance API is turned back on.

Each `anthropic_access` activity carries the standard Activity fields plus fields specific to Access Transparency. The following table describes the fields of these events:

| Field | Type | Description |
| ----- | ----- | ----- |
| `id` | string | Unique identifier for this activity |
| `accessed_at` | RFC 3339 string | When the access occurred. Might be earlier than when the activity becomes visible in your feed |
| `created_at` | RFC 3339 string | When Anthropic recorded the event. An event usually becomes visible in your feed shortly after; see [Transparency log timing](https://platform.claude.com/docs/en/manage-claude/access-transparency-log#timing) for when it can lag |
| `actor` | object | Always `{ "type": "anthropic_actor", "email_address": null }`. Individual employee identity is not disclosed |
| `accessor_department` | string | The Anthropic team that performed the access (for example, `Safeguards`) |
| `reason_code` | enum | See [Reason codes](https://platform.claude.com/docs/en/manage-claude/access-transparency#reason-codes) |
| `resource_details.type` | enum | The type of resource accessed. Currently only `message`; more types might be added |
| `resource_details.id` | string or null | Identifier of the content accessed |
| `resource_details.parent` | string or null | Identifier of the content’s parent (for example, the ID of the conversation that contains a message). `null` or omitted until resources with parents are supported |
| `organization_id` | string | The organization the content belongs to. Tagged ID format (`org_...`) |
| `organization_uuid` | string | The organization the content belongs to. UUID format |
| `workspace_id` | string or null | The workspace the content belongs to |
| `workspace_uuid` | string | The workspace the content belongs to. UUID format. Present when the access was scoped to a workspace, and absent otherwise. Not one of the transparency log’s [leaf fields](https://platform.claude.com/docs/en/manage-claude/access-transparency-log#how-an-event-becomes-a-leaf), so an inclusion proof does not cover it |
| `transparency_log_leaf_index` | integer | The event’s zero-based position in your organization’s transparency log (beta). Present whenever the event has a leaf, and absent otherwise. See [Verify Access Transparency events with the transparency log](https://platform.claude.com/docs/en/manage-claude/access-transparency-log) |
| `user_profile_id` | string | The [user profile](https://platform.claude.com/docs/en/manage-claude/user-profiles) the accessed or preserved content was created under. Tagged ID format (`uprof_...`). Present only when the content was created under a user profile |

Example `anthropic_access` activity:

```json
{
  "id": "activity_013b013744txqZtFHLUaRqLr",
  "type": "anthropic_access",
  "created_at": "2026-06-08T17:12:09.812446Z",
  "accessed_at": "2026-06-08T17:12:06.478035Z",
  "organization_id": "org_0910d9133038914eta7i3vt",
  "actor": { "type": "anthropic_actor", "email_address": null },
  "resource_details": { "type": "message", "id": "msg_1234ABCD" },
  "accessor_department": "Safeguards",
  "reason_code": "safety_review",
  "organization_uuid": "5b236db4-3fb4-4bf3-a560-b5e266038a15",
  "transparency_log_leaf_index": 41
}
```
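
Several fields can be `null` or absent, so a parser should not require them. The following minimal sketch, assuming `jq` is installed, flattens each activity into one tab-separated row. The function name, the column choice, and the `-` placeholder are illustrative assumptions.

```bash
# Hypothetical helper: reads activity objects on stdin, prints one TSV row each.
# Columns: id, accessed_at, reason_code, resource ID, workspace ID, leaf index.
# "-" (an assumed placeholder) stands in for null or absent values.
summarize_activity() {
  jq -r '[
    .id,
    .accessed_at,
    .reason_code,
    (.resource_details.id // "-"),
    (.workspace_id // "-"),
    ((.transparency_log_leaf_index // "-") | tostring)
  ] | @tsv'
}
```

The `//` operator in `jq` replaces only `null` and `false`, so a zero-based leaf index of `0` is kept rather than replaced by the placeholder.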

## CMEK content preservation

In rare cases, Anthropic preserves specific content beyond the standard retention window (for example, when a safety review confirms severely harmful content that must be retained for an ongoing investigation). Preservation is itself a logged, customer-visible action:

* **A preservation event is written to your feed.** When content is preserved, an event with type `cmek_preserve` is written to your Compliance API Activity Feed. Preservation events carry the same fields as an `anthropic_access` event; only the event type differs, so a parser that handles one handles both. See [Reason codes](https://platform.claude.com/docs/en/manage-claude/access-transparency#reason-codes).
* **A preservation event is written regardless of how the preservation was initiated.** Preservation ordinarily follows human review of the content, but the event is written whether a human reviewer or an automated safety pipeline initiated it. The record shows that your content’s retention state changed, regardless of who or what changed it.
* **For CMEK organizations, preservation is a visible key movement.** Preserved content is re-encrypted outside your customer-managed key so that the investigation can continue independently of your key. The preservation event is your record that this occurred. All other retained content remains under your key.

Filter for preservation events the same way as access events:

```bash
# List up to 50 cmek_preserve activities; only the activity type filter changes.
curl --fail-with-body -sS -G \
  "https://api.anthropic.com/v1/compliance/activities" \
  --data-urlencode "activity_types[]=cmek_preserve" \
  --data-urlencode "limit=50" \
  -H "x-api-key: $ANTHROPIC_COMPLIANCE_ACCESS_KEY" \
  -H "anthropic-version: 2026-10-21"
```

Example `cmek_preserve` activity:

```json
{
  "id": "activity_01AbCdEfGhJkMnPqRsTuVwXy",
  "type": "cmek_preserve",
  "created_at": "2026-07-02T09:41:53.204118Z",
  "accessed_at": "2026-07-02T09:41:50.118764Z",
  "organization_id": "org_0123456789abcdefghijklmn",
  "actor": { "type": "anthropic_actor", "email_address": null },
  "resource_details": { "type": "message", "id": "msg_0ExampleExampleExample" },
  "accessor_department": "Safeguards",
  "reason_code": "policy_violation_investigation",
  "organization_uuid": "00000000-1111-2222-3333-444444444444",
  "transparency_log_leaf_index": 57
}
```

For preservation events, `accessed_at` records when the content was preserved.
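
Because both event types share their fields, one handler can process them and branch only on `type`. The following is a minimal sketch that assumes `jq` is installed, that `activity_types[]` can be repeated to select several types, and that activities are returned in a `data` array. Both function names are hypothetical.

```bash
# Hypothetical helper: requests one page with both event types.
# Assumption: repeating activity_types[] selects both types.
fetch_transparency_page() {
  curl --fail-with-body -sS -G \
    "https://api.anthropic.com/v1/compliance/activities" \
    --data-urlencode "activity_types[]=anthropic_access" \
    --data-urlencode "activity_types[]=cmek_preserve" \
    --data-urlencode "limit=50" \
    -H "x-api-key: $ANTHROPIC_COMPLIANCE_ACCESS_KEY" \
    -H "anthropic-version: 2026-10-21"
}

# Hypothetical helper: reads a page on stdin, prints one line per event.
# accessed_at is the view time or the preservation time, depending on type.
# Assumption: activities are in "data".
describe_events() {
  jq -r '.data[]
    | (if .type == "cmek_preserve" then "preserved" else "viewed" end) as $verb
    | "\(.resource_details.id // "unknown") \($verb) at \(.accessed_at): \(.reason_code)"'
}
```

Run them together with `fetch_transparency_page | describe_events`.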

## Reason codes

The set of reason codes is closed. Anthropic will update this page if it introduces a new code.

| Code | Meaning |
| ----- | ----- |
| `safety_review` | Content was viewed as part of a usage-policy or safety investigation |
| `incident_response` | Content was viewed while investigating an incident affecting your organization |
| `policy_violation_investigation` | Content was preserved during a Trust and Safety policy-violation investigation |
| `csae_report` | Content was preserved as evidence for a child safety (CSAE) report |
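
Since the set is closed, an unrecognized code is worth flagging rather than silently dropping. The following minimal sketch groups the codes by the **Meaning** column. The function name and the `view`, `preservation`, and `unknown` labels are hypothetical, and the event’s `type` field remains the better signal for which kind of event you received.

```bash
# Hypothetical helper: maps a reason code to an assumed label.
# Returns a nonzero status for codes that are not in the published table.
reason_kind() {
  case "$1" in
    safety_review | incident_response)
      echo "view" ;;
    policy_violation_investigation | csae_report)
      echo "preservation" ;;
    *)
      echo "unknown"
      return 1 ;;
  esac
}

reason_kind safety_review   # view
reason_kind csae_report     # preservation
```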

## Surface eligibility

The following table lists which surfaces are covered by Access Transparency. Coverage means human access to content from that surface generates `anthropic_access` events.

| Surface | Covered | Details |
| ----- | ----- | ----- |
| Claude API (`api.anthropic.com`) | Yes | Prompts, completions, and data directly embedded in the API inputs |
| Claude Code (using an API key) | Yes | API traffic from Claude Code is covered as Claude API traffic |
| Claude Platform on AWS | Yes | Claude Platform on AWS generates Access Transparency events within the Compliance API (not AWS CloudTrail) |
| Claude Models on Google Cloud (Anthropic managed) | Yes | Claude Models on Google Cloud (Anthropic managed) generates Access Transparency events within the Compliance API, which you [read with Google Cloud credentials](https://platform.claude.com/docs/en/manage-claude/compliance-api-access#set-up-the-compliance-api) |
| Message Batches API and Files API (`api.anthropic.com`) | No | As with ZDR, these APIs are not covered |
| Claude for Enterprise (claude.ai seats) | No | Not covered |
| Claude for Work | No | Not covered |
| Claude Free, Pro, Max, Ultra | No | Consumer plans are not eligible |
| Playground (Claude Console) | No | Not covered |
| Microsoft Foundry | No | Not available |
| Amazon Bedrock, Claude Models on Google Cloud (Google managed) | No | Partner-operated platforms; refer to those platforms’ transparency controls |

## Limitations and exclusions

### Coverage timing

Access Transparency applies from the time it is enabled for your organization or workspace. Content already in your retention window at enablement might also generate events when accessed, but Anthropic does not guarantee coverage for content written before enablement. Treat your enablement date as the start of reliable coverage. Coverage might take up to 2 hours to begin after Access Transparency is enabled.
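
These rules split content into three periods around the enablement time. The following minimal sketch classifies a write time accordingly. It assumes GNU `date`, and it reads the 2-hour delay conservatively by treating anything written in that interval as uncertain. The function name, labels, and timestamps are hypothetical.

```bash
# Hypothetical helper; requires GNU date.
#   $1: enablement time, $2: time the content was written (RFC 3339)
coverage_status() {
  enabled=$(date -u -d "$1" +%s) || return 1
  written=$(date -u -d "$2" +%s) || return 1
  if [ "$written" -lt "$enabled" ]; then
    echo "not guaranteed"      # written before enablement
  elif [ "$written" -lt $((enabled + 2 * 3600)) ]; then
    echo "uncertain"           # assumed cautious reading of the 2-hour delay
  else
    echo "covered"
  fi
}

coverage_status 2026-06-08T09:00:00Z 2026-06-08T10:30:00Z   # uncertain
```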

### Notification timing

`anthropic_access` and `cmek_preserve` events are delivered to your Compliance API feed within 2 business days of the access or preservation they record. Do not treat this feed as a real-time alerting channel.

The `accessed_at` timestamp reflects when the access occurred, which might be up to 2 business days before the activity becomes visible in your feed. The `created_at` field reflects the time Anthropic recorded the event, and the event usually becomes visible in your feed shortly after that time.

These events do not follow the Activity Feed’s usual 1-minute [indexing lag](https://platform.claude.com/docs/en/manage-claude/compliance-integration-patterns#window-polling): an event can become visible up to 2 business days after its `created_at`. If you poll the feed by `created_at` window, overlap consecutive windows by at least 2 business days for `anthropic_access` and `cmek_preserve` events so that a late-indexed event is not dropped.
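
One way to apply the overlap is a fixed calendar lookback combined with deduplication by `id`. Any 4 calendar days include at most one Saturday and one Sunday worth of time, so they span at least 2 business days when no holiday intervenes. The following minimal sketch assumes GNU `date` and a Monday to Friday week, and uses 5 days to allow for one holiday. The function names, the 5-day value, and the seen-IDs file are assumptions.

```bash
# Assumption: 4 days to span a weekend, plus 1 day of margin for a holiday.
OVERLAP_DAYS=5

# Hypothetical helper; requires GNU date.
# Given the previous window's end, prints the next created_at.gte value.
next_window_start() {
  prev_end=$(date -u -d "$1" +%s) || return 1
  date -u -d "@$((prev_end - OVERLAP_DAYS * 86400))" +%Y-%m-%dT%H:%M:%SZ
}

# Hypothetical helper: reads activity IDs on stdin, prints only IDs missing
# from the file in $1, and appends each new ID to that file.
new_ids() {
  touch "$1"
  while IFS= read -r id; do
    if ! grep -Fqx -- "$id" "$1"; then
      printf '%s\n' "$id" | tee -a "$1"
    fi
  done
}

next_window_start 2026-06-08T09:00:00Z   # 2026-06-03T09:00:00Z
```

Overlapping windows return some events more than once, so the deduplication step keeps alerts and exports from repeating them.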

### Automated processing does not generate access events

`anthropic_access` events record human access only. Anthropic’s automated safety systems and classifiers continue to process your content as part of normal operation, and that processing does not generate `anthropic_access` events. The one event automated processing can initiate is a `cmek_preserve` preservation record (see [CMEK content preservation](https://platform.claude.com/docs/en/manage-claude/access-transparency#cmek-content-preservation)). Allowing for the delivery delay of up to 2 business days, an empty feed means no human at Anthropic has viewed your covered content; it does not mean automated systems did not process that content.

### Access Transparency does not change what Anthropic can access

Access Transparency records access; it does not grant or restrict it. The purposes for which Anthropic personnel may access your content are governed by your agreement with Anthropic and the [Usage Policies](https://www.anthropic.com/legal/aup), and are the same regardless of whether Access Transparency is enabled.

### CMEK key-use logs are not a per-read record

For organizations that also enable CMEK, your cloud KMS audit log (CloudTrail, Cloud Audit Logs, or Azure Monitor) records Anthropic’s use of your key. Because keys are cached for short periods during operation, an individual human read does not necessarily produce a distinct KMS decryption entry. Use the Access Transparency feed as the per-access record; your KMS log independently confirms key usage patterns.

## Frequently asked questions

<AccordionGroup>
  <Accordion title="How do I know if my organization has Access Transparency enabled?">
    Contact your Anthropic account representative.
  </Accordion>

  <Accordion title="Will I see an event each time a safety classifier runs on my traffic?">
    No. Automated processing does not generate `anthropic_access` events; you will see an `anthropic_access` event only if a human reviewer subsequently views the content. Separately, a `cmek_preserve` event is written when content is preserved, whether the preservation was initiated by a human reviewer or an automated safety pipeline.
  </Accordion>

  <Accordion title="Can a platform that serves Claude to its own end users enable Access Transparency?">
    Access Transparency is not available on request for platform deployments. [Attaching a customer-managed key](https://platform.claude.com/docs/en/manage-claude/access-transparency#access-transparency-with-customer-managed-keys) can turn it on. If you offer Enterprise Frontier Safeguards to your customers, see [When and where Access Transparency turns on](https://platform.claude.com/docs/en/manage-claude/enterprise-frontier-safeguards/platforms-workspace-rules#when-it-turns-on) instead. Contact your Anthropic account representative to discuss your use case.
  </Accordion>

  <Accordion title="Will I see events for access that occurred before my organization enrolled, or for its older data?">
    Access Transparency is not guaranteed to be retroactive. It covers human access to content written to the Claude API on or after your enrollment date. You might see events for access to content that was written before enrollment.
  </Accordion>

  <Accordion title="How soon after an access will I see the event?">
    Within 2 business days of the access. Configure any SIEM alerting or scheduled exports with a matching lookback window rather than assuming real-time arrival.
  </Accordion>

  <Accordion title="How do I know which request an anthropic_access event refers to?">
    Use the `resource_details.id` field. It contains the same message ID (`msg_...`) that the [Messages API](https://platform.claude.com/docs/en/api/messages/create) returns in the `id` field of every response body. To make this useful, log `id` in your own systems alongside your internal metadata, such as the application, end user, or conversation that produced the request. When an event arrives, join its `resource_details.id` against your logs to identify exactly which request was viewed.
  </Accordion>

  <Accordion title="How does Access Transparency relate to CMEK?">
    Access Transparency does not require CMEK. Attaching a key can turn it on. See [Access Transparency with customer-managed keys](https://platform.claude.com/docs/en/manage-claude/access-transparency#access-transparency-with-customer-managed-keys). With CMEK, safety preservation outside your key emits a separate `cmek_preserve` event on the same feed. See [CMEK content preservation](https://platform.claude.com/docs/en/manage-claude/access-transparency#cmek-content-preservation) and [Limited preservation outside your key](https://platform.claude.com/docs/en/manage-claude/cmek-data-retention#limited-preservation-outside-your-key).
  </Accordion>

  <Accordion title="How can I tell that my Access Transparency record has not been altered?">
    Verify your organization’s transparency log (beta): an append-only, signed record of your Access Transparency events, with inclusion and consistency proofs you check on your own infrastructure. See [Verify Access Transparency events with the transparency log](https://platform.claude.com/docs/en/manage-claude/access-transparency-log).
  </Accordion>

  <Accordion title="How do I request Access Transparency?">
    Contact your Anthropic account representative.
  </Accordion>
</AccordionGroup>
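
The message ID join described in the question about identifying requests can be sketched with `awk`. This minimal example assumes your request log is a tab-separated file of message ID, application, and end user, and that events arrive as tab-separated activity ID and `resource_details.id` pairs. The log layout, the function name, and the `support-bot` and `user-42` values are hypothetical.

```bash
# Hypothetical helper: joins events (stdin) against a request log ($1).
# Assumed log columns: message ID, application, end user.
# Assumed event columns: activity ID, resource_details.id.
match_events() {
  awk -F '\t' -v OFS='\t' '
    phase == "log" { meta[$1] = $2 OFS $3; next }
    { print $1, $2, (($2 in meta) ? meta[$2] : "no match") }
  ' phase=log "$1" phase=events -
}

# Demo with hypothetical log data.
log=$(mktemp)
printf 'msg_1234ABCD\tsupport-bot\tuser-42\n' > "$log"
printf 'activity_013b013744txqZtFHLUaRqLr\tmsg_1234ABCD\n' | match_events "$log"
rm -f "$log"
```

Unmatched events are printed rather than dropped, so gaps in your own logging and events with a `null` resource ID stay visible.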

## Related resources

* [Verify Access Transparency events with the transparency log (beta)](https://platform.claude.com/docs/en/manage-claude/access-transparency-log)
* [Compliance API overview](https://platform.claude.com/docs/en/manage-claude/compliance-api)
* [Activity Feed](https://platform.claude.com/docs/en/manage-claude/compliance-activity-feed)
* [API and data retention](https://platform.claude.com/docs/en/manage-claude/api-and-data-retention)
* [Customer-managed encryption keys (CMEK)](https://platform.claude.com/docs/en/manage-claude/cmek)
* [Enterprise Frontier Safeguards](https://platform.claude.com/docs/en/manage-claude/enterprise-frontier-safeguards/overview)
* [Claude Code data usage](https://code.claude.com/docs/en/data-usage)
* [Trust Center](https://trust.anthropic.com/resources)