---
title: Verify Access Transparency events with the transparency log
url: https://platform.claude.com/docs/en/manage-claude/access-transparency-log
description: Use signed checkpoints and Merkle proofs from the Compliance API to verify that no Access Transparency event was removed or altered after it was committed to the log.
featureMetadata:
  status: beta
---

Learn how to cryptographically verify that no [Access Transparency](https://platform.claude.com/docs/en/manage-claude/access-transparency) event was removed or altered after it was committed to your organization’s transparency log.

<Note>
  The transparency log is in beta, and its endpoints and response shapes can change during the beta. It is part of Access Transparency, which is available to eligible customers (see [Access Transparency](https://platform.claude.com/docs/en/manage-claude/access-transparency)). Once Access Transparency is enabled, Anthropic maintains a log for your organization. You read it through the Compliance API with the same key and scope you use for the [Activity Feed](https://platform.claude.com/docs/en/manage-claude/compliance-activity-feed).

  Your log is created when the first Access Transparency event is recorded for your organization after enablement. Until then, every transparency log endpoint returns `404`.

  If you already run `axt-verify` on a schedule, see [Upgrade for a new leaf version](https://platform.claude.com/docs/en/manage-claude/access-transparency-log#upgrade-for-a-new-leaf-version).

  The transparency log is provided for your information. It is not designed or certified to satisfy any security, privacy, or regulatory requirement. You are responsible for determining whether it fits your own obligations.
</Note>

## How the transparency log works

A transparency log is a technique for making a record tamper-evident. Entries are only ever appended. Each time the log grows, its operator signs a short statement, called a checkpoint, that commits to every entry so far through a Merkle tree hash. Anyone who keeps a checkpoint can later demand proof that the current log still contains everything that checkpoint covered, unchanged and in the same order. Removing or rewriting an entry therefore cannot go unnoticed by a verifier who kept a checkpoint that covered that entry. Certificate Transparency and the Go module checksum database are built on the same technique. [C2SP tlog-tiles](https://c2sp.org/tlog-tiles) is an open specification for serving such a log as signed checkpoints plus static, cacheable tiles of hashes and entries, so that clients can fetch the hashes and compute every proof themselves.

When Access Transparency is enabled, Anthropic maintains a transparency log for your organization. It is an append-only, cryptographically signed record of Access Transparency events (`anthropic_access` and `cmek_preserve`). Each such event recorded for your organization after the log was created is appended to it. The log follows the C2SP tlog-tiles format, so tooling built for that standard can parse its checkpoints, tiles, and proofs.

* **One log for each organization.** Each organization’s log has a fixed origin string: `axt.anthropic.com/<your organization UUID>`. The origin never changes for the life of the organization.
* **Every new event becomes a leaf.** When an Access Transparency event becomes eligible to appear on your Activity Feed, it is first appended to your log as a leaf, and only then served on the feed. A leaf is a deterministic serialization of the event’s documented fields. The event on your feed carries `transparency_log_leaf_index`, its zero-based position in your log.
* **Checkpoints commit to the whole history.** The log is a Merkle tree. Whenever it grows, Anthropic publishes a signed checkpoint. A checkpoint is a short text document that states the log’s origin, its current size, and the root hash that commits to every leaf. Each checkpoint carries a signature from one or more of the log’s signing keys.
* **Two proofs follow.** An inclusion proof shows that a specific event is present at its position under a checkpoint. A consistency proof shows that a later checkpoint is an append-only extension of an earlier one you saved, so nothing between them was removed or changed.
* **Verification keys are served in-band.** The [verifier keys endpoint](https://platform.claude.com/docs/en/manage-claude/access-transparency-log#read-the-verifier-keys) returns the public keys that sign checkpoints. In a planned key rotation, the new key is added to that list before it starts signing, and earlier keys stay listed. Checkpoints you already hold therefore keep verifying.
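The following minimal sketch shows how a single root hash commits to every leaf. It assumes the Merkle tree hashing defined in RFC 9162, which tlog-tiles builds on. The function names and sample entries are hypothetical.

```python
import hashlib


def leaf_hash(entry: bytes) -> bytes:
    # Assumption: RFC 9162 hashing, with a 0x00 prefix for leaves.
    return hashlib.sha256(b"\x00" + entry).digest()


def node_hash(left: bytes, right: bytes) -> bytes:
    # Interior nodes use a 0x01 prefix, so a node cannot pass for a leaf.
    return hashlib.sha256(b"\x01" + left + right).digest()


def root_hash(entries: list[bytes]) -> bytes:
    if not entries:
        return hashlib.sha256(b"").digest()
    if len(entries) == 1:
        return leaf_hash(entries[0])
    # Split at the largest power of two smaller than the number of entries.
    split = 1 << ((len(entries) - 1).bit_length() - 1)
    return node_hash(root_hash(entries[:split]), root_hash(entries[split:]))


# Hypothetical entries standing in for real leaf bytes.
original = [b"event-0", b"event-1", b"event-2"]
rewritten = [b"event-0", b"event-X", b"event-2"]
print(root_hash(original) == root_hash(rewritten))  # False
```

Changing, removing, or reordering any entry changes the root, which is why a saved checkpoint is enough to detect tampering.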

### What the transparency log proves

* The leaf fields of an event you hold (listed in [How an event becomes a leaf](https://platform.claude.com/docs/en/manage-claude/access-transparency-log#how-an-event-becomes-a-leaf)) are, byte for byte, what Anthropic committed to the log.
* The log for your organization only ever grows. Verification against a checkpoint you hold fails if an event committed to the log is later deleted or rewritten there. It also fails if you are served a different history from the one you were served before.
* New entries can only be appended. An event cannot be inserted into history you have already verified.

### What it does not prove or change

* It does not prove that every access was recorded, or that a recorded event accurately describes the access. It proves only that what Anthropic committed to the log has not changed since.
* It does not change [what Access Transparency covers](https://platform.claude.com/docs/en/manage-claude/access-transparency#what-access-transparency-covers) or when events arrive.
* Served fields that no [leaf version](https://platform.claude.com/docs/en/manage-claude/access-transparency-log#how-an-event-becomes-a-leaf) includes, such as `workspace_uuid`, are not covered by the proof. A field added to events later is covered only once a leaf version includes it.
* An inclusion proof speaks for an event you were served. It does not by itself prove that the feed listed every leaf the log holds. The log’s [entry bundles](https://platform.claude.com/docs/en/manage-claude/access-transparency-log#read-an-entry-bundle) contain every leaf, so you can read the complete set of committed events directly when you need it.
* The presence of `transparency_log_leaf_index` on an event is a pointer, not a proof. Always verify inclusion before treating an event as committed to the log.
* The protection against a rewritten history comes from the checkpoints you keep. A checkpoint’s signature by a key listed in [Published key fingerprints](https://platform.claude.com/docs/en/manage-claude/access-transparency-log#published-key-fingerprints) proves that it came from Anthropic’s log. A consistency proof from the checkpoint you saved last time proves that the history you already observed only grew.

## Before you start

You need:

* A Compliance Access Key with the `read:compliance_activities` scope, the same key and scope you use for the [Activity Feed](https://platform.claude.com/docs/en/manage-claude/compliance-activity-feed). A parent-organization key can read each enrolled child organization’s log by naming the child organization on every request.
* Your organization’s UUID. Find it on the [Organization](https://platform.claude.com/settings/organization) page (`platform.claude.com/settings/organization`) in the Claude Console. It is the same value the Activity Feed serves as `organization_uuid`, but take it from the Console: this value is what makes a checkpoint yours, so it must not come from the API you are verifying. Derive your log’s origin from it yourself as `axt.anthropic.com/<organization UUID>`. Do not read the origin from an API response.
* Somewhere durable to keep the last checkpoint you verified. That saved checkpoint is what turns “the log is consistent today” into “the log has been consistent since you started watching.”
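As one possible setup, the following sketch derives the origin locally and stores the last verified checkpoint on disk. The helper names are hypothetical, a local file is only one storage option, and the lowercase hyphenated UUID form is assumed from the examples on this page.

```python
import os
import tempfile
import uuid
from pathlib import Path
from typing import Optional


def expected_origin(org_uuid: str) -> str:
    # Assumption: the origin uses the lowercase, hyphenated UUID form.
    return f"axt.anthropic.com/{uuid.UUID(org_uuid)}"


def save_checkpoint(path: Path, checkpoint: bytes) -> None:
    # Write a temporary file in the same directory, then rename it over the
    # old file, so an interrupted write does not leave a partial checkpoint.
    fd, tmp = tempfile.mkstemp(dir=path.parent)
    with os.fdopen(fd, "wb") as f:
        f.write(checkpoint)
        f.flush()
        os.fsync(f.fileno())
    os.replace(tmp, path)


def load_checkpoint(path: Path) -> Optional[bytes]:
    # None means this is the first run and nothing has been saved yet.
    try:
        return path.read_bytes()
    except FileNotFoundError:
        return None
```

Call `save_checkpoint` only after a checkpoint has passed verification. Otherwise a bad checkpoint replaces the one that would have exposed it.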

## Timing

* **Events:** Access Transparency events appear on your Activity Feed within 2 business days of the access. An event enters the log only once it is eligible to be served, so the log never reveals an event early. Because the log is written before the feed serves the event, an entry can briefly appear in the log before its event appears on your feed. That gap is not a discrepancy.
* **Checkpoints:** A new checkpoint is published whenever your log grows.
* **Inclusion proofs:** A proof for a newly served event is available once a checkpoint covering the event’s position is published, normally very shortly after the event appears. If you request one sooner, you receive a `404`. Retry after a short delay.
* **Verification cadence:** Run your verification at least daily. Hourly is reasonable.
* **Disenrollment:** If your organization stops using Access Transparency, nothing is deleted. Your log stays readable through the same endpoints. If Access Transparency is enabled again later, the same log continues.

## Retention and deletion

* **Transparency log:** Anthropic does not delete entries from your log, and the log has no expiry. It is kept if your organization stops using Access Transparency and after your organization is deleted, because removing entries is the change the log exists to detect. [Entry bundles](https://platform.claude.com/docs/en/manage-claude/access-transparency-log#read-an-entry-bundle) hold the [leaf fields](https://platform.claude.com/docs/en/manage-claude/access-transparency-log#how-an-event-becomes-a-leaf) of each event, so those fields are kept for as long as the log is.
* **Activity Feed:** Access Transparency events on the Activity Feed follow the feed’s retention. Activities are retained for 6 years. See [Query the Activity Feed](https://platform.claude.com/docs/en/manage-claude/compliance-activity-feed).
* **No deletion by you:** The transparency log endpoints are read-only. There is no way to delete or amend an entry.

## Transparency log endpoints

Six read-only endpoints are served under `https://api.anthropic.com/v1/compliance/transparency_log/`:

| Endpoint | Returns |
| ----- | ----- |
| [`GET /checkpoint`](https://platform.claude.com/docs/en/manage-claude/access-transparency-log#read-the-latest-checkpoint) | The latest signed checkpoint |
| [`GET /keys`](https://platform.claude.com/docs/en/manage-claude/access-transparency-log#read-the-verifier-keys) | The verifier key set |
| [`GET /inclusion`](https://platform.claude.com/docs/en/manage-claude/access-transparency-log#fetch-an-inclusion-proof) | An inclusion proof for one event |
| [`GET /consistency`](https://platform.claude.com/docs/en/manage-claude/access-transparency-log#fetch-a-consistency-proof) | A consistency proof from a checkpoint you hold to the latest one |
| [`GET /tile/{level}/{index}`](https://platform.claude.com/docs/en/manage-claude/access-transparency-log#read-a-hash-tile) | A Merkle hash tile |
| [`GET /tile/entries/{index}`](https://platform.claude.com/docs/en/manage-claude/access-transparency-log#read-an-entry-bundle) | An entry bundle of leaf bytes |

Checkpoints, tiles, and entry bundles follow the C2SP tlog-tiles wire format exactly. The two proof endpoints are conveniences: every proof is also computable from tiles, so you never have to trust a proof endpoint’s output. You verify the hashes it returns against a signed checkpoint.

### Authentication and scoping

Send your Compliance Access Key in the `x-api-key` header, and include the `anthropic-version` header, as for every Compliance API request (see [Versioning](https://platform.claude.com/docs/en/manage-claude/compliance-api#versioning)). The Compliance API must be enabled for your organization.

There is no separate transparency log permission. Any key that can read your organization’s Activity Feed, whether it belongs to your organization or to its parent, can read your whole log, including the event fields in its entry bundles.

Every request reads exactly one organization’s log:

* An organization-level key reads its own organization’s log. The `organization_id` query parameter is optional. If present, it must name the key’s own organization.
* A parent-organization-level key must pass `organization_id`, naming one child organization.
* `organization_id` accepts the `org_...` tagged ID or the organization UUID.

With a valid key, a `404` can mean that there is no log this key can read. An organization outside the key’s scope, a nonexistent organization, and an organization whose log has not been created yet are deliberately indistinguishable. This does not apply to an organization that has since stopped using Access Transparency: its log continues to be served.
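The headers and scoping rules can be collected in one request builder. This is a minimal sketch: `build_request` is a hypothetical helper, and the version value is the one used in the `curl` examples on this page.

```python
import urllib.parse
import urllib.request
from typing import Optional

BASE_URL = "https://api.anthropic.com/v1/compliance/transparency_log"


def build_request(
    path: str,
    api_key: str,
    organization_id: Optional[str] = None,
    **params: int,
) -> urllib.request.Request:
    """Hypothetical helper that builds, but does not send, a GET request."""
    query: dict[str, object] = dict(params)
    # Required with a parent-organization key, optional otherwise.
    if organization_id is not None:
        query["organization_id"] = organization_id
    url = f"{BASE_URL}/{path}"
    if query:
        url += "?" + urllib.parse.urlencode(query)
    headers = {"x-api-key": api_key, "anthropic-version": "2026-10-21"}
    return urllib.request.Request(url, headers=headers)


# A parent-organization key reading one child organization's log.
request = build_request(
    "inclusion",
    api_key="placeholder-key",
    organization_id="25f6429a-3293-49bf-afed-cb312911554b",
    leaf_index=41,
)
print(request.full_url)
```

Pass the result to `urllib.request.urlopen` to send it.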

### Errors

Errors use the standard Compliance API JSON error envelope on every endpoint, including the text and binary ones. See [Handle Compliance API errors](https://platform.claude.com/docs/en/manage-claude/compliance-errors) for the envelope and the shared error types.

| Status | Meaning on this surface |
| ----- | ----- |
| `400` | One of these is true:<br />- The `anthropic-version` value is empty or is not an available version.<br />- `organization_id` is malformed, or is omitted with a parent-organization key.<br />- A query parameter is unknown, or one of the endpoint’s own parameters is not valid.<br />- The Compliance API is not enabled.<br />- The Compliance API is enabled for your organization but not for its parent, and the key covers the whole parent organization. See [Key not restricted to the organization](https://platform.claude.com/docs/en/manage-claude/compliance-errors#key-not-restricted-to-the-organization). |
| `401` | The key is invalid, deactivated, or expired. See [401 Unauthorized](https://platform.claude.com/docs/en/manage-claude/compliance-errors#401-unauthorized). |
| `403` | The key lacks the required scope. See [Insufficient scope: Activity Feed](https://platform.claude.com/docs/en/manage-claude/compliance-errors#insufficient-scope-activity-feed). |
| `404` | No key was sent, or the key is not a Compliance Access Key or Console Admin API key. See [Request not authenticated](https://platform.claude.com/docs/en/manage-claude/compliance-errors#request-not-authenticated). A valid key gets this error if it has no log to read or the requested position is not available. |
| `429` | Rate limited. These endpoints share the Compliance API’s rate limit for each parent organization. Honor `retry-after`. See [429 Too Many Requests](https://platform.claude.com/docs/en/manage-claude/compliance-errors#429-too-many-requests). |
| `503` | The log is temporarily unavailable. Retry with backoff. |
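One way to turn this table into a retry policy is sketched here. The function name, the backoff base, and the 60-second cap are assumptions, as is reading `retry-after` as a number of seconds.

```python
from typing import Optional


def retry_delay(
    status: int,
    attempt: int,
    retry_after: Optional[str] = None,
    awaiting_checkpoint: bool = False,
) -> Optional[float]:
    """Return seconds to wait before retrying, or None to stop."""
    # Assumption: exponential backoff, capped at 60 seconds.
    backoff = min(2.0**attempt, 60.0)
    if status == 429:
        # Assumption: retry-after carries a number of seconds.
        return float(retry_after) if retry_after is not None else backoff
    if status == 503:
        return backoff
    if status == 404 and awaiting_checkpoint:
        # An inclusion proof for an index read off a served event.
        return backoff
    # 400, 401, 403, and other 404s are not retried automatically.
    return None


print(retry_delay(429, attempt=0, retry_after="7"))  # 7.0
print(retry_delay(503, attempt=3))  # 8.0
print(retry_delay(403, attempt=0))  # None
```

The caller should also bound the number of attempts, so that a proof that never becomes available is reported instead of retried forever.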

### Caching

Responses are cacheable only by the requesting client. `Cache-Control` always includes `private`, and responses carry `Vary: x-api-key`. Do not put a shared cache in front of these endpoints. Full tiles and full entry bundles never change and are served with `Cache-Control: private, max-age=604800, immutable`. Everything else, including checkpoints, proofs, keys, partial tiles, and errors, is served with `Cache-Control: private, no-store`.

### Read the latest checkpoint

`GET /v1/compliance/transparency_log/checkpoint`

```bash
curl --fail-with-body -sS \
  "https://api.anthropic.com/v1/compliance/transparency_log/checkpoint" \
  -H "x-api-key: $ANTHROPIC_COMPLIANCE_ACCESS_KEY" \
  -H "anthropic-version: 2026-10-21"
```

The response is `text/plain`: a C2SP [signed note](https://c2sp.org/signed-note). The body lines are the origin, the tree size in decimal, and the base64 root hash. After a blank line, there is one signature line for each key that signed the checkpoint. A signature line starts with an em dash (U+2014), names the origin, and ends with a base64 value. The values in this example are illustrative, and it shows only one signature line:

```text wrap
axt.anthropic.com/25f6429a-3293-49bf-afed-cb312911554b
1207
C6C4HzGRqDNlbu54LWCvpDX0NcB5DRTmLcjM4u5vWUI=

— axt.anthropic.com/25f6429a-3293-49bf-afed-cb312911554b q83vATBFAiEAvL8m…(base64)…
```

* Decode the base64 value of a signature line. The first 4 bytes are the signing key’s `key_hash`, which tells you which entry in the [verifier key set](https://platform.claude.com/docs/en/manage-claude/access-transparency-log#read-the-verifier-keys) to verify with. The remaining bytes are the signature.

* The signature covers the note body: every byte before the blank line, including the body’s trailing newline. Its form depends on the key’s `algorithm`:

  * `ecdsa_p256_sha256`: an ASN.1 DER ECDSA P-256 signature over the SHA-256 of the note body
  * `ml_dsa_65`: an ML-DSA-65 signature ([FIPS 204](https://csrc.nist.gov/pubs/fips/204/final)) over the note body with an empty context string

* A checkpoint can carry additional lines after the root hash. Ignore lines you do not understand. They are covered by the signature.

* Ignore a signature line whose name is not your origin or whose key hash you do not hold.

* Never cache a checkpoint. A stale one hides the log’s current size, so newly served events look uncovered.
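The parsing rules above can be sketched as follows. The type and function names are hypothetical. The sketch extracts the signed bytes and the relevant signatures but does not verify them; that step needs a cryptography library.

```python
import base64
from dataclasses import dataclass


@dataclass
class Checkpoint:
    body: bytes  # the exact bytes each signature covers
    size: int
    root: bytes
    signatures: list[tuple[str, bytes]]  # (key_hash, signature)


def parse_checkpoint(note: str, origin: str, held_hashes: set[str]) -> Checkpoint:
    """Hypothetical parser. `origin` is the string you derived yourself."""
    text, separator, signature_block = note.rpartition("\n\n")
    lines = text.split("\n")
    if not separator or len(lines) < 3:
        raise ValueError("malformed checkpoint")
    if lines[0] != origin:
        raise ValueError("checkpoint is for a different origin")
    root = base64.b64decode(lines[2], validate=True)
    if len(root) != 32:
        raise ValueError("root hash is not 32 bytes")

    signatures = []
    for line in filter(None, signature_block.split("\n")):
        parts = line.split(" ")
        if len(parts) != 3 or parts[0] != "\u2014":
            raise ValueError("malformed signature line")
        if parts[1] != origin:
            continue  # signed under another name
        raw = base64.b64decode(parts[2], validate=True)
        key_hash = raw[:4].hex()
        if key_hash in held_hashes:
            signatures.append((key_hash, raw[4:]))

    # Lines after the root hash are not interpreted but stay in the body,
    # which also keeps its trailing newline.
    body = (text + "\n").encode("utf-8")
    return Checkpoint(body, int(lines[1]), root, signatures)
```

Do not trust `size` or `root` until the required signatures verify over `body`.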

### Read the verifier keys

`GET /v1/compliance/transparency_log/keys`

```bash
curl --fail-with-body -sS \
  "https://api.anthropic.com/v1/compliance/transparency_log/keys" \
  -H "x-api-key: $ANTHROPIC_COMPLIANCE_ACCESS_KEY" \
  -H "anthropic-version: 2026-10-21"
```

```json
{
  "type": "transparency_log_keys",
  "origin": "axt.anthropic.com/25f6429a-3293-49bf-afed-cb312911554b",
  "log_keys": [
    {
      "verifier_key": "axt.anthropic.com/25f6429a-3293-49bf-afed-cb312911554b+<key_hash>+<base64 key>",
      "key_hash": "<8 lowercase hex digits>",
      "fingerprint": "<64 lowercase hex digits>",
      "algorithm": "ecdsa_p256_sha256",
      "public_key": "<base64 DER SubjectPublicKeyInfo>"
    }
  ]
}
```

| Field | Type | Description |
| ----- | ----- | ----- |
| `type` | string | Always `transparency_log_keys` |
| `origin` | string | The origin line every checkpoint of this log carries. Informational: compare checkpoints against the origin you derive yourself, not against this field |
| `log_keys` | array | The ECDSA keys, then the keys of other algorithms. For each algorithm, the key that signs new checkpoints comes first. The rest follow, newest first. Never empty |
| `log_keys[].verifier_key` | string | The key as a C2SP note-verifier string, `<origin>+<key_hash>+<base64 key>` |
| `log_keys[].key_hash` | string | Eight lowercase hex digits. The 4-byte selector that matches this key to a checkpoint’s signature line. It is the first 4 bytes of `fingerprint` and is not an identity |
| `log_keys[].fingerprint` | string | 64 lowercase hex digits: the SHA-256 of the DER `SubjectPublicKeyInfo` |
| `log_keys[].algorithm` | string | The key type, such as `ecdsa_p256_sha256` or `ml_dsa_65`. Skip a key whose algorithm you do not support |
| `log_keys[].public_key` | string | The public key as base64 DER `SubjectPublicKeyInfo` |

The base64 part of `verifier_key` decodes to a type identifier followed by the DER-encoded public key:

* `ecdsa_p256_sha256`: The type identifier is the byte `0x02`. Any tlog-tiles tooling that supports ECDSA note keys, such as the Go `github.com/transparency-dev/formats` module, accepts the string.
* `ml_dsa_65`: The type identifier is the byte `0xff` followed by the text `axt.anthropic.com/ml-dsa-65`.

The `key_hash` covers only the key bytes: it is the first 4 bytes of SHA-256 over the DER `SubjectPublicKeyInfo`, which is the rule the ECDSA note-verifier encoding uses. It is not the name-dependent key ID that the base signed-note format defines for Ed25519 keys, so it does not change with the origin. A valid signature by a key listed in [Published key fingerprints](https://platform.claude.com/docs/en/manage-claude/access-transparency-log#published-key-fingerprints) proves the checkpoint came from Anthropic’s transparency log service. The origin line inside the signed checkpoint is what binds it to your organization. That is why you compare that line against the origin you derive yourself.
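The relationships between these fields can be checked locally. This sketch assumes that the DER key inside `verifier_key` is the same byte string as `public_key`, and `check_key_entry` is a hypothetical name. Passing the check shows only that the entry is self-consistent, not that the key is legitimate.

```python
import base64
import hashlib
from typing import Optional

TYPE_IDS = {
    "ecdsa_p256_sha256": b"\x02",
    "ml_dsa_65": b"\xff" + b"axt.anthropic.com/ml-dsa-65",
}


def check_key_entry(entry: dict[str, str], origin: str) -> Optional[bytes]:
    """Return the DER public key, or None for an unsupported algorithm."""
    type_id = TYPE_IDS.get(entry["algorithm"])
    if type_id is None:
        return None  # skip before parsing verifier_key

    der = base64.b64decode(entry["public_key"], validate=True)
    fingerprint = hashlib.sha256(der).hexdigest()
    # The key hash is the first 4 bytes (8 hex digits) of the fingerprint.
    if entry["fingerprint"] != fingerprint or entry["key_hash"] != fingerprint[:8]:
        raise ValueError("fingerprint or key_hash does not match public_key")

    # Split at most twice, because base64 text can itself contain "+".
    name, key_hash, encoded = entry["verifier_key"].split("+", 2)
    if name != origin or key_hash != entry["key_hash"]:
        raise ValueError("verifier_key names another origin or key hash")
    # Assumption: the embedded key bytes equal public_key.
    if base64.b64decode(encoded, validate=True) != type_id + der:
        raise ValueError("verifier_key does not match public_key")
    return der
```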

Keys can change:

* A rotation is a cutover. From some checkpoint on, the new key signs new checkpoints in place of the key it replaces.
* Anthropic can also add a key beside the current one. `log_keys` lists that key after it starts signing.
* In a planned rotation, the new key appears in `log_keys` before it signs anything, and earlier keys stay listed. A checkpoint you saved before the rotation therefore keeps verifying.
* A verifier can fetch the key set on every run or hold it locally. A verifier that holds it locally re-reads this endpoint when it meets a signature whose `key_hash` it does not hold.

#### Published key fingerprints

Anthropic publishes the fingerprint of every checkpoint-signing key on this page, outside the API. This lets you check a key you hold locally against a source the serving path cannot alter. The key you hold might come from an earlier `GET /keys` response or from tooling that pins the key.

| Key hash | SHA-256 fingerprint | Algorithm | Signing since | Status |
| ----- | ----- | ----- | ----- | ----- |
| `1dff5fe4` | `1dff5fe420d49743fe444a04fc17f818eea856699dec2ebbc24df15602c74a58` | `ecdsa_p256_sha256` | 2026-08-17 | Current signing key |
| `acf4766b` | `acf4766bb0f726acbfadbd97c1234eaafdc2ff8442dbc7e56f4b8ac8528d336a` | `ml_dsa_65` | 2027-02-05 | Signs alongside `1dff5fe4` from 2027-02-05 |

Checkpoints the log serves from February 5, 2027, have two signatures: one from the ECDSA key and one from the ML-DSA-65 key. Earlier checkpoints have only the ECDSA signature. `log_keys` lists the ML-DSA-65 key once it starts signing. What to do depends on how you verify:

* **You run `axt-verify`:** You have nothing to do. It checks the signatures from the keys that your release has built in.
* **You maintain your own verifier:** It must accept a checkpoint with more than one signature line. It must also skip a key whose `algorithm` it does not support before it parses the `verifier_key`. Make any changes it needs before February 5, 2027. If your verifier supports ML-DSA-65, require that signature too from February 12, 2027. Before that date, accept a checkpoint without it.
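For a newly fetched checkpoint in a verifier you maintain, the signature policy might look like the following sketch. It is written for a verifier that supports ECDSA, and the date compared is the date of the fetch. The names are hypothetical.

```python
from datetime import date

ML_DSA_REQUIRED_FROM = date(2027, 2, 12)


def signatures_sufficient(
    verified_algorithms: set[str], fetch_date: date, supports_ml_dsa: bool
) -> bool:
    """`verified_algorithms` lists algorithms with a valid signature."""
    # This verifier supports ECDSA, so the ECDSA signature is required.
    required = {"ecdsa_p256_sha256"}
    if supports_ml_dsa and fetch_date >= ML_DSA_REQUIRED_FROM:
        required.add("ml_dsa_65")
    return required <= verified_algorithms


ecdsa_only = {"ecdsa_p256_sha256"}
print(signatures_sufficient(ecdsa_only, date(2027, 2, 8), True))  # True
print(signatures_sufficient(ecdsa_only, date(2027, 2, 12), True))  # False
```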

These rules apply to every key:

* **New keys:** Anthropic announces a planned new key in this table at least 30 days before the key signs its first checkpoint. In a planned rotation, `log_keys` also lists it during that time.
* **Retired keys:** They stay listed with their service dates.
* **Unlisted keys:** A key that does not appear in this table is not legitimate, whatever `GET /keys` returns.
* **Failed checks:** Treat a checkpoint that fails the signature check in [Verify your log](https://platform.claude.com/docs/en/manage-claude/access-transparency-log#verify-your-log) as a verification failure. Report it to your Anthropic account representative or [Anthropic support](https://support.claude.com).
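To enforce the rule for unlisted keys, a verifier can pin the published fingerprints and discard every other key. This is a minimal sketch: the pins are copied from the table above, and `trusted_keys` is a hypothetical helper.

```python
import base64
import hashlib

# Copied by hand from the published table, never from an API response.
PINNED = {
    "1dff5fe420d49743fe444a04fc17f818eea856699dec2ebbc24df15602c74a58": "ecdsa_p256_sha256",
    "acf4766bb0f726acbfadbd97c1234eaafdc2ff8442dbc7e56f4b8ac8528d336a": "ml_dsa_65",
}


def trusted_keys(
    log_keys: list[dict[str, str]],
    supported: set[str],
    pinned: dict[str, str] = PINNED,
) -> dict[str, list[bytes]]:
    """Hypothetical helper: map key_hash to the pinned DER keys it selects."""
    trusted: dict[str, list[bytes]] = {}
    for entry in log_keys:
        if entry["algorithm"] not in supported:
            continue
        der = base64.b64decode(entry["public_key"], validate=True)
        # Recompute the fingerprint instead of trusting the served field.
        fingerprint = hashlib.sha256(der).hexdigest()
        if pinned.get(fingerprint) == entry["algorithm"]:
            trusted.setdefault(fingerprint[:8], []).append(der)
    return trusted
```

The comparison uses the full fingerprint because the 4-byte `key_hash` is only a selector, not an identity.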

When a new key replaces the ECDSA key, Anthropic does all of this on the same date, the switch date:

* It starts signing with the new key.
* It publishes the `axt-verify` release that carries the new key. Each release has its keys built in and never reads a key from the API (see [Verify with axt-verify](https://platform.claude.com/docs/en/manage-claude/access-transparency-log#verify-with-axt-verify)).
* It reissues every organization’s latest checkpoint under the new key. This includes logs that have not grown.

Upgrade `axt-verify` on the switch date. A release that does not carry the key in use fails with exit status `1`. The failure clears after you run the matching release. If you maintain your own verifier, add the new fingerprint and its switch date to it in advance.

### Fetch an inclusion proof

`GET /v1/compliance/transparency_log/inclusion?leaf_index={index}`

| Parameter | Type | Description |
| ----- | ----- | ----- |
| `leaf_index` | integer, required | The event’s position in the log: the `transparency_log_leaf_index` the Activity Feed served on the event. Must be zero or greater |
| `organization_id` | string, optional | See [Authentication and scoping](https://platform.claude.com/docs/en/manage-claude/access-transparency-log#authentication-and-scoping) |

```bash
curl --fail-with-body -sS -G \
  "https://api.anthropic.com/v1/compliance/transparency_log/inclusion" \
  --data-urlencode "leaf_index=41" \
  -H "x-api-key: $ANTHROPIC_COMPLIANCE_ACCESS_KEY" \
  -H "anthropic-version: 2026-10-21"
```

```json
{
  "type": "transparency_log_inclusion_proof",
  "leaf_index": 41,
  "hashes": [
    "mUdyOWMp0zXIq0CDMvSYDUSBl9yAvnTZzdm51RwWpUM=",
    "yR6tDHkAhKvdQSLqQATVjXOo4GM3FDyiKF2XCKTtMUI=",
    "..."
  ],
  "checkpoint": "axt.anthropic.com/25f6429a-3293-49bf-afed-cb312911554b\n42\nCsRlS31ITFHrX9GR5XjyPw8n0MkfrB8Yh2UDHl3Lr3E=\n\n— axt.anthropic.com/25f6429a-3293-49bf-afed-cb312911554b q83vATBEAiB0…(base64)…\n"
}
```

| Field | Type | Description |
| ----- | ----- | ----- |
| `type` | string | Always `transparency_log_inclusion_proof` |
| `leaf_index` | integer | The event’s position in the log, echoed from the request |
| `hashes` | array of strings | The base64 sibling hashes of the audit path, ordered from the leaf up to the root |
| `checkpoint` | string | The latest signed checkpoint, the one the proof verifies against. It carries the tree size |

There is no lookup by activity ID. You always hold the index, because it arrives on the event, and you check the proof against the event bytes you fetched from the feed.

A `404` means the latest published checkpoint does not cover the supplied position:

* For an index you read off a served event, this is transient. A covering checkpoint is published shortly, so retry after a short delay.
* The same `404` answers any other uncovered position, such as an index the feed never served. For such a position there is no promise that a covering checkpoint is ever published. The response does not say which case you are in.

A `leaf_index` that is missing or is not a non-negative integer returns `400`.
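The following sketch checks an audit path with the inclusion-proof algorithm from RFC 9162, section 2.1.3.2. It assumes RFC 9162 leaf and node hashing, and the function name is hypothetical. `tree_size` and `root` must come from a checkpoint whose origin and signatures you have already verified.

```python
import base64
import hashlib


def verify_inclusion(
    entry: bytes, leaf_index: int, hashes: list[str], tree_size: int, root: bytes
) -> bool:
    """`entry` is the leaf you rebuilt; `hashes` is the response field."""
    if not 0 <= leaf_index < tree_size:
        return False
    fn, sn = leaf_index, tree_size - 1
    # Assumption: RFC 9162 prefixes, 0x00 for leaves and 0x01 for nodes.
    current = hashlib.sha256(b"\x00" + entry).digest()
    for encoded in hashes:
        if sn == 0:
            return False  # the path is longer than the tree is deep
        sibling = base64.b64decode(encoded, validate=True)
        if fn & 1 or fn == sn:
            # The sibling is on the left.
            current = hashlib.sha256(b"\x01" + sibling + current).digest()
            # Skip levels where this node is on the right edge with no sibling.
            while fn and not fn & 1:
                fn >>= 1
                sn >>= 1
        else:
            # The sibling is on the right.
            current = hashlib.sha256(b"\x01" + current + sibling).digest()
        fn >>= 1
        sn >>= 1
    return sn == 0 and current == root
```

Pass the index you read from the event, not the one echoed in the response.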

### Fetch a consistency proof

`GET /v1/compliance/transparency_log/consistency?from={size}`

| Parameter | Type | Description |
| ----- | ----- | ----- |
| `from` | integer, required | The tree size of the earlier checkpoint you hold. Must be at least 1 and at most the latest checkpoint’s tree size |
| `organization_id` | string, optional | See [Authentication and scoping](https://platform.claude.com/docs/en/manage-claude/access-transparency-log#authentication-and-scoping) |

```bash
curl --fail-with-body -sS -G \
  "https://api.anthropic.com/v1/compliance/transparency_log/consistency" \
  --data-urlencode "from=1180" \
  -H "x-api-key: $ANTHROPIC_COMPLIANCE_ACCESS_KEY" \
  -H "anthropic-version: 2026-10-21"
```

```json
{
  "type": "transparency_log_consistency_proof",
  "hashes": [
    "dGw0aPzu2N0pdc4C5ZAvNIbkXF7J6F9ZQLkPpV6v8Vg=",
    "9PSWm1T9RUmhjF6z6YQzB9CW6E2m2n3mK0aVgqf5Qm0=",
    "..."
  ],
  "checkpoint": "axt.anthropic.com/25f6429a-3293-49bf-afed-cb312911554b\n1207\nC6C4HzGRqDNlbu54LWCvpDX0NcB5DRTmLcjM4u5vWUI=\n\n— axt.anthropic.com/25f6429a-3293-49bf-afed-cb312911554b q83vATBFAiEAvL8m…(base64)…\n"
}
```

| Field | Type | Description |
| ----- | ----- | ----- |
| `type` | string | Always `transparency_log_consistency_proof` |
| `hashes` | array of strings | The base64 proof hashes, in RFC 9162 order |
| `checkpoint` | string | The latest signed checkpoint, the one the proof extends to. It carries the tree size |

* The proof always extends to the latest published checkpoint. This API never serves historical checkpoints: you keep the ones you are served.
* A `from` equal to the latest checkpoint’s tree size returns the empty proof.
* A held checkpoint of tree size 0 needs no consistency proof, because every log extends the empty log. Adopt the latest checkpoint directly in that case.
* A `from` less than 1, or greater than the latest checkpoint’s tree size, returns `400`.
* If the log can no longer prove that it extends a checkpoint it once signed for you, treat that as a verification failure, not a usage error.
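The following sketch applies the consistency-proof algorithm from RFC 9162, section 2.1.4.2, plus the empty-log and equal-size cases listed above. The function names are hypothetical. The old size and root come from the checkpoint you saved, and the new ones come from a freshly verified checkpoint.

```python
import base64
import hashlib


def node_hash(left: bytes, right: bytes) -> bytes:
    # Assumption: RFC 9162 node hashing, with a 0x01 prefix.
    return hashlib.sha256(b"\x01" + left + right).digest()


def verify_consistency(
    old_size: int, old_root: bytes, new_size: int, new_root: bytes, hashes: list[str]
) -> bool:
    if old_size == 0:
        return True  # every log extends the empty log
    if old_size > new_size:
        return False  # the log shrank
    if old_size == new_size:
        return not hashes and old_root == new_root
    if not hashes:
        return False

    path = [base64.b64decode(h, validate=True) for h in hashes]
    if old_size & (old_size - 1) == 0:
        # A power-of-two tree is a complete subtree; the proof omits its root.
        path.insert(0, old_root)
    fn, sn = old_size - 1, new_size - 1
    while fn & 1:
        fn >>= 1
        sn >>= 1

    # Rebuild the old root and the new root from the same path.
    old_hash = new_hash = path[0]
    for sibling in path[1:]:
        if sn == 0:
            return False
        if fn & 1 or fn == sn:
            old_hash = node_hash(sibling, old_hash)
            new_hash = node_hash(sibling, new_hash)
            while fn and not fn & 1:
                fn >>= 1
                sn >>= 1
        else:
            # This sibling covers only entries appended after old_size.
            new_hash = node_hash(new_hash, sibling)
        fn >>= 1
        sn >>= 1
    return sn == 0 and old_hash == old_root and new_hash == new_root
```

Replace your saved checkpoint with the new one only when this returns `True`.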

### Read a hash tile

`GET /v1/compliance/transparency_log/tile/{level}/{index}`

Returns `application/octet-stream`: concatenated 32-byte SHA-256 hashes, as tlog-tiles specifies. Tile addressing follows tlog-tiles exactly, including the `{level}` and `{index}` path grammar, the `x001/234` index form for large trees, and the partial-tile suffix `.p/{width}`. Hash tiles are the unit from which tlog-tiles clients compute proofs themselves.

* Full tiles are immutable and are served with `Cache-Control: private, max-age=604800, immutable`.
* Partial tiles are superseded as the tree grows and are served with `Cache-Control: private, no-store`. Once a tile fills, a request for its earlier partial form can return `404` even though the full tile exists. Falling back from the partial tile to the full tile is the client’s job, as tlog-tiles specifies, and standard clients already do it.
* A malformed `level`, `index`, or partial-tile width returns `400`. A tile position beyond the current tree size returns `404`.
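As an illustration of the path grammar, this sketch computes a tile path from a tree size. It assumes the tlog-tiles tile width of 256 hashes (8 tree levels per tile), and the function names are hypothetical.

```python
# Assumption: tlog-tiles geometry, 256 hashes and 8 tree levels per tile.
TILE_HEIGHT = 8
TILE_WIDTH = 1 << TILE_HEIGHT


def encode_index(index: int) -> str:
    # Three-digit groups; every group except the last is prefixed with "x".
    parts = [f"{index % 1000:03d}"]
    index //= 1000
    while index:
        parts.insert(0, f"x{index % 1000:03d}")
        index //= 1000
    return "/".join(parts)


def tile_path(level: int, index: int, tree_size: int) -> str:
    # Hashes at this tile level, minus those held by earlier tiles.
    available = (tree_size >> (TILE_HEIGHT * level)) - index * TILE_WIDTH
    if available <= 0:
        raise ValueError("tile is beyond the current tree size")
    path = f"tile/{level}/{encode_index(index)}"
    return path if available >= TILE_WIDTH else f"{path}.p/{available}"


print(encode_index(1234))  # x001/234
print(tile_path(0, 3, 1207))  # tile/0/003
print(tile_path(0, 4, 1207))  # tile/0/004.p/183
```

If the partial path returns `404`, drop the `.p/{width}` suffix and request the full tile.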

### Read an entry bundle

`GET /v1/compliance/transparency_log/tile/entries/{index}`

Returns `application/octet-stream`: consecutive leaf entries, each prefixed with its big-endian `uint16` length, as tlog-tiles specifies. Entry bundles contain event plaintext: the [canonical bytes](https://platform.claude.com/docs/en/manage-claude/access-transparency-log#how-an-event-becomes-a-leaf) of each Access Transparency event. That is why the whole surface requires the Activity Feed’s scope. Addressing, the partial form, caching, and errors are identical to hash tiles.
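A minimal sketch of reading a bundle follows. It assumes the tlog-tiles size of 256 entries per full bundle, and the function names and sample entry are hypothetical.

```python
import json
import struct

BUNDLE_WIDTH = 256  # Assumption: entries per full bundle in tlog-tiles.


def locate(leaf_index: int) -> tuple[int, int]:
    """Return (bundle index, position inside the bundle)."""
    return divmod(leaf_index, BUNDLE_WIDTH)


def parse_bundle(data: bytes) -> list[bytes]:
    entries, offset = [], 0
    while offset < len(data):
        if offset + 2 > len(data):
            raise ValueError("truncated length prefix")
        (length,) = struct.unpack_from(">H", data, offset)  # big-endian uint16
        offset += 2
        if offset + length > len(data):
            raise ValueError("truncated entry")
        entries.append(data[offset : offset + length])
        offset += length
    return entries


def decode_entry(entry: bytes) -> tuple[int, dict]:
    # One schema-version byte, then canonical JSON.
    return entry[0], json.loads(entry[1:])


sample = b'\x01{"id":"example"}'  # hypothetical, not a complete leaf
bundle = struct.pack(">H", len(sample)) + sample
print(decode_entry(parse_bundle(bundle)[0]))  # (1, {'id': 'example'})
```

Hash the raw entry bytes, not a re-serialization of the decoded JSON, when you check a bundle against a checkpoint.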

## The `transparency_log_leaf_index` field on Activity Feed events

`anthropic_access` and `cmek_preserve` events on `GET /v1/compliance/activities` carry `transparency_log_leaf_index`, an integer, whenever the event has a leaf. Other activity types never carry it.

* **The key is absent, not `null`, when the event has no leaf.** A robust verifier treats an absent key and a `null` value the same way.
* **An event is served without `transparency_log_leaf_index` in only two cases.** The first is while your organization is not enrolled in Access Transparency, that is, before enrollment or between a disenrollment and a re-enrollment. The second is when the event was recorded before your organization’s log was created. For an organization enrolled before the transparency log was introduced, that includes its earlier history. Once your log exists and while you are enrolled, every event is appended to the log before the feed serves it. If a fault prevents the feed from obtaining the index, the feed delays the event rather than serving it without one. The event is not lost: it is already in the log and appears on the feed, index included, once the fault is fixed. An event that is dated after your log was created and falls inside a period when you were enrolled is therefore expected to carry an index.
* **A present index is a pointer, not a proof.** Verify inclusion before treating the event as committed to the log. The anomaly worth escalating is a present index whose inclusion proof still cannot be fetched long after a covering checkpoint should have been published.
* The index is assigned when the event is appended to the log and is not one of the fields that make up the leaf.
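These cases can be sketched as a triage step. The function name and result labels are hypothetical, and `index_expected` is a value you work out from your own enrollment history and your log’s creation time.

```python
ACCESS_TRANSPARENCY_TYPES = {"anthropic_access", "cmek_preserve"}


def triage(event: dict, index_expected: bool) -> str:
    """Hypothetical helper: decide what to do with one feed event."""
    if event.get("type") not in ACCESS_TRANSPARENCY_TYPES:
        return "skip"  # other activity types never carry an index
    # .get() treats an absent key and a null value the same way.
    index = event.get("transparency_log_leaf_index")
    # Compare with None: 0 is a valid index, so a truthiness test is wrong.
    if index is not None:
        return "verify_inclusion"
    return "investigate" if index_expected else "no_leaf"


first = {"type": "anthropic_access", "transparency_log_leaf_index": 0}
print(triage(first, index_expected=True))  # verify_inclusion
```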

## How an event becomes a leaf

A leaf entry is one schema-version byte followed by canonical JSON of that version’s fields. The JSON follows [RFC 8785](https://www.rfc-editor.org/rfc/rfc8785) (JSON Canonicalization Scheme), and the fields are taken from the event exactly as the Activity Feed serves it.

A leaf version is a fixed set of fields, and each field is either required or optional.

Version `0x01` has 11 required fields and no optional field:

* `id`, `type`, `created_at`, `accessed_at`, `organization_id`, `organization_uuid`, `workspace_id`, `accessor_department`, and `reason_code`
* `actor`, with its nested `type` and `email_address`
* `resource_details`, with its nested `type`, `id`, and `parent`

Version `0x02` has the same 11 required fields and one optional field:

* `user_profile_id`, the ID of the [user profile](https://platform.claude.com/docs/en/api/beta/user_profiles) the accessed or preserved data was created under

Once your log starts writing a version, it writes every new leaf under that version until it starts writing the next one, even when the event has none of the version’s optional fields. [Upgrade for a new leaf version](https://platform.claude.com/docs/en/manage-claude/access-transparency-log#upgrade-for-a-new-leaf-version) says when your log can start writing a new version. A leaf never changes once it is written, so it keeps its version permanently. One log can therefore hold leaves of more than one version.

Neither the Activity Feed nor the proof endpoints say which version a leaf has. Only the leaf’s own bytes in an [entry bundle](https://platform.claude.com/docs/en/manage-claude/access-transparency-log#read-an-entry-bundle) do. You do not need to know the version, because the last of the following rules says which entries to rebuild for an event.

The rules:

* Served fields outside a version’s set, such as `workspace_uuid` and `transparency_log_leaf_index` itself, are ignored.

* A required field that the served event omits, or serves as `null`, enters the leaf as `null`. An empty string is distinct from `null`.

* An optional field enters the leaf only when the served event has it as a string, the empty string included, and it enters as that string. When the served event omits it or serves it as `null`, the leaf has no such key at all. An optional field is never `null` in a leaf. Reject a served event that has any other JSON value for an optional field.

* `actor` and `resource_details` are objects with exactly their documented keys when the served event carries them. `actor.email_address` and `resource_details.parent` are always `null`. When the served event omits one of these objects or serves it as `null`, the whole value is `null` in the leaf, not an object of `null` fields. Many access events carry no `resource_details`.

* String values, including both timestamps and `reason_code`, are taken byte for byte as served. If you re-derive a timestamp from another representation, reproduce the served rendering exactly:

  * RFC 3339 UTC with a `Z` suffix.
  * `created_at` has no fractional digits when its microseconds are zero, and exactly six otherwise.
  * `accessed_at` has zero, three, six, or nine fractional digits, the shortest that preserves its nanoseconds exactly.

* Canonical JSON means object keys sorted, no insignificant whitespace, and minimal string escaping. No numbers appear anywhere in the leaf.

* The leaf hash is RFC 6962’s `SHA-256(0x00 || entry)`. Interior nodes hash as `SHA-256(0x01 || left || right)`.

* A verifier that reads leaf entries, for example from an [entry bundle](https://platform.claude.com/docs/en/manage-claude/access-transparency-log#read-an-entry-bundle), rejects both an unknown version byte and a leaf whose `type` is not one of the two Access Transparency types. New fields, new event types, and rule changes ship under a new version byte. Existing leaves are never re-hashed.

* Rebuild a served event’s entry under every leaf version whose fields include all the optional fields that the served event has as strings, and under no other version. When the event has no optional field, that means every version. The event verifies if its inclusion proof matches the leaf hash of any one of those entries. If an optional field is removed from, added to, or changed in the event you are served, the event fails verification on any verifier that rebuilds a leaf version with that field, whichever leaf the log holds.
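
If you store timestamps in another form, the two rendering rules could look like this minimal sketch. It assumes you hold each timestamp as whole Unix seconds plus an integer sub-second part. That representation and the function names are hypothetical. Keeping the served strings unchanged avoids this step entirely.

```python
from datetime import datetime, timezone


def _whole_seconds(epoch_seconds: int) -> str:
    """Render the RFC 3339 date and time in UTC, without fraction or suffix."""
    moment = datetime.fromtimestamp(epoch_seconds, tz=timezone.utc)
    return moment.strftime("%Y-%m-%dT%H:%M:%S")


def render_created_at(epoch_seconds: int, micros: int) -> str:
    """Hypothetical helper: no fraction when micros is zero, six digits otherwise."""
    fraction = f".{micros:06d}" if micros else ""
    return f"{_whole_seconds(epoch_seconds)}{fraction}Z"


def render_accessed_at(epoch_seconds: int, nanos: int) -> str:
    """Hypothetical helper: the shortest of 0, 3, 6, or 9 digits that is exact."""
    digits = f"{nanos:09d}"
    while digits.endswith("000"):
        digits = digits[:-3]  # drop one all-zero group of three digits
    fraction = f".{digits}" if digits else ""
    return f"{_whole_seconds(epoch_seconds)}{fraction}Z"


print(render_created_at(0, 120000))      # 1970-01-01T00:00:00.120000Z
print(render_accessed_at(0, 120000000))  # 1970-01-01T00:00:00.120Z
```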

As an example of the leaf rules, this access event as the Activity Feed serves it:

```json
{
  "id": "activity_01GPXmAhizavrUuoXNn3tzeA",
  "type": "anthropic_access",
  "created_at": "2025-07-08T18:40:00Z",
  "accessed_at": "2025-07-08T18:39:58Z",
  "organization_id": "org_015gtSHLz269eTwgrH8NX5yk",
  "organization_uuid": "25f6429a-3293-49bf-afed-cb312911554b",
  "workspace_id": "wrkspc_01PaGUP2rbg1XDh7Z9W1CEpd",
  "workspace_uuid": "b6ce2143-1083-d4a7-247c-17530f55a076",
  "accessor_department": "Trust & Safety",
  "reason_code": "safety_review",
  "actor": { "type": "anthropic_actor", "email_address": null },
  "resource_details": { "type": "message", "id": "msg_01HXAMPLE12345678" },
  "transparency_log_leaf_index": 17
}
```

becomes this canonical JSON. It has exactly the 11 required keys, sorted, on one line. `workspace_uuid` and `transparency_log_leaf_index` drop out, and `resource_details.parent`, absent from the served event, enters as `null`:

```json
{"accessed_at":"2025-07-08T18:39:58Z","accessor_department":"Trust & Safety","actor":{"email_address":null,"type":"anthropic_actor"},"created_at":"2025-07-08T18:40:00Z","id":"activity_01GPXmAhizavrUuoXNn3tzeA","organization_id":"org_015gtSHLz269eTwgrH8NX5yk","organization_uuid":"25f6429a-3293-49bf-afed-cb312911554b","reason_code":"safety_review","resource_details":{"id":"msg_01HXAMPLE12345678","parent":null,"type":"message"},"type":"anthropic_access","workspace_id":"wrkspc_01PaGUP2rbg1XDh7Z9W1CEpd"}
```

This event has no optional field, so its version `0x02` and version `0x01` entries hold the same JSON and differ only in the first byte. The version `0x02` entry is the byte `0x02` followed by those UTF-8 bytes. Its leaf hash, `SHA-256(0x00 || entry)`, is `1iKC1LbEakcNTfp8OwW4LtItQu4+/K/pzaDDLVIA5XE=` in base64. The version `0x01` entry is the byte `0x01` followed by the same bytes, with leaf hash `6ro7vTcFq+sYDZiiGvZaFetUIoMSLig3DGDrCKK1HFU=`.

The same event served with an optional field, here `"user_profile_id": "uprof_01H7Z9W1CEpdPaGUP2rbg1XD"`, has 12 keys in its version `0x02` JSON. The optional key sorts with the others, between `type` and `workspace_id`:

```json
{"accessed_at":"2025-07-08T18:39:58Z","accessor_department":"Trust & Safety","actor":{"email_address":null,"type":"anthropic_actor"},"created_at":"2025-07-08T18:40:00Z","id":"activity_01GPXmAhizavrUuoXNn3tzeA","organization_id":"org_015gtSHLz269eTwgrH8NX5yk","organization_uuid":"25f6429a-3293-49bf-afed-cb312911554b","reason_code":"safety_review","resource_details":{"id":"msg_01HXAMPLE12345678","parent":null,"type":"message"},"type":"anthropic_access","user_profile_id":"uprof_01H7Z9W1CEpdPaGUP2rbg1XD","workspace_id":"wrkspc_01PaGUP2rbg1XDh7Z9W1CEpd"}
```

Its version `0x02` entry, the only one to rebuild, is the byte `0x02` followed by those UTF-8 bytes, with leaf hash `onAlpkDfdXmHPvbffiTpHAgBacf/mJCzTfNDibDrYp4=`. Use these three hashes as test vectors for your own canonicalization code.
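
The rules in this section can be sketched as follows, so you have something to run against the test vectors. It is a minimal sketch with hypothetical names, not the `axt-verify` implementation. It assumes that `json.dumps` with sorted keys and `ensure_ascii=False` can stand in for a full RFC 8785 library here, because every key is ASCII and no numbers appear in a leaf.

```python
import base64
import hashlib
import json

REQUIRED = ("id", "type", "created_at", "accessed_at", "organization_id",
            "organization_uuid", "workspace_id", "accessor_department", "reason_code")
NESTED = {"actor": ("type", "email_address"),
          "resource_details": ("type", "id", "parent")}
OPTIONAL = {0x01: (), 0x02: ("user_profile_id",)}


def string_or_null(value):
    """Pass through a string or None; reject any other JSON value."""
    if value is not None and not isinstance(value, str):
        raise ValueError(f"expected a string or null, got {value!r}")
    return value


def candidate_versions(event):
    """Versions whose fields include every optional field served as a string."""
    names = {name for fields in OPTIONAL.values() for name in fields}
    present = {n for n in names if string_or_null(event.get(n)) is not None}
    return [v for v, fields in sorted(OPTIONAL.items()) if present <= set(fields)]


def leaf_entry(event, version):
    """Build the version byte followed by canonical JSON (hypothetical helper)."""
    leaf = {name: string_or_null(event.get(name)) for name in REQUIRED}
    for name, keys in NESTED.items():
        obj = event.get(name)
        if obj is not None and not isinstance(obj, dict):
            raise ValueError(f"{name} must be an object or null")
        # An omitted or null object is null as a whole; missing keys become null.
        leaf[name] = None if obj is None else {k: string_or_null(obj.get(k)) for k in keys}
    for name in OPTIONAL[version]:
        if string_or_null(event.get(name)) is not None:
            leaf[name] = event[name]  # the empty string is kept; null is not
    # Assumption: sufficient for RFC 8785 here (ASCII keys, no numbers).
    text = json.dumps(leaf, sort_keys=True, separators=(",", ":"), ensure_ascii=False)
    return bytes([version]) + text.encode("utf-8")


def leaf_hash(entry):
    """RFC 6962 leaf hash: SHA-256(0x00 || entry)."""
    return hashlib.sha256(b"\x00" + entry).digest()


event = {
    "id": "activity_01GPXmAhizavrUuoXNn3tzeA",
    "type": "anthropic_access",
    "created_at": "2025-07-08T18:40:00Z",
    "accessed_at": "2025-07-08T18:39:58Z",
    "organization_id": "org_015gtSHLz269eTwgrH8NX5yk",
    "organization_uuid": "25f6429a-3293-49bf-afed-cb312911554b",
    "workspace_id": "wrkspc_01PaGUP2rbg1XDh7Z9W1CEpd",
    "workspace_uuid": "b6ce2143-1083-d4a7-247c-17530f55a076",
    "accessor_department": "Trust & Safety",
    "reason_code": "safety_review",
    "actor": {"type": "anthropic_actor", "email_address": None},
    "resource_details": {"type": "message", "id": "msg_01HXAMPLE12345678"},
    "transparency_log_leaf_index": 17,
}
for version in candidate_versions(event):
    digest = leaf_hash(leaf_entry(event, version))
    print(version, base64.b64encode(digest).decode("ascii"))
```

Compare the printed hashes with the version `0x01` and `0x02` test vectors. The sketch starts from an already parsed event, so it cannot detect a field name that appeared twice in the served JSON.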

## Verify your log

Verification runs on your own infrastructure. Everything the API returns is untrusted until it verifies against two things you hold yourself. The first is the origin you derive from your organization UUID. The second is the checkpoint you saved on your last run. A complete verification run does the following, in order:

1. Fetch the [verifier key set](https://platform.claude.com/docs/en/manage-claude/access-transparency-log#read-the-verifier-keys). Compute each key’s fingerprint yourself as the SHA-256 of its base64-decoded `public_key`. Keep only the keys whose algorithm you support and whose fingerprint appears in [Published key fingerprints](https://platform.claude.com/docs/en/manage-claude/access-transparency-log#published-key-fingerprints). Keep each key’s dates from that table too.

2. Establish the latest checkpoint. On the first run, fetch it from the [checkpoint endpoint](https://platform.claude.com/docs/en/manage-claude/access-transparency-log#read-the-latest-checkpoint). On every later run, request a [consistency proof](https://platform.claude.com/docs/en/manage-claude/access-transparency-log#fetch-a-consistency-proof) from the tree size you saved. The response carries the latest checkpoint together with the proof.

3. Check the checkpoint’s origin line first. Compare its first line, byte for byte, with the origin you derived. Reject any checkpoint whose origin differs, before doing anything else.

4. Verify the checkpoint’s signatures. The required keys are the ones that [Published key fingerprints](https://platform.claude.com/docs/en/manage-claude/access-transparency-log#published-key-fingerprints) lists as signing on the date of the fetch, whatever the key set contains. Leave out a key whose algorithm you do not support. Before February 12, 2027, also leave out the ML-DSA-65 key. On the switch date of a planned rotation, require the old ECDSA key or the new one, whichever the checkpoint names.

   * **A newly fetched checkpoint** needs a valid signature from every required key. Find the signature line named for your origin whose first 4 decoded bytes equal the key’s `key_hash`. Verify the remaining bytes with that key’s `public_key`, as [Read the latest checkpoint](https://platform.claude.com/docs/en/manage-claude/access-transparency-log#read-the-latest-checkpoint) describes.
   * **A checkpoint you saved earlier** needs only one valid signature from a key that was signing when you saved it.

   Reject a newly fetched checkpoint in any of these cases:

   * A required key is missing from the key set.
   * A required key has no signature line, or its signature does not verify.
   * No key is required (for example, because you support none of the algorithms).

5. Prove append-only. If the new tree size is smaller than the one you saved, fail. If it is equal, the root hashes must match. If it is larger, verify the RFC 9162 consistency proof from your saved size and root hash to the new size and root hash.

6. Prove each event is included. Read every Access Transparency event the Activity Feed serves. For each new event, rebuild and hash each of its [candidate leaf entries](https://platform.claude.com/docs/en/manage-claude/access-transparency-log#how-an-event-becomes-a-leaf), and fetch the event’s [inclusion proof](https://platform.claude.com/docs/en/manage-claude/access-transparency-log#fetch-an-inclusion-proof). Walk the audit path from each leaf hash at the event’s index up to the checkpoint’s root hash. The event verifies if one of the leaf hashes reproduces the root hash. If none does, the event you were served is not the event the log committed. The proof response can carry a different checkpoint from the one you hold. In that case, check its origin line and signatures (steps 3 and 4), and link it into your history with a consistency proof (step 5), before you verify anything against it.

7. Re-check what you saw before. Whenever you read an event again, it must carry the same index and rebuild to the same leaf bytes as when you verified it. No event may lose the index it had, and while you are enrolled no event may newly appear without one. The events served without an index on your first run are your pre-log history. A run that re-reads only recent events re-checks only those. To re-check older ones, verify the copies you kept (step 8) again.

8. Save the checkpoint you verified and a record of each event you verified. They are your evidence and your starting point for the next run.
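
The parsing work behind steps 1, 3, and 4 can be sketched as follows. It is a minimal sketch with hypothetical names. It assumes the C2SP signed note layout (origin, tree size, and base64 root hash on the first three lines, then a blank line, then signature lines), a hex-encoded fingerprint, and a `key_hash` already decoded to 4 raw bytes. It only locates a signature. Verifying it is left to a cryptography library.

```python
import base64
import hashlib

SIG_PREFIX = "\u2014 ".encode("utf-8")  # signed note lines start with U+2014 and a space


def key_fingerprint(public_key_b64: str) -> str:
    """Step 1: SHA-256 of the decoded public_key (hex output is an assumption)."""
    return hashlib.sha256(base64.b64decode(public_key_b64, validate=True)).hexdigest()


def parse_checkpoint(note: bytes, origin: bytes) -> dict:
    """Step 3, then split the note into signed text, fields, and signatures."""
    if note.split(b"\n", 1)[0] != origin:
        raise ValueError("origin line differs")  # reject before anything else
    body, separator, sig_block = note.rpartition(b"\n\n")
    lines = body.split(b"\n")
    if not separator or len(lines) < 3 or not sig_block.endswith(b"\n"):
        raise ValueError("not a well-formed signed note")
    if not lines[1].isdigit():
        raise ValueError("tree size is not a decimal number")
    root_hash = base64.b64decode(lines[2], validate=True)
    if len(root_hash) != 32:
        raise ValueError("root hash is not 32 bytes")
    signatures = []
    for line in sig_block[:-1].split(b"\n"):
        if not line.startswith(SIG_PREFIX):
            raise ValueError("malformed signature line")
        name, encoded = line[len(SIG_PREFIX):].split(b" ")
        signatures.append((name, base64.b64decode(encoded, validate=True)))
    return {
        "signed_text": body + b"\n",  # the note text, including its final newline
        "tree_size": int(lines[1]),
        "root_hash": root_hash,
        "signatures": signatures,
    }


def find_signature(checkpoint: dict, origin: bytes, key_hash: bytes) -> bytes:
    """Step 4: return the bytes after the 4-byte key hash for one required key."""
    for name, blob in checkpoint["signatures"]:
        if name == origin and blob[:4] == key_hash:
            return blob[4:]
    raise ValueError("required key has no signature line")
```

Working on bytes rather than decoded text keeps the origin comparison byte for byte.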

### Upgrade for a new leaf version

Each `axt-verify` release rebuilds only the [leaf versions](https://platform.claude.com/docs/en/manage-claude/access-transparency-log#how-an-event-becomes-a-leaf) that were defined when it was released. Assume that your log can start writing a new version at any time after a release that rebuilds it is published, and install that release as soon as it is available.

| Leaf version | `axt-verify` releases that rebuild it |
| ----- | ----- |
| `0x01` | Every release |
| `0x02` | `v0.2.0` and later |

`axt-verify version` prints the release you run. A new installation gets the newest release. If the table’s last row does not include your release, upgrade to a release in that row. If none is published yet, upgrade as soon as one is:

1. Install the newest release the way you installed before (the `go install` line in [Verify with axt-verify](https://platform.claude.com/docs/en/manage-claude/access-transparency-log#verify-with-axt-verify)).
2. Keep running it as before: same `--org`, same `--state` file, same schedule.

What to expect:

* **Before your log starts writing the new version.** The newer release verifies your log as before, because it also rebuilds the earlier leaf versions.
* **After your log starts writing the new version, on a release that does not rebuild it.** The release reports every event whose leaf has that version as a verification failure, with exit status `1`, even when the event has none of the version’s optional fields. Leaves of the versions your release rebuilds are not affected. They verify as they did before. The failures clear once you run a release that rebuilds the version on the same `--state` file, and the append-only check continues from where your last run ended.
* **If you return to an earlier release.** Do not give an earlier release a state file that a newer release has saved. The earlier release reports every event that was waiting for a checkpoint as a verification failure. If you may need to return to the earlier release, copy the state file before the first run of the newer one, and give the earlier release that copy.

If you maintain your own verifier, update it before your log starts writing a new version. It needs that version’s fields and the rule for which entries to rebuild, both from [How an event becomes a leaf](https://platform.claude.com/docs/en/manage-claude/access-transparency-log#how-an-event-becomes-a-leaf).
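
If your verifier also reads leaf entries directly, it must reject a version byte it does not know. A minimal sketch of that check follows, assuming the entry has already been split out of its entry bundle and that you pass in the two Access Transparency type names yourself. The function and exception names are hypothetical.

```python
import json

KNOWN_VERSIONS = {0x01, 0x02}  # extend this when you add a version's fields


class UnknownLeafVersion(ValueError):
    """Hypothetical error: the entry's version byte is not one this code knows."""


def read_leaf_entry(entry: bytes, allowed_types: set):
    """Return (version, fields) for one raw leaf entry, or raise ValueError."""
    if not entry:
        raise ValueError("empty leaf entry")
    version = entry[0]
    if version not in KNOWN_VERSIONS:
        raise UnknownLeafVersion(f"unknown leaf version 0x{version:02x}")
    fields = json.loads(entry[1:].decode("utf-8"))
    if not isinstance(fields, dict) or fields.get("type") not in allowed_types:
        raise ValueError("not an Access Transparency leaf")
    return version, fields
```

A separate exception type lets the report name the unknown version instead of showing only a generic failure.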

### Verify with axt-verify

If you already run `axt-verify` on a schedule, read [Upgrade for a new leaf version](https://platform.claude.com/docs/en/manage-claude/access-transparency-log#upgrade-for-a-new-leaf-version) first.

[`axt-verify`](https://github.com/anthropics/axt-verify) is Anthropic’s open-source verifier for this log. It is a single Go binary that you run on your own infrastructure. Each release has one or more log signing keys from [Published key fingerprints](https://platform.claude.com/docs/en/manage-claude/access-transparency-log#published-key-fingerprints) built in, so it never asks the API which key to trust. When Anthropic rotates a key, you upgrade to the release that carries the new one on the switch date. `axt-verify` derives your origin from the organization UUID you pass with `--org`, which is the one you took from the Console in [Before you start](https://platform.claude.com/docs/en/manage-claude/access-transparency-log#before-you-begin). It rejects any checkpoint whose origin line differs.

Install it with Go 1.27 or newer. It reads your Compliance Access Key from the `ANTHROPIC_COMPLIANCE_ACCESS_KEY` environment variable, never from a flag or a file. The `run` command is the one to schedule:

```bash
go install github.com/anthropics/axt-verify/cmd/axt-verify@latest

export ANTHROPIC_COMPLIANCE_ACCESS_KEY="<your Compliance Access Key>"
axt-verify --org 25f6429a-3293-49bf-afed-cb312911554b \
  --state /var/lib/axt-verify/25f6429a-3293-49bf-afed-cb312911554b.state \
  run
```

Each `run` does the following:

1. Fetches the latest checkpoint and verifies its signature and origin line.
2. Proves the log is an append-only extension of the checkpoint the previous run saved.
3. Pages through the Access Transparency events on your Activity Feed. It starts 7 days (by `created_at`) before the newest event the previous run read, so that events listed late or out of order are still picked up.
4. Rebuilds each event’s [candidate leaf entries](https://platform.claude.com/docs/en/manage-claude/access-transparency-log#how-an-event-becomes-a-leaf), verifies an inclusion proof against them, and compares any event it verified before with what it recorded then.
5. Saves the new checkpoint and its progress to the `--state` file, which the next run starts from.

Run it at least daily. Hourly is reasonable.

With a parent-organization key, run one copy for each child organization, each with its own `--org` and `--state` file. Each child organization’s UUID also comes from the Claude Console, not from the Compliance API responses you are verifying. To find it, switch to the child organization in the account menu at the bottom of the Console sidebar, then open the [Organization](https://platform.claude.com/settings/organization) page (`platform.claude.com/settings/organization`). You can also find it in your parent organization’s list of organizations in the Console.

Two other commands cover narrower jobs. `axt-verify checkpoint` does only the checkpoint and append-only steps. `axt-verify events FILE` verifies events you already hold, such as an auditor’s sample or your own export. It proves that each event in the file is still committed in the log under the current checkpoint. It does not read the feed or touch the state file.

One limit follows from the 7-day window: `run` re-reads only that window of events, so it re-checks recently served events (step 7), not your whole history. Keep the events you export (see [Keep your own checkpoint archive](https://platform.claude.com/docs/en/manage-claude/access-transparency-log#keep-your-own-checkpoint-archive)). `axt-verify events FILE` proves at any later date that those copies are still committed in the log, but it does not re-read the feed. To detect an older event that was removed from or rewritten on the feed, re-export that range from the Activity Feed and compare it with the copies you kept. You can also verify the re-export itself with `axt-verify events FILE`. The 7-day overlap is longer than the feed’s 2-business-day delivery time, so a late-arriving event still falls inside a later run’s window. Use `--overlap` to change the duration.
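
The comparison of a re-export with your kept copies could look like this minimal sketch. It assumes both exports cover the same range and are already parsed into lists of event objects. The function names are hypothetical.

```python
def index_by_id(events):
    """Map activity id to event; reject one id served with different content."""
    by_id = {}
    for event in events:
        if by_id.setdefault(event["id"], event) != event:
            raise ValueError(f"conflicting copies of {event['id']}")
    return by_id


def compare_exports(kept, fresh):
    """Hypothetical helper: list ids removed from, added to, or changed on the feed."""
    old, new = index_by_id(kept), index_by_id(fresh)
    return {
        "removed": sorted(old.keys() - new.keys()),
        "added": sorted(new.keys() - old.keys()),
        # Compares whole events, including the index and fields outside the leaf.
        "changed": sorted(i for i in old.keys() & new.keys() if old[i] != new[i]),
    }
```

Comparing whole events is stricter than comparing leaf bytes, so a `changed` entry may come from a field outside the leaf, such as `workspace_uuid`. Review each difference before you escalate it.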

If you need your own implementation instead, follow the preceding checklist with a tlog-tiles library that supports ECDSA note keys.
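
A library normally supplies the proof checks, but they are short enough to show. This is a minimal sketch of steps 5 and 6 that follows the verification algorithms in RFC 9162, assuming zero-based leaf indices and proof hashes already decoded to raw bytes. The function names are hypothetical.

```python
import hashlib


def node_hash(left: bytes, right: bytes) -> bytes:
    """Interior node hash: SHA-256(0x01 || left || right)."""
    return hashlib.sha256(b"\x01" + left + right).digest()


def verify_inclusion(leaf_hash, index, tree_size, path, root_hash) -> bool:
    """Step 6: walk the audit path from a leaf hash up to the root hash."""
    if not 0 <= index < tree_size:
        return False
    fn, sn, result = index, tree_size - 1, leaf_hash
    for sibling in path:
        if sn == 0:
            return False  # path is longer than the tree is tall
        if fn & 1 or fn == sn:
            result = node_hash(sibling, result)
            while fn and not fn & 1:  # skip levels where this node has no sibling
                fn, sn = fn >> 1, sn >> 1
        else:
            result = node_hash(result, sibling)
        fn, sn = fn >> 1, sn >> 1
    return sn == 0 and result == root_hash


def verify_append_only(old_size, old_root, new_size, new_root, path) -> bool:
    """Step 5: size rules first, then the consistency proof."""
    if new_size < old_size:
        return False
    if old_size == 0:
        return True  # every log extends the empty log, so no proof is needed
    if new_size == old_size:
        return old_root == new_root
    if not path:
        return False
    path = list(path)
    if old_size & (old_size - 1) == 0:
        path.insert(0, old_root)  # the old tree is a complete subtree
    fn, sn = old_size - 1, new_size - 1
    while fn & 1:
        fn, sn = fn >> 1, sn >> 1
    old_result = new_result = path[0]
    for node in path[1:]:
        if sn == 0:
            return False
        if fn & 1 or fn == sn:
            old_result = node_hash(node, old_result)
            new_result = node_hash(node, new_result)
            while fn and not fn & 1:
                fn, sn = fn >> 1, sn >> 1
        else:
            new_result = node_hash(new_result, node)
        fn, sn = fn >> 1, sn >> 1
    return sn == 0 and old_result == old_root and new_result == new_root
```

Both functions are only meaningful against a root hash from a checkpoint whose origin and signatures you have already verified.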

### Interpret the result

`axt-verify` prints your origin, the tree size and root hash of the checkpoint it verified, the tree size the append-only check started from, and a count of events by outcome. Pass `--json` to get the same report as one JSON object per line. Each event has one of four outcomes:

* **Verified:** a leaf rebuilt from the served event is committed at the event’s index in the signed log.
* **Pending:** the event’s index is beyond the latest published checkpoint. This is normal for a short time after an event appears. In `run`, `axt-verify` records the event, verifies it on a later run once a checkpoint covers it, and fails it if that takes longer than 24 hours. `events FILE` has no later run to settle it, so it waits up to a minute for a covering checkpoint to be published. If none arrives, it reports the event as not yet covered and ends with exit status `3`. Run it again later. If `events FILE` reports the same event as not yet covered on two runs at least a day apart, treat it as a verification failure and escalate as for exit status `1`.
* **Not logged:** the event was served without an index. An event is served without `transparency_log_leaf_index` only while your organization is not enrolled in Access Transparency, or when it was recorded before your organization’s log was created (see [The `transparency_log_leaf_index` field on Activity Feed events](https://platform.claude.com/docs/en/manage-claude/access-transparency-log#the-transparency-log-leaf-index-field-on-activity-feed-events)). `axt-verify` reports such events as not logged and does not fail the run on them. An index-less event is not expected when it is dated after your log was created and falls inside a period when you were enrolled. Review the not-logged list in the run’s summary or `--json` output rather than relying on the exit status alone.
* **Failed:** see exit status `1`.
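
A verifier of your own could sort events into the same four outcomes along the lines of this sketch, which mirrors the `run` behavior described here and is not the `axt-verify` source. It assumes zero-based indices, so a checkpoint covers an index smaller than its tree size. The names are hypothetical, and it covers only some of the failure causes.

```python
from datetime import datetime, timedelta, timezone

PENDING_LIMIT = timedelta(hours=24)


def classify(index, recorded_index, tree_size, proof_matches, first_seen, now):
    """Return the outcome for one served event (hypothetical helper).

    `recorded_index` is the index an earlier run saved, or None.
    `proof_matches` is a callable that checks the inclusion proof.
    """
    if recorded_index is not None and index != recorded_index:
        return "failed"  # the index changed or was lost
    if index is None:
        return "not logged"  # reported for review, not failed
    if index >= tree_size:  # assumption: zero-based indices
        return "failed" if now - first_seen > PENDING_LIMIT else "pending"
    return "verified" if proof_matches() else "failed"


now = datetime(2025, 7, 8, 19, 0, tzinfo=timezone.utc)
print(classify(17, None, 10, lambda: True, now, now))  # pending
```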

The exit status tells your scheduler what happened:

* **`0`:** Nothing failed. Not-logged events are reported, not failed, and so are pending events in `run`.

* **`1`:** A verification failure. If every new event fails because its inclusion proof does not reproduce the signed root hash, first rule out a release that does not rebuild your log’s newest leaf version, as the inclusion proof cause in this list describes. If that is not the cause, or for any other failure, treat it as a security finding, not a transient error. Keep the state file and the output, and report the failure to your Anthropic account representative or [Anthropic support](https://support.claude.com). The causes are:

  * A checkpoint with the wrong origin or without a valid signature from every key built into your `axt-verify` release. On a signature failure, `axt-verify` prints the key hash of every signature on the served checkpoint. It also prints the key hash of the trusted key whose signature is missing or invalid. Each hash is 8 hex digits. Look for each hash in [Published key fingerprints](https://platform.claude.com/docs/en/manage-claude/access-transparency-log#published-key-fingerprints):

    * Find the ECDSA key that the table lists as signing on the date of the run. On the switch date of a planned rotation, use the old key or the new one, whichever the checkpoint names. If the checkpoint has that key’s hash and `axt-verify` prints a different ECDSA key as the one it trusts, install the release that carries the signing key.
    * In every other case, including a hash that is not listed there, the failure is a security finding. Checkpoints signed from February 5, 2027, also have the ML-DSA-65 key’s hash. That hash never explains this failure unless your release has that key built in.

  * A checkpoint that is not a well-formed signed note, for example one whose root hash is not 32 bytes.

  * A log that shrank, or that cannot prove it extends the checkpoint you saved. The output then carries both checkpoints and the proof, so the evidence stands on its own.

  * Two signed checkpoints for the same tree size with different root hashes. The output carries both checkpoints.

  * A checkpoint file passed with `--from` whose signature does not verify under the ECDSA key built into your `axt-verify` release. A `--from` or `--from-trusted` file whose origin is not yours also fails. For an archive signed before a key rotation, see [Keep your own checkpoint archive](https://platform.claude.com/docs/en/manage-claude/access-transparency-log#keep-your-own-checkpoint-archive).

  * An inclusion proof that does not reproduce the signed root hash for the event you were served. A release that does not rebuild a leaf version reports this for every event whose leaf has that version. If every new event fails this way at once, check first that you run the newest `axt-verify` release (see [Upgrade for a new leaf version](https://platform.claude.com/docs/en/manage-claude/access-transparency-log#upgrade-for-a-new-leaf-version)). If you do not, copy the state file, keep the copy and the output, and run the newest release on the original `--state` file. The failures clear once you run a release that rebuilds the version. If you already run the newest release, or the failures remain after you upgrade, it is a security finding.

  * An event inside the run’s window served differently from how an earlier run recorded it: different leaf bytes, a different index, or no index where it had one.

  * An event still pending 24 hours after the run first saw it.

  * A refused inclusion proof (`400`, `401`, or `403`) for an event the feed served you.

  * An inclusion proof returned for a different `leaf_index` from the one requested.

  * In `events FILE`, an event at an index the latest checkpoint already covered when the check started, for which no inclusion proof is served before the wait runs out.

  * An event whose `organization_uuid` is not the organization UUID you passed with `--org`. When a parent organization runs `events FILE` on an export that covers several child organizations, every other organization’s event fails this way, so split the export by organization first and verify each part with its own `--org`.

  * The same activity `id` at two different indices, or twice at one index with different content, within one run or one `events FILE` input.

  * An event whose leaf cannot be rebuilt: for example, a documented field that is not a string, a field name that appears twice, or a `type` that is missing or is an unrecognized variant of an Access Transparency type. `events FILE` skips rows of other activity types and does not fail them.

* **`2`:** A usage or configuration error. The causes are:

  * A missing or malformed flag.
  * No `ANTHROPIC_COMPLIANCE_ACCESS_KEY`.
  * A key the API rejects (`401` or `403`) before any checkpoint has verified.
  * A state file that cannot be read or belongs to another origin.

* **`3`:** The run could not complete. In `run`, what had already been verified is saved to the state file. Run again. The causes are:

  * An event in `events FILE` whose index no published checkpoint covered within the wait. For such an event the **Pending** outcome says when to stop re-running and escalate.
  * Network errors, rate limiting, or server errors that outlasted the retries.
  * An unexpected response.
  * A state or `--save` file that could not be written.

  An exit status `3` with `404` responses is expected until Anthropic has recorded a first Access Transparency event for your organization, because every transparency log endpoint returns `404` until that event creates the log. Escalate if the transparency log endpoints still return `404` more than a few days after your Activity Feed first shows an Access Transparency event, regardless of whether that event carries a `transparency_log_leaf_index`. That combination is not expected. Once a run has succeeded, escalate an exit status `3` that persists.
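
A scheduler wrapper might map these exit statuses to actions as in this minimal sketch. The command line matches the `run` example in this section. The function names, the action labels, and the threshold for a status `3` that “persists” are assumptions to adapt to your own alerting.

```python
import subprocess

PERSIST_THRESHOLD = 3  # assumption: consecutive status-3 runs before escalating


def run_verifier(org_uuid: str, state_file: str) -> subprocess.CompletedProcess:
    """Run axt-verify once; the access key is inherited from the environment."""
    argv = ["axt-verify", "--org", org_uuid, "--state", state_file, "run"]
    return subprocess.run(argv, capture_output=True, text=True, check=False)


def next_action(status: int, succeeded_before: bool, incomplete_runs: int) -> str:
    """Map an exit status to a hypothetical action label."""
    if status == 0:
        return "review-not-logged"  # nothing failed, but read the summary
    if status == 1:
        return "investigate"  # keep state and output, check the release, then report
    if status == 2:
        return "fix-configuration"
    if status == 3:
        persists = succeeded_before and incomplete_runs >= PERSIST_THRESHOLD
        return "escalate" if persists else "retry"
    return "investigate"  # an undocumented status should not pass silently
```

Pass `run_verifier(...).returncode` to `next_action`, and store the captured output alongside the state file. The sketch does not track the separate case of `404` responses that continue after your first event appears on the feed.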

### Keep your own checkpoint archive

The strongest evidence you can hold is your own record of what the log said on a given day. `axt-verify --save FILE` writes the checkpoint a run verified, verbatim, and `--from FILE` on a later run makes the log prove it still extends that checkpoint. Archive a saved checkpoint in storage you control, for example daily. Months later, a [consistency proof](https://platform.claude.com/docs/en/manage-claude/access-transparency-log#fetch-a-consistency-proof) from that archived checkpoint’s tree size must still lead to whatever checkpoint the log serves, or verification fails.

Earlier keys stay listed in the [verifier key set](https://platform.claude.com/docs/en/manage-claude/access-transparency-log#read-the-verifier-keys) after a planned rotation, so an archived checkpoint keeps verifying. With `axt-verify`, if the key that signed an archived checkpoint has since rotated out, pass that archive with `--from-trusted` instead of `--from`.

Keep the events too. The Access Transparency events you export from the feed are valid input to `axt-verify events FILE`, which proves at any later date that those copies are still committed in the log under its current checkpoint. Because `events FILE` does not re-read the feed, your kept export is also the reference you compare a later re-export of the same range against.

## Frequently asked questions

<AccordionGroup>
  <Accordion title="Do I have to verify the transparency log?">
    No. Anthropic maintains the log for your organization whether or not anyone verifies it. Verification is how you check the log for yourself. Given an API key with the Activity Feed scope, an auditor can follow the same steps to verify a sample of events you hand them.
  </Accordion>

  <Accordion title="Why did an inclusion proof return 404 for an event I was just served?">
    The event was served moments before a checkpoint covering its position was published. A covering checkpoint follows shortly, so retry after a short delay. An event whose proof is still unavailable a day later is the anomaly to escalate.
  </Accordion>

  <Accordion title="What happens when Anthropic rotates the signing key?">
    Anthropic announces a planned rotation and its switch date in [Published key fingerprints](https://platform.claude.com/docs/en/manage-claude/access-transparency-log#published-key-fingerprints) at least 30 days ahead. That section says what changes on the switch date and when to upgrade `axt-verify`. The effect on what you already have is as follows:

    * **Saved checkpoints:** They stay valid starting points. The append-only proof from a saved checkpoint to a new one does not depend on which key signed the saved one.
    * **Archived checkpoints:** They keep verifying against the [verifier key set](https://platform.claude.com/docs/en/manage-claude/access-transparency-log#read-the-verifier-keys) because earlier keys stay in it. With `axt-verify`, use `--from-trusted` for an archive that a retired key signed (see [Keep your own checkpoint archive](https://platform.claude.com/docs/en/manage-claude/access-transparency-log#keep-your-own-checkpoint-archive)).
    * **A verifier of your own that pins the published fingerprints:** It needs the new fingerprint and its switch date before that date.
    * **A verifier that holds the key set locally:** It fetches the set again when it meets a signature whose key hash it does not hold.

    A checkpoint commits to the whole history. Verify one checkpoint signed by the new key, and verify a consistency proof that leads to it from your saved checkpoint. Together, they also cover every earlier entry.
  </Accordion>

  <Accordion title="What is a leaf version, and do I need to track which one a leaf has?">
    A leaf version is the first byte of a leaf entry. It says which set of fields the leaf commits to (see [How an event becomes a leaf](https://platform.claude.com/docs/en/manage-claude/access-transparency-log#how-an-event-becomes-a-leaf)). You do not need to track it. Your log can hold leaves of more than one version. A verifier rebuilds the entries that the last rule in that section names for an event, and it accepts the event if the inclusion proof matches one of them. What you do need is an `axt-verify` release that rebuilds the newest version your log writes (see [Upgrade for a new leaf version](https://platform.claude.com/docs/en/manage-claude/access-transparency-log#upgrade-for-a-new-leaf-version)).
  </Accordion>

  <Accordion title="Can I compute proofs myself instead of calling the proof endpoints?">
    Yes. Hash tiles are the primary interface, and a tlog-tiles client that supports ECDSA note keys can compute inclusion and consistency proofs from them. The proof endpoints are a convenience. A generic client needs a thin wrapper to send the `x-api-key` and `anthropic-version` headers and, for a parent-organization key, the `organization_id` parameter.
  </Accordion>

  <Accordion title="What if my organization stops using Access Transparency?">
    Nothing is deleted. Your log stays readable and verifiable through the same endpoints, so keep verifying it as before. If your organization enables Access Transparency again later, the same log continues, and consistency proofs span the gap.
  </Accordion>

  <Accordion title="Can I verify all of my child organizations with one key?">
    Yes. A parent-organization key reads any enrolled child organization’s log by passing `organization_id`. Each child organization has its own log, origin, and saved checkpoint. Run a separate verification, with its own state, for each child organization.
  </Accordion>
</AccordionGroup>
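
The thin wrapper that a generic tlog-tiles client needs, mentioned in the answer about computing proofs yourself, could look like this minimal sketch. It assumes `organization_id` is sent as a query parameter and that you supply the endpoint URL and the `anthropic-version` value. The function names and the example URL are hypothetical.

```python
from urllib.parse import urlencode
from urllib.request import Request, urlopen


def build_request(url, api_key, api_version, organization_id=None):
    """Add the two headers and, for a parent-organization key, organization_id."""
    if organization_id is not None:
        # Assumption: organization_id is a query parameter.
        separator = "&" if "?" in url else "?"
        url = f"{url}{separator}{urlencode({'organization_id': organization_id})}"
    headers = {"x-api-key": api_key, "anthropic-version": api_version}
    return Request(url, headers=headers)


def fetch(request):
    """Return the raw response bytes, which stay untrusted until verified."""
    with urlopen(request, timeout=30) as response:
        return response.read()


# Hypothetical URL and placeholder values; nothing is sent here.
request = build_request("https://example.test/checkpoint", "<key>", "<version>", "org_example")
print(request.full_url)  # https://example.test/checkpoint?organization_id=org_example
```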

## Related resources

* [Access Transparency](https://platform.claude.com/docs/en/manage-claude/access-transparency)
* [Query the Activity Feed](https://platform.claude.com/docs/en/manage-claude/compliance-activity-feed)
* [Compliance API overview](https://platform.claude.com/docs/en/manage-claude/compliance-api)
* [Handle Compliance API errors](https://platform.claude.com/docs/en/manage-claude/compliance-errors)
* [axt-verify](https://github.com/anthropics/axt-verify), Anthropic’s open-source verifier for the transparency log
* [C2SP tlog-tiles](https://c2sp.org/tlog-tiles) and [C2SP signed note](https://c2sp.org/signed-note), the wire formats for tiles, entry bundles, and checkpoints
* [RFC 9162](https://www.rfc-editor.org/rfc/rfc9162), the Merkle tree, inclusion proof, and consistency proof algorithms
* [RFC 8785](https://www.rfc-editor.org/rfc/rfc8785), the JSON Canonicalization Scheme used for leaves
