---
title: Customer-managed encryption keys
url: https://platform.claude.com/docs/en/manage-claude/cmek
description: Use a key you hold in your own cloud to encrypt data that Claude stores.
---

With customer-managed encryption keys (CMEK), you create a key in your own AWS KMS, Google Cloud KMS, or Azure Key Vault, and Anthropic uses that key to encrypt certain data at rest. The key stays under your control, so you can rotate it, audit its use, and remove Anthropic’s access to it.
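
As a rough illustration of those controls, here is a minimal sketch for AWS KMS, assuming you pass in boto3 `kms` and `cloudtrail` clients. The function names are hypothetical, and the symmetric key type and automatic rotation are assumptions. The sketch doesn’t grant Anthropic access to the key, so follow your setup page for the required key type and permissions.

```python
from typing import Any


def create_rotating_key(kms: Any, description: str) -> str:
    """Hypothetical helper: create a key, enable rotation, and return its ARN."""
    # Assumption: a symmetric encrypt/decrypt key. Confirm on your setup page.
    response = kms.create_key(
        Description=description,
        KeyUsage="ENCRYPT_DECRYPT",
        KeySpec="SYMMETRIC_DEFAULT",
    )
    metadata = response["KeyMetadata"]
    # Assumption: you want AWS KMS automatic rotation for this key.
    kms.enable_key_rotation(KeyId=metadata["KeyId"])
    return metadata["Arn"]


def recent_key_events(cloudtrail: Any, key_arn: str) -> list[str]:
    """Hypothetical helper: return event names from one page of CloudTrail results."""
    # Assumption: the events you care about list the key ARN as a resource.
    response = cloudtrail.lookup_events(
        LookupAttributes=[
            {"AttributeKey": "ResourceName", "AttributeValue": key_arn}
        ],
        MaxResults=50,
    )
    return [event["EventName"] for event in response["Events"]]


def disable_key(kms: Any, key_arn: str) -> None:
    """Hypothetical helper: disable the key so it can't be used for cryptographic operations."""
    kms.disable_key(KeyId=key_arn)
```

For example, you might call `create_rotating_key(boto3.client("kms"), "Claude CMEK")`. Disabling a key in AWS KMS blocks its use by every principal, not only Anthropic, which is one reason to dedicate a key to this purpose.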

## Choose your setup page

Choose the page for the service that holds your key. [Claude Models on Google Cloud (Anthropic managed)](https://platform.claude.com/docs/en/build-with-claude/claude-models-on-google-cloud/anthropic-managed) uses Google Cloud KMS keys. Claude Platform on AWS uses AWS KMS keys but has its own setup page.

<CardGroup cols={2}>
  <Card title="AWS KMS" href="https://platform.claude.com/docs/en/manage-claude/cmek-aws-kms">
    For Claude Platform and Claude Enterprise.
  </Card>

  <Card title="Google Cloud KMS" href="https://platform.claude.com/docs/en/manage-claude/cmek-google-cloud-kms">
    For Claude Platform, Claude Enterprise, and Claude Models on Google Cloud (Anthropic managed).
  </Card>

  <Card title="Azure Key Vault" href="https://platform.claude.com/docs/en/manage-claude/cmek-azure-key-vault">
    For Claude Platform and Claude Enterprise.
  </Card>

  <Card title="Claude Platform on AWS" href="https://platform.claude.com/docs/en/manage-claude/cmek-claude-platform-on-aws">
    For organizations whose Claude Console sidebar shows **Account managed by AWS**.
  </Card>
</CardGroup>

On Claude Platform, you can also [add and attach an encryption key with the Admin API](https://platform.claude.com/docs/en/manage-claude/cmek-admin-api).
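
The product and key service pairings in this section can be sketched as a lookup table. The URLs come from the cards above. The product and service identifiers and the `setup_page` function are hypothetical names for this example, not API values, and the sketch assumes that any pairing not listed here has no setup page.

```python
BASE_URL = "https://platform.claude.com/docs/en/manage-claude/"

# Hypothetical identifiers: (product, key service) -> setup page slug.
SETUP_PAGES = {
    ("claude_platform", "aws_kms"): "cmek-aws-kms",
    ("claude_enterprise", "aws_kms"): "cmek-aws-kms",
    ("claude_platform", "google_cloud_kms"): "cmek-google-cloud-kms",
    ("claude_enterprise", "google_cloud_kms"): "cmek-google-cloud-kms",
    ("claude_on_google_cloud", "google_cloud_kms"): "cmek-google-cloud-kms",
    ("claude_platform", "azure_key_vault"): "cmek-azure-key-vault",
    ("claude_enterprise", "azure_key_vault"): "cmek-azure-key-vault",
    # Uses AWS KMS, but has a separate page.
    ("claude_platform_on_aws", "aws_kms"): "cmek-claude-platform-on-aws",
}


def setup_page(product: str, key_service: str) -> str:
    """Hypothetical helper: return the setup page URL for a pairing."""
    slug = SETUP_PAGES.get((product, key_service))
    if slug is None:
        # Assumption: pairings not listed above have no setup page.
        raise ValueError(f"No setup page listed for {product} with {key_service}")
    return BASE_URL + slug


print(setup_page("claude_platform_on_aws", "aws_kms"))
# https://platform.claude.com/docs/en/manage-claude/cmek-claude-platform-on-aws
```

The table is keyed on both values because the key service alone isn’t enough: AWS KMS leads to a different page for Claude Platform on AWS.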

## Understand CMEK before you set it up

The product you use determines what your key encrypts, what stays under Anthropic’s key, and which features turn off or change.

<CardGroup cols={2}>
  <Card title="How CMEK works" href="https://platform.claude.com/docs/en/manage-claude/cmek-how-it-works">
    How your key protects data, when it takes effect, and what you can see.
  </Card>

  <Card title="CMEK, data retention, and ZDR" href="https://platform.claude.com/docs/en/manage-claude/cmek-data-retention">
    Using a key with zero data retention (ZDR), and what Anthropic can preserve outside your key.
  </Card>

  <Card title="What CMEK covers on Claude Platform" href="https://platform.claude.com/docs/en/manage-claude/cmek-coverage-claude-platform">
    Look up a feature or a kind of data.
  </Card>

  <Card title="What CMEK covers on Claude Enterprise" href="https://platform.claude.com/docs/en/manage-claude/cmek-coverage-claude-enterprise">
    Look up a feature, and see what your users will notice.
  </Card>
</CardGroup>

## What you commit to

* Once you attach a key, you [can’t remove or replace it](https://platform.claude.com/docs/en/manage-claude/cmek-key-lifecycle#what-each-action-does).
* Your key protects only data written [after it takes effect](https://platform.claude.com/docs/en/manage-claude/cmek-how-it-works#when-your-key-takes-effect).
* If your key is deleted, Anthropic can’t recover the data it protects. If you disable your key, Anthropic loses the ability to decrypt that data within about an hour. See [What each action does](https://platform.claude.com/docs/en/manage-claude/cmek-key-lifecycle#what-each-action-does).
* On Claude Platform, a workspace with a key [must retain data](https://platform.claude.com/docs/en/manage-claude/cmek-data-retention#data-retention).
* Attaching a key can turn on [Access Transparency](https://platform.claude.com/docs/en/manage-claude/access-transparency#access-transparency-with-customer-managed-keys) for your whole organization or for a single workspace.
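
The timing rules in this list can be sketched as a small model that shows how write time and key state combine for one piece of data that CMEK covers. This is a simplified reasoning aid, not Anthropic’s implementation. The `KeyState` and `data_status` names are hypothetical, and the exact one-hour cutoff is an assumption that stands in for “about an hour.”

```python
from dataclasses import dataclass
from datetime import datetime, timedelta, timezone
from typing import Optional

# Assumption: models "about an hour" as exactly one hour.
DISABLE_WINDOW = timedelta(hours=1)


@dataclass(frozen=True)
class KeyState:
    """Hypothetical record of the key's lifecycle timestamps."""

    effective_at: datetime
    disabled_at: Optional[datetime] = None
    deleted_at: Optional[datetime] = None


def data_status(key: KeyState, written_at: datetime, now: datetime) -> str:
    """Hypothetical helper: classify data by write time and key state."""
    # Data written before the key took effect isn't protected by it.
    if written_at < key.effective_at:
        return "not protected by your key"
    # Deletion is checked before disabling because it can't be recovered from.
    if key.deleted_at is not None and now >= key.deleted_at:
        return "unrecoverable"
    if key.disabled_at is not None and now >= key.disabled_at:
        if now - key.disabled_at < DISABLE_WINDOW:
            return "may still be decryptable"
        return "not decryptable"
    return "decryptable"


start = datetime(2030, 1, 1, tzinfo=timezone.utc)  # Arbitrary example time.
key = KeyState(effective_at=start, disabled_at=start + timedelta(days=1))
written = start + timedelta(hours=2)

print(data_status(key, written, start + timedelta(days=1, minutes=10)))
# may still be decryptable
print(data_status(key, written, start + timedelta(days=1, hours=2)))
# not decryptable
```

The write-time check comes first because disabling or deleting your key affects only data that the key protects.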

## Who can use CMEK

CMEK is optional. To turn it on for an eligible organization, contact your Anthropic account team. To set it up, you need the role listed for your product:

* Claude Platform: Organization Admin
* Claude Platform on AWS: Admin
* Claude Models on Google Cloud (Anthropic managed): [Claude Admin](https://platform.claude.com/docs/en/build-with-claude/claude-models-on-google-cloud/anthropic-managed#iam-roles) (`roles/claude.admin`)
* Claude Enterprise: Owner or Primary Owner
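
If you plan a rollout across several products, these role requirements can be sketched as a simple preflight check. The role names come from the list above. The product identifiers and the `can_set_up_cmek` function are hypothetical, and the sketch assumes you already know which roles a person holds and that CMEK is turned on for the organization.

```python
# Hypothetical product identifiers mapped to the roles that can set up CMEK.
SETUP_ROLES = {
    "claude_platform": {"Organization Admin"},
    "claude_platform_on_aws": {"Admin"},
    "claude_on_google_cloud": {"roles/claude.admin"},  # Claude Admin
    "claude_enterprise": {"Owner", "Primary Owner"},
}


def can_set_up_cmek(product: str, held_roles: set[str]) -> bool:
    """Hypothetical helper: True if any held role is listed for the product."""
    # Assumption: held_roles uses the same spelling as the table above.
    return bool(SETUP_ROLES[product] & held_roles)


print(can_set_up_cmek("claude_enterprise", {"Primary Owner"}))  # True
print(can_set_up_cmek("claude_platform", {"Organization Admin"}))  # True
```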

## After setup

* [What happens when you rotate, disable, or delete your encryption key](https://platform.claude.com/docs/en/manage-claude/cmek-key-lifecycle)
* [Troubleshoot CMEK](https://platform.claude.com/docs/en/manage-claude/cmek-troubleshooting)
