---
title: How CMEK works
url: https://platform.claude.com/docs/en/manage-claude/cmek-how-it-works
description: How your key protects stored data, what one key covers, when it takes effect, and what you can see.
---

## Your key wraps the keys that encrypt your data

Anthropic encrypts your stored data with data keys. With customer-managed encryption keys (CMEK), your key encrypts, or wraps, those data keys. This pattern is called envelope encryption. To write or read data, Anthropic asks your key management service (KMS) to wrap or unwrap a data key.

Data keys cross between Anthropic and your cloud. Your key never leaves your KMS, and your data never goes to your KMS.

<Frame>
  ![Your key stays in your cloud's KMS and wraps Anthropic's data keys, which encrypt your data. Your cloud can log each call.](https://platform.claude.com/docs/images/cmek/key-wrapping.svg)

  * Where each part lives
    * In your cloud: your key in your KMS, and the audit log
    * At Anthropic: the data keys and your stored data
  * What moves between them
    * Your key wraps and unwraps the data keys
    * The data keys encrypt and decrypt your stored data
    * Calls to your key can be logged to the audit log
</Frame>

Anthropic keeps no copy of your key. For the effect of each action you can take on it, see [What each action does](https://platform.claude.com/docs/en/manage-claude/cmek-key-lifecycle#what-each-action-does).
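
A minimal sketch of envelope encryption can make the two layers concrete. Every name here (`CustomerKms`, `seal`, `unseal`, `write`, `read`) is hypothetical. The cipher is a toy stand-in (a SHAKE-256 keystream with an HMAC tag) so the sketch runs on the standard library alone. It is not what Anthropic or your KMS uses, and it is not for real data.

```python
import hashlib
import hmac
import secrets


def seal(key: bytes, plaintext: bytes) -> bytes:
    """Toy authenticated cipher, for illustration only: nonce + ciphertext + tag."""
    nonce = secrets.token_bytes(16)
    stream = hashlib.shake_256(b"enc" + key + nonce).digest(len(plaintext))
    body = nonce + bytes(a ^ b for a, b in zip(plaintext, stream))
    return body + hmac.digest(key, body, "sha256")


def unseal(key: bytes, blob: bytes) -> bytes:
    """Check the 32-byte tag, then reverse seal()."""
    body, tag = blob[:-32], blob[-32:]
    if not hmac.compare_digest(tag, hmac.digest(key, body, "sha256")):
        raise ValueError("wrong key or altered data")
    nonce, ciphertext = body[:16], body[16:]
    stream = hashlib.shake_256(b"enc" + key + nonce).digest(len(ciphertext))
    return bytes(a ^ b for a, b in zip(ciphertext, stream))


class CustomerKms:
    """Hypothetical stand-in for your KMS. No method returns the key."""

    def __init__(self) -> None:
        self._key = secrets.token_bytes(32)
        self.audit_log: list[str] = []

    def wrap(self, data_key: bytes) -> bytes:
        self.audit_log.append("wrap")
        return seal(self._key, data_key)

    def unwrap(self, wrapped_key: bytes) -> bytes:
        self.audit_log.append("unwrap")
        return unseal(self._key, wrapped_key)


def write(kms: CustomerKms, data_key: bytes, data: bytes) -> tuple[bytes, bytes]:
    # Only the data key is sent to the KMS; the data is encrypted locally.
    return kms.wrap(data_key), seal(data_key, data)


def read(kms: CustomerKms, wrapped_key: bytes, ciphertext: bytes) -> bytes:
    # The stored data key is unusable until the KMS unwraps it.
    return unseal(kms.unwrap(wrapped_key), ciphertext)


kms = CustomerKms()
data_key = secrets.token_bytes(32)
wrapped_key, ciphertext = write(kms, data_key, b"stored chat")
print(read(kms, wrapped_key, ciphertext))  # b'stored chat'
print(kms.audit_log)  # ['wrap', 'unwrap']
```

In this sketch, storage holds only the wrapped data key and the ciphertext, so reading the data back depends on the KMS that did the wrapping.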

## What one key protects

The scope of a key depends on your product:

* **Claude Platform, Claude Platform on AWS, and Claude Models on Google Cloud (Anthropic managed):** A key protects a workspace, and one key can serve several workspaces.
* **Claude Enterprise:** A key protects the whole organization, which can have only one key.

[Which data your key protects](https://platform.claude.com/docs/en/manage-claude/cmek#what-cmek-protects) also depends on your product.
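
The two scopes can be sketched as a small model. The classes, methods, and names below are hypothetical, not an Anthropic API.

```python
from dataclasses import dataclass, field
from typing import Optional


@dataclass
class WorkspaceScoped:
    """Hypothetical model: keys attach per workspace and can be shared."""

    workspaces: dict[str, list[str]] = field(default_factory=dict)

    def attach(self, workspace: str, key: str) -> None:
        self.workspaces.setdefault(key, []).append(workspace)

    def workspaces_for(self, key: str) -> list[str]:
        return self.workspaces.get(key, [])


@dataclass
class OrganizationScoped:
    """Hypothetical model of Claude Enterprise: one key for the organization."""

    key: Optional[str] = None

    def add(self, key: str) -> None:
        if self.key is not None:
            raise ValueError("the organization can have only one key")
        self.key = key


platform = WorkspaceScoped()
platform.attach("prod", "key-a")
platform.attach("staging", "key-a")  # one key serving a second workspace
print(platform.workspaces_for("key-a"))  # ['prod', 'staging']
print("sandbox" in platform.workspaces_for("key-a"))  # False

enterprise = OrganizationScoped()
enterprise.add("key-b")
print(enterprise.key)  # key-b
```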

An AWS KMS key policy can [name workspaces](https://platform.claude.com/docs/en/manage-claude/cmek-aws-kms-workspaces) by their compartment IDs. A compartment ID is the UUID Anthropic gives each workspace for encryption, not the workspace ID that starts with `wrkspc_`.
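
If you generate key policies with a script, a format check can catch the two IDs being mixed up. This is a minimal sketch: `require_compartment_id` is a hypothetical helper, and both sample values are placeholders.

```python
import uuid


def require_compartment_id(value: str) -> str:
    """Hypothetical helper: return value unchanged if it parses as a UUID."""
    if value.startswith("wrkspc_"):
        raise ValueError("this is a workspace ID, not a compartment ID")
    uuid.UUID(value)  # raises ValueError if value is not a UUID
    return value


# Placeholder values, not real IDs.
for candidate in ("123e4567-e89b-12d3-a456-426614174000", "wrkspc_example"):
    try:
        print("ok:", require_compartment_id(candidate))
    except ValueError as error:
        print("rejected:", error)
```

The check covers format only. It can't confirm that a UUID belongs to one of your workspaces.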

## How your key is tied to your organization

Your key carries your Anthropic organization ID, which ties the key to your organization. Depending on your KMS, the ID goes in a key policy condition, a label, or a tag. [Your setup page](https://platform.claude.com/docs/en/manage-claude/cmek#set-it-up) shows where. On Claude Platform and Claude Enterprise, a key shared between organizations carries each organization’s ID.

A key without the ID fails Anthropic’s check when you click **Verify** (**Add** on Claude Enterprise).

On Claude Platform on AWS, the [key policy](https://platform.claude.com/docs/en/manage-claude/cmek-claude-platform-on-aws#prepare-the-key-policy) names your AWS account instead of your organization ID.
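
These rules reduce to asking whether the key names the right ID. The sketch below assumes you have already collected the IDs from the policy, labels, or tags into a set. The function, the product strings, and the sample IDs are hypothetical, and this is not the check Anthropic runs.

```python
from typing import Optional


def names_expected_id(
    ids_on_key: set[str],
    product: str,
    organization_id: str,
    aws_account_id: Optional[str] = None,
) -> bool:
    """Hypothetical check: does the key name the ID this product expects?"""
    if product == "claude-platform-on-aws":  # hypothetical product string
        expected = aws_account_id  # the policy names the AWS account instead
    else:
        expected = organization_id
    return expected is not None and expected in ids_on_key


# Placeholder IDs. A shared key carries the ID of each organization.
shared_key = {"org-a", "org-b"}
print(names_expected_id(shared_key, "claude-platform", "org-b"))  # True
print(names_expected_id(shared_key, "claude-enterprise", "org-c"))  # False
```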

## Where your key lives

Your key lives in AWS KMS, Google Cloud KMS, or Azure Key Vault. Your provider might charge for it.

On Claude Platform and Claude Enterprise, Anthropic processes all encryption operations in US regions. Your key can be outside the US, at some cost in latency. [Each setup page](https://platform.claude.com/docs/en/manage-claude/cmek#set-it-up) names the lowest-latency regions.

## When your key takes effect

Your key protects only data written after it takes effect. Existing data (prior chats, files, and sessions) stays under Anthropic’s key and isn’t re-encrypted.

On Claude Platform and Claude Platform on AWS, a key attached to a workspace before its first request takes effect with that request. In a workspace that’s already in use, your key can take up to a day to take effect, and data written in the meantime stays under Anthropic’s key. That’s why Anthropic recommends attaching your key to a new workspace.
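
These timing rules can be sketched as a function of when data was written. `protecting_key` and its return labels are hypothetical. The sketch assumes you know only the time you attached the key, so it reports `"either"` for the one-day window in a workspace already in use.

```python
from datetime import datetime, timedelta, timezone

MAX_DELAY = timedelta(days=1)  # upper bound for a workspace already in use


def protecting_key(
    written_at: datetime, attached_at: datetime, was_in_use: bool
) -> str:
    """Hypothetical helper: whose key protects data written at written_at?"""
    if written_at < attached_at:
        return "anthropic"  # existing data is not re-encrypted
    if not was_in_use:
        return "customer"  # takes effect with the first request
    if written_at >= attached_at + MAX_DELAY:
        return "customer"  # the delay window has passed
    # Assumption: the exact switchover time inside the window is unknown.
    return "either"


attached = datetime(2025, 1, 1, tzinfo=timezone.utc)  # placeholder date
two_hours_later = attached + timedelta(hours=2)
print(protecting_key(two_hours_later, attached, was_in_use=False))  # customer
print(protecting_key(two_hours_later, attached, was_in_use=True))  # either
```

A new workspace never reaches the `"either"` branch.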

## What you can see

Your cloud’s audit log can record every operation Anthropic performs with your key. If you have to turn that logging on yourself, your setup page lists it as a prerequisite. In AWS CloudTrail, some entries are [expected errors](https://platform.claude.com/docs/en/manage-claude/cmek-troubleshooting#cloudtrail).
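
As one way to review those entries, this minimal sketch tallies KMS events in a CloudTrail log file by operation and outcome. `summarize_kms_events` is a hypothetical helper. The sample records are hand-written placeholders trimmed to the fields the code reads, so the operations and error code in them are assumptions, not a list of what Anthropic calls.

```python
import json
from collections import Counter


def summarize_kms_events(log_json: str) -> Counter:
    """Hypothetical helper: count KMS events by (eventName, outcome)."""
    counts: Counter = Counter()
    for record in json.loads(log_json)["Records"]:
        if record.get("eventSource") != "kms.amazonaws.com":
            continue  # skip events from other AWS services
        # Treat a record with no errorCode as a successful call.
        counts[(record["eventName"], record.get("errorCode", "ok"))] += 1
    return counts


# Placeholder records, not real log output.
sample = json.dumps({"Records": [
    {"eventSource": "kms.amazonaws.com", "eventName": "Encrypt"},
    {"eventSource": "kms.amazonaws.com", "eventName": "Decrypt"},
    {"eventSource": "kms.amazonaws.com", "eventName": "Decrypt"},
    {"eventSource": "kms.amazonaws.com", "eventName": "Decrypt",
     "errorCode": "AccessDenied"},
    {"eventSource": "s3.amazonaws.com", "eventName": "ListBuckets"},
]})

summary = summarize_kms_events(sample)
for (operation, outcome), count in sorted(summary.items()):
    print(operation, outcome, count)
```

The tally covers every KMS event in the file, so narrow it to your CMEK key if the account has other keys.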

Changes to your CMEK configuration appear in the [Compliance API Activity Feed](https://platform.claude.com/docs/en/manage-claude/compliance-activity-feed). Key operations, such as wraps and unwraps, don’t.

## Latency and standards

Each wrap or unwrap is a round trip to your KMS, which can add a little latency to reading and writing stored data. For cryptographic standards such as FIPS, see the CMEK whitepaper in the [Trust Center](https://trust.anthropic.com/resources).
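
For a rough sense of scale, the added time is about the number of KMS calls multiplied by the round-trip time. This sketch assumes the calls run one after another. `added_latency_ms`, the call count, and the round-trip times are hypothetical placeholders, not measurements.

```python
def added_latency_ms(kms_calls: int, round_trip_ms: int) -> int:
    """Hypothetical estimate. Assumption: calls are sequential, not parallel."""
    return kms_calls * round_trip_ms


# Placeholder round-trip times in milliseconds, not measured values.
round_trips = {"nearby region": 10, "distant region": 120}
estimates = {
    region: added_latency_ms(kms_calls=2, round_trip_ms=rtt)
    for region, rtt in round_trips.items()
}
print(estimates)  # {'nearby region': 20, 'distant region': 240}
```

Under this assumption, the cost grows in step with the round-trip time, so the region you choose for your key matters.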

Next, read [what each key action does](https://platform.claude.com/docs/en/manage-claude/cmek-key-lifecycle#what-each-action-does).