---
title: What CMEK covers on Claude Enterprise
url: https://platform.claude.com/docs/en/manage-claude/cmek-coverage-claude-enterprise
description: Look up which Claude Enterprise data your key encrypts, what turns off or changes, and what stays under Anthropic's key.
---

For Claude Platform, see [What CMEK covers on Claude Platform](https://platform.claude.com/docs/en/manage-claude/cmek-coverage-claude-platform).

## Encrypted with your key

* Chat content, including skills and plugins. Skills that your connectors provide have two exceptions: cached skill lists and saved skill approvals. See [Encrypted with Anthropic’s key](https://platform.claude.com/docs/en/manage-claude/cmek-coverage-claude-enterprise#encrypted-with-anthropics-key).

* Chat attachments and project attachments.

* Artifact content in conversations and the **Artifacts** tab. For the standalone Claude Design app, see [Encrypted with Anthropic’s key](https://platform.claude.com/docs/en/manage-claude/cmek-coverage-claude-enterprise#encrypted-with-anthropics-key). Artifact content includes these types:

  * Claude Design
  * Claude Slides
  * Claude Docs
  * Claude Data
  * Claude Motion
  * Claude Sheets
  * Claude Whiteboards
  * Design systems, which are in beta

* Claude Code on the CLI, including message content.

* Cowork in Claude Desktop.

* Chats in the unified Claude experience on the web, in Claude Desktop, and in the mobile apps. The unified Claude experience brings chat and Cowork together.

* Office agents, including Claude for Outlook.

* Scheduled tasks in the unified Claude experience: each task’s name and instructions, and the content of its runs.

* Claude in Chrome.

* Claude Science, which is in beta.

* Plugin versions in the [Plugins API](https://platform.claude.com/docs/en/manage-claude/plugins-api#customer-managed-encryption-keys): each version’s display name, description, version number, release notes, files, and list of components, such as its skills and commands.

* Compliance API [local session transcripts](https://platform.claude.com/docs/en/manage-claude/compliance-sessions#retrieve-local-sessions) from sessions on users’ machines. If your key can’t be used, the messages endpoint returns [503 Service Unavailable](https://platform.claude.com/docs/en/manage-claude/compliance-errors#local-sessions-temporarily-unavailable) instead of transcript content. Session metadata is still listed.

* [Comments on Security posture attestations](https://platform.claude.com/docs/en/manage-claude/compliance-security-posture/attestation-retention#data-handling-settings), but not the rest of each attestation.

* Backups and snapshots, which inherit the key.
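
An export job for local session transcripts can list a session's metadata and still get a 503 for its content. The following minimal sketch shows one way to handle that case. The `export_transcripts` function and the `fetch_messages` callable are hypothetical: `fetch_messages` stands in for your own call to the messages endpoint and is assumed to return the HTTP status code and the parsed messages.

```python
from typing import Callable

# Assumption: a hypothetical wrapper around your HTTP call to the messages
# endpoint. It takes a session ID and returns (status code, messages).
FetchMessages = Callable[[str], tuple[int, list[dict]]]


def export_transcripts(
    session_ids: list[str], fetch_messages: FetchMessages
) -> tuple[dict[str, list[dict]], list[str]]:
    """Return the fetched transcripts and the session IDs to retry later."""
    transcripts: dict[str, list[dict]] = {}
    retry_later: list[str] = []
    for session_id in session_ids:
        status, messages = fetch_messages(session_id)
        if status == 200:
            transcripts[session_id] = messages
        elif status == 503:
            # The session is listed, but its content isn't available now,
            # for example because the key can't be used. Queue it for retry.
            retry_later.append(session_id)
        else:
            # Surface any other status instead of silently skipping the session.
            raise RuntimeError(f"Unexpected status {status} for {session_id}")
    return transcripts, retry_later
```

Keeping the 503 sessions in a separate list stops the job from recording them as empty transcripts.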

## Turned off or changed

Beta and research preview features might not be covered by customer-managed encryption keys (CMEK) and can break in CMEK organizations.

The following table isn’t exhaustive. Review it with your team before you set up CMEK.

| Feature | What people see |
| ----- | ----- |
| Claude Code on the web | Off. Members can’t start new sessions, even if an owner turns the product on. |
| Claude Code Desktop | Off by default. An owner can turn Claude Code Desktop on for local sessions on the [Claude Code](https://claude.ai/admin-settings/claude-code) page under **Organization settings** in claude.ai. |
| [Code Review](https://code.claude.com/docs/en/code-review) | Off. Code Review doesn’t run on pull requests. |
| Artifact publishing and sharing | Changed. Artifacts can be shared within your organization, but not publicly. |
| Analytics: skills and connectors | Changed. Admin analytics for skills and connectors don’t include usage in chat, including chat in the unified Claude experience. They also hide the names of custom connectors and replace the names of custom skills and custom plugins with a placeholder. These changes apply in the claude.ai analytics dashboard and through the [Claude Enterprise Analytics API](https://platform.claude.com/docs/en/manage-claude/analytics-api). |
| Response ratings: thumbs up and thumbs down | Off. Members can’t rate Claude’s responses. |
| [Skill and plugin security scanning](https://platform.claude.com/docs/en/agents-and-tools/agent-skills/enterprise#skill-content-scanning) | Off. You can’t turn the setting on, and skills and plugins are installed without a scan. |
| [OpenTelemetry export](https://support.claude.com/en/articles/14477985-monitor-claude-cowork-activity-with-opentelemetry) from Cowork sessions in the cloud | Off. In the unified Claude experience, this includes cloud runs of scheduled tasks and the part of a chat that runs in the cloud. |
| Computer access | Off. You can’t turn on this setting, which lets Claude use a member’s computer in cloud runs of scheduled tasks and in chats on the web or in the mobile apps. The setting doesn’t govern chats in Claude Desktop on that computer. Claude in Chrome, which lets Claude use a member’s browser, has its own setting. You reach it from the [Claude in Chrome](https://claude.ai/admin-settings/browser-extension) item under **Organization settings** in claude.ai. |
| Claude in Slack | Off. Claude declines requests, even if an admin turns the product on. |
| Analytics: smart reports and contribution metrics | Off, regardless of your organization’s settings. This applies to [Claude smart reports](https://claude.ai/analytics/insights) and to [Claude Code contribution metrics](https://claude.ai/analytics/claude-code) from GitHub. Contribution metrics are in beta. |
| Claude Security (beta) | Off, regardless of your organization’s settings. |

## Encrypted with Anthropic’s key

This data isn’t encrypted with your key. The features that store it stay available, except the standalone Claude Design app, which is retired. You can turn off some of these features in **Settings**.

| Data | Details |
| ----- | ----- |
| Existing data before key setup | Data written before [your key takes effect](https://platform.claude.com/docs/en/manage-claude/cmek-how-it-works#when-your-key-takes-effect). |
| Search indexes from before key setup | Content indexed before your key takes effect stays under Anthropic’s key until it’s updated or deleted. Revoking your key doesn’t lock it. See [Search and your key](https://platform.claude.com/docs/en/manage-claude/cmek-coverage-claude-enterprise#search-and-your-key). |
| Standalone Claude Design app (retired) | Data from the standalone Claude Design app at claude.ai/design might not be encrypted with your key. For what happens to that data, see [Move from standalone Claude Design to Claude](https://support.claude.com/en/articles/17440474-move-from-standalone-claude-design-to-claude). Claude Design content in conversations and the **Artifacts** tab is encrypted with your key, as listed in [Encrypted with your key](https://platform.claude.com/docs/en/manage-claude/cmek-coverage-claude-enterprise#encrypted-with-your-key). |
| Personal preferences and Cowork Global instructions | Cowork **Global instructions** and the **Instructions for Claude** section of [Personal preferences](https://claude.ai/new#settings/account). These are set at the account level and shared across all of a user’s organizations. |
| Account data for users in your organization | Includes names, email addresses, profile pictures, and device names. |
| Cached lists of skills from connectors | If an owner [turns on skills from connectors](https://code.claude.com/docs/en/mcp#turn-on-skills-for-an-organization), Anthropic caches each connector’s list of skills. The list holds each skill’s frontmatter, such as its name and description, and the paths, sizes, and hashes of its files. |
| Saved approvals for skills from connectors | If skills from connectors are on, a user can select **Always allow** to let Claude load one. Anthropic saves that choice for the user, with the connector’s ID and the skill’s name and version. |
| Preserved records | Anthropic can preserve specific records [in three narrow cases](https://platform.claude.com/docs/en/manage-claude/cmek-data-retention#limited-preservation-outside-your-key). |
| Search terms in request URLs | [Some searches](https://platform.claude.com/docs/en/manage-claude/cmek-coverage-claude-enterprise#search-and-your-key) send the typed terms in the request URL, so they might be recorded in logs outside your key. |
| Claude Code telemetry | When Claude Code connects through an LLM gateway or proxy (a custom `ANTHROPIC_BASE_URL`), CMEK doesn’t apply to Claude Code’s operational telemetry. To turn this telemetry off, set the `DISABLE_TELEMETRY` environment variable to `1`, as described in [Telemetry services](https://code.claude.com/docs/en/data-usage#telemetry-services) in the Claude Code documentation. |
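
If you start Claude Code from a wrapper script, you can apply the telemetry rule from the table automatically. This is a minimal sketch. The `claude_code_env` helper is hypothetical, and it assumes that any non-empty `ANTHROPIC_BASE_URL` in the environment points to a gateway or proxy.

```python
from collections.abc import Mapping


def claude_code_env(base: Mapping[str, str]) -> dict[str, str]:
    """Hypothetical helper: build the environment for a Claude Code process."""
    # Copy the mapping so the caller's environment is left unchanged.
    env = dict(base)
    # Assumption: any non-empty value means a gateway or proxy is in use.
    if env.get("ANTHROPIC_BASE_URL"):
        env["DISABLE_TELEMETRY"] = "1"
    return env
```

Pass `os.environ` to the helper and hand the result to the `env` argument of `subprocess.run` when you start Claude Code. The helper sees only the mapping you give it, so it misses a base URL that is configured somewhere else.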

### Search and your key

Your key takes effect up to a day after you add it. Chats and project files added or updated after the key takes effect are indexed under your key.

The following content might be missing from search until it’s next updated:

* Content added on the day you add your key.
* Content added between key setup and December 10, 2026, if you added your key before that date.
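
These two cases reduce to a date check that you could run against your own inventory of content. The following is a minimal sketch. The `might_be_missing` function is hypothetical. It assumes the content hasn’t been updated since it was added, and it counts December 10, 2026 itself as part of the window, which errs toward flagging too much.

```python
from datetime import date

CUTOFF = date(2026, 12, 10)


def might_be_missing(added: date, key_added: date) -> bool:
    """Hypothetical check: might this content be missing from search?

    Assumption: the content hasn't been updated since it was added.
    """
    # Case 1: added on the same day as the key.
    if added == key_added:
        return True
    # Case 2: the key predates the cutoff, and the content was added between
    # key setup and the cutoff. Assumption: the cutoff day is included.
    return key_added < CUTOFF and key_added <= added <= CUTOFF
```

For example, with a key added on November 1, 2026, the check flags content added on November 20 but not content added on December 15.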

Cowork sessions in the cloud, including cloud runs of scheduled tasks, aren’t indexed, so search matches only their titles.

Searches that send the typed terms in the request URL include:

* Search boxes on the web and in the apps that look up items such as projects, artifacts, or members by name. This includes the search panel in the mobile apps’ side menu.
* Chat search in Claude for iOS earlier than 1.260916 and Claude for Android earlier than 1.261123. Update those apps to keep chat search terms out of the URL.
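
If you have a list of installed app versions, for example from your device management tool, you can compare it with these minimums to find devices that need the update. This is a minimal sketch. The `needs_update` function and the `"ios"` and `"android"` keys are hypothetical, and the code assumes that versions are dot-separated integers.

```python
# Earliest versions that keep chat search terms out of the URL.
# The platform keys are hypothetical labels for this sketch.
MIN_VERSIONS = {"ios": "1.260916", "android": "1.261123"}


def parse_version(version: str) -> tuple[int, ...]:
    # Assumption: versions are dot-separated integers, such as "1.260916".
    return tuple(int(part) for part in version.split("."))


def needs_update(platform: str, installed: str) -> bool:
    """Return True if the installed app is earlier than the minimum version."""
    # Tuples compare part by part, so each number is compared numerically.
    return parse_version(installed) < parse_version(MIN_VERSIONS[platform])
```

Comparing integer parts avoids the errors of a plain string comparison, which sorts `"1.99"` after `"1.260916"`.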