---
title: What CMEK covers on Claude Platform
url: https://platform.claude.com/docs/en/manage-claude/cmek-coverage-claude-platform
description: Look up which Claude Platform data your key encrypts, what turns off or changes, and what stays under Anthropic's key.
---

For Claude Enterprise, see [What CMEK covers on Claude Enterprise](https://platform.claude.com/docs/en/manage-claude/cmek-coverage-claude-enterprise).

## Encrypted with your key

* Message content.
* Files and attachments, whether sent inline with a request or uploaded with the Files API.
* MCP and tool configuration.
* [Claude Managed Agents](https://platform.claude.com/docs/en/managed-agents/overview) (beta) data, including agent configurations, environments, webhooks, sessions and their events, [memory stores](https://platform.claude.com/docs/en/managed-agents/memory) (beta) and their memories and memory versions, and [dreams](https://platform.claude.com/docs/en/managed-agents/dreams) (research preview).
* [Organization webhooks](https://platform.claude.com/docs/en/manage-claude/organization-webhooks#if-your-default-workspace-uses-an-encryption-key) (beta): endpoint names, descriptions, and signing secrets, if your [Default Workspace](https://platform.claude.com/docs/en/manage-claude/workspaces#how-workspaces-work) uses a key.
* Batch API and Skills API data stored at rest.
* Tool data stored at rest by web search, web fetch, code execution, bash, text editor, MCP connector (beta), structured outputs, advisor tool (beta), computer use, browser use, and context management (beta).
* Backups and snapshots, which inherit the key.
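
Organization webhooks are split between two keys, depending on the field and on whether your Default Workspace uses a key. The following is a minimal sketch of that rule, combining this list with the webhook row under **Encrypted with Anthropic’s key**. The `Key` enum and the function are hypothetical, not part of the API. The field names are the ones in the API’s organization webhook endpoint response. When the Default Workspace has no key, no field is encrypted with your key.

```python
from enum import Enum


class Key(Enum):
    """Hypothetical labels for the key that encrypts a field."""

    CUSTOMER = "your key"
    ANTHROPIC = "Anthropic's key"


# Field names from the organization webhook endpoint response.
CUSTOMER_KEY_FIELDS = frozenset({"name", "description", "signing_secret"})


def webhook_field_key(field: str, default_workspace_uses_key: bool) -> Key:
    """Return the key expected to encrypt an organization webhook field."""
    # Names, descriptions, and signing secrets use your key only when the
    # Default Workspace has one.
    if default_workspace_uses_key and field in CUSTOMER_KEY_FIELDS:
        return Key.CUSTOMER
    # Every other field, such as the endpoint URL, uses Anthropic's key.
    # When the Default Workspace has no key, no field uses your key.
    return Key.ANTHROPIC
```

Because the endpoint URL isn’t one of the three covered fields, anything you put in it stays under Anthropic’s key even when the Default Workspace uses yours.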

## Turned off or changed

Beta and research preview features that aren’t listed on this page might not be covered by customer-managed encryption keys (CMEK).

The following table isn’t exhaustive. Review it with your team before you set up CMEK.

| Feature | What changes |
| ----- | ----- |
| Playground in the Claude Console | **History** and **Share** are turned off in a workspace that uses your key. New prompts and responses aren’t saved in the browser. |
| Structured outputs, including `strict: true` on tools, with Claude Fable or Claude Mythos models | Turned off in CMEK organizations. With other models, data that structured outputs store at rest is [encrypted with your key](https://platform.claude.com/docs/en/manage-claude/cmek-coverage-claude-platform#encrypted-with-your-key). |
| [Organization webhooks](https://platform.claude.com/docs/en/manage-claude/organization-webhooks#if-your-default-workspace-uses-an-encryption-key) (beta) | Remain available on the Claude API. During any period when Anthropic can’t use your Default Workspace’s key, organization webhook endpoints that depend on that key lose their events. |
| Zero data retention (ZDR) | You can attach a key only to a workspace with **Standard data retention** (30 days) or one that uses [Enterprise Frontier Safeguards](https://platform.claude.com/docs/en/manage-claude/enterprise-frontier-safeguards/overview) (beta), so a ZDR workspace that doesn’t use Enterprise Frontier Safeguards doesn’t qualify. See [CMEK, data retention, and ZDR](https://platform.claude.com/docs/en/manage-claude/cmek-data-retention). |
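
The retention and structured outputs rows can be written as checks to run during your team’s review. This is a minimal sketch, not an API call: the `Workspace` class, both functions, the retention labels, and the model family labels are all hypothetical names for illustration. It covers only these two rows.

```python
from dataclasses import dataclass


@dataclass(frozen=True)
class Workspace:
    """Hypothetical summary of a workspace's settings."""

    retention: str  # hypothetical labels, for example "standard" or "zdr"
    uses_frontier_safeguards: bool = False


# Hypothetical labels for the Claude Fable and Claude Mythos model families.
RESTRICTED_FAMILIES = frozenset({"fable", "mythos"})


def can_attach_key(workspace: Workspace) -> bool:
    """A key needs Standard data retention or Enterprise Frontier Safeguards."""
    return workspace.retention == "standard" or workspace.uses_frontier_safeguards


def structured_outputs_allowed(model_family: str, cmek_organization: bool) -> bool:
    """Return False when CMEK turns off structured outputs for this family."""
    return not (cmek_organization and model_family in RESTRICTED_FAMILIES)
```

The two checks take different inputs because the retention rule applies per workspace, whereas the structured outputs rule applies to CMEK organizations.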

## Encrypted with Anthropic’s key

The features that store this data stay available, but the data isn’t encrypted with your key. You can turn off some of these features in **Settings**.

| Data | Details |
| ----- | ----- |
| Data that existed before key setup | Data written before [your key takes effect](https://platform.claude.com/docs/en/manage-claude/cmek-how-it-works#when-your-key-takes-effect). |
| Data that isn’t at rest, and data with a time to live (TTL) shorter than 24 hours | For example, cached data. |
| Activity Feed, audit logs, and telemetry network traffic such as OpenTelemetry | Kept under Anthropic’s key so that you can maintain compliance even if your key can’t be used. |
| Claude Managed Agents (beta) [vault credential](https://platform.claude.com/docs/en/managed-agents/vaults) values, such as OAuth tokens and client secrets | Write-only and never returned in API responses. |
| [User profiles](https://platform.claude.com/docs/en/manage-claude/user-profiles) | Profile fields such as `name` and `metadata`. Don’t store sensitive personal data in profile `metadata`. |
| [Organization webhooks](https://platform.claude.com/docs/en/manage-claude/organization-webhooks#if-your-default-workspace-uses-an-encryption-key) (beta): endpoint URLs and event types | Includes every field other than the endpoint name, description, and signing secret. |
| Claude Console feedback | Ratings and comments that members choose to send with the **Feedback** option. No setting turns it off. |
| [OpenTelemetry destination](https://platform.claude.com/docs/en/manage-claude/opentelemetry/api#add-a-destination) settings, including the name, endpoint URLs, and request headers | Request header values are write-only and never returned in API responses. |
| Account data for users in your organization | Includes names, email addresses, and profile pictures. |
| Preserved records | Anthropic can preserve specific records [in three narrow cases](https://platform.claude.com/docs/en/manage-claude/cmek-data-retention#limited-preservation-outside-your-key). |
| Claude Code telemetry | When Claude Code connects through an LLM gateway or proxy (a custom `ANTHROPIC_BASE_URL`), CMEK does not apply to Claude Code’s operational telemetry. To turn this telemetry off, set the `DISABLE_TELEMETRY` environment variable to `1`, as described under [Telemetry services](https://code.claude.com/docs/en/data-usage#telemetry-services) in the Claude Code documentation. |
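
The Claude Code telemetry row comes down to two environment variables. The following is a minimal sketch of starting Claude Code through a gateway with telemetry turned off. It assumes that Claude Code is on your `PATH` as `claude`, and both helper functions are hypothetical names for illustration.

```python
import os
import subprocess
from collections.abc import Mapping
from typing import Optional


def claude_code_env(
    gateway_url: str, base: Optional[Mapping[str, str]] = None
) -> dict[str, str]:
    """Hypothetical helper: build an environment for Claude Code."""
    # Copy the base environment so the caller's variables aren't modified.
    env = dict(os.environ if base is None else base)
    # Route requests through the LLM gateway or proxy.
    env["ANTHROPIC_BASE_URL"] = gateway_url
    # CMEK doesn't apply to operational telemetry in this setup, so turn it off.
    env["DISABLE_TELEMETRY"] = "1"
    return env


def launch_claude_code(gateway_url: str) -> int:
    """Hypothetical helper: run Claude Code and return its exit code."""
    # Assumption: the Claude Code executable is on PATH as "claude".
    result = subprocess.run(["claude"], env=claude_code_env(gateway_url), check=False)
    return result.returncode
```

For example, call `launch_claude_code("https://gateway.example.com")`, replacing the placeholder URL with your gateway’s. Setting both variables in one place keeps a session started this way from using the gateway with telemetry still on.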
