---
title: Add and attach an encryption key with the Admin API
url: https://platform.claude.com/docs/en/manage-claude/cmek-admin-api
description: Create, validate, and attach a customer-managed encryption key with three Admin API calls.
---

Use the Admin API to create, validate, and attach a customer-managed encryption key (CMEK) on Claude Platform. If you use Claude Enterprise, Claude Platform on AWS, or [Claude Models on Google Cloud (Anthropic managed)](https://platform.claude.com/docs/en/build-with-claude/claude-models-on-google-cloud/anthropic-managed), [choose your setup page](https://platform.claude.com/docs/en/manage-claude/cmek#set-it-up) and follow its steps instead.

Creating an external key is the API equivalent of **Add key** in the Claude Console, and validating it is the equivalent of **Verify**.

## Before you start

* CMEK is [turned on for your organization](https://platform.claude.com/docs/en/manage-claude/cmek#availability).
* The Compliance API is on, and Anthropic has [approved your organization for Access Transparency](https://platform.claude.com/docs/en/manage-claude/access-transparency#access-transparency-with-customer-managed-keys).
* You have an [access token with the `org:admin` scope](https://platform.claude.com/docs/en/manage-claude/admin-api-keys#get-a-token-with-the-org-admin-scope).
* You’ve created your key in [AWS KMS](https://platform.claude.com/docs/en/manage-claude/cmek-aws-kms#encryption-key-setup), [Google Cloud KMS](https://platform.claude.com/docs/en/manage-claude/cmek-google-cloud-kms#encryption-key-setup), or [Azure Key Vault](https://platform.claude.com/docs/en/manage-claude/cmek-azure-key-vault#encryption-key-setup), and kept the values the setup steps tell you to copy.
* You have a workspace that [retains data](https://platform.claude.com/docs/en/manage-claude/cmek-data-retention#data-retention), ideally a new one, because [existing data stays under Anthropic’s key](https://platform.claude.com/docs/en/manage-claude/cmek-how-it-works#when-your-key-takes-effect).

## Create, validate, and attach the key

Set `ANTHROPIC_AUTH_TOKEN` to your access token, and unset `ANTHROPIC_API_KEY`. When both are set, the SDK and the `ant` CLI send the API key instead of the access token.
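
If you script these calls, a preflight check can catch this mix-up before any request goes out. This is a minimal sketch: `checkAuthEnv` is a hypothetical helper, not part of the SDK, and treating an empty `ANTHROPIC_API_KEY` as still set is a cautious assumption.

```typescript
// Hypothetical helper: list the reasons an environment might not send the access token.
function checkAuthEnv(env: Record<string, string | undefined>): string[] {
  const problems: string[] = [];
  if (!env["ANTHROPIC_AUTH_TOKEN"]) {
    problems.push("ANTHROPIC_AUTH_TOKEN is not set");
  }
  // Assumption: an empty value still counts as set, so ask for a real unset.
  if (env["ANTHROPIC_API_KEY"] !== undefined) {
    problems.push("ANTHROPIC_API_KEY is set and takes precedence over the token");
  }
  return problems;
}

// Made-up values: both variables are set, so one problem is reported.
console.log(checkAuthEnv({ ANTHROPIC_AUTH_TOKEN: "token", ANTHROPIC_API_KEY: "key" }));
```

In Node.js, pass `process.env` and stop if the returned list isn’t empty.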

<Steps>
  <Step title="Create the external key">
    <Tabs>
      <Tab title="AWS">
        Replace `<friendly-name>` with a display name and `<key-arn-from-create-key-step>` with the key ARN.

        <CodeGroup>
          ```bash cURL
          curl -sS "https://api.anthropic.com/v1/organizations/external_keys" \
            -H "authorization: Bearer $ANTHROPIC_AUTH_TOKEN" \
            -H "anthropic-version: 2026-10-21" \
            -H "content-type: application/json" \
            -d '{
              "display_name": "<friendly-name>",
              "geo": "us",
              "provider_config": {
                "type": "aws",
                "kms_arn": "<key-arn-from-create-key-step>"
              }
            }'
          ```

          ```bash CLI
          ant organization:external-keys create <<'YAML'
          display_name: "<friendly-name>"
          geo: us
          provider_config:
            type: aws
            kms_arn: "<key-arn-from-create-key-step>"
          YAML
          ```

          ```python Python
          import anthropic

          client = anthropic.Anthropic()

          external_key = client.organization.external_keys.create(
              display_name="<friendly-name>",
              geo="us",
              provider_config={"type": "aws", "kms_arn": "<key-arn-from-create-key-step>"},
          )

          print(f"id: {external_key.id}")
          print(f"display_name: {external_key.display_name}")
          ```

          ```typescript TypeScript
          import Anthropic from "@anthropic-ai/sdk";

          const client = new Anthropic();

          const externalKey = await client.organization.externalKeys.create({
            display_name: "<friendly-name>",
            geo: "us",
            provider_config: {
              type: "aws",
              kms_arn: "<key-arn-from-create-key-step>"
            }
          });

          console.log(`id: ${externalKey.id}`);
          console.log(`display_name: ${externalKey.display_name}`);
          ```

          ```csharp C#
          using Anthropic;
          using Anthropic.Models.Organization.ExternalKeys;

          AnthropicClient client = new();

          var externalKey = await client.Organization.ExternalKeys.Create(new()
          {
              DisplayName = "<friendly-name>",
              Geo = Geo.Us,
              ProviderConfig = new AwsExternalKeyConfig
              {
                  KmsArn = "<key-arn-from-create-key-step>"
              }
          });

          Console.WriteLine($"id: {externalKey.ID}");
          Console.WriteLine($"display_name: {externalKey.DisplayName}");
          ```

          ```go Go
          package main

          import (
          	"context"
          	"fmt"
          	"log"

          	"github.com/anthropics/anthropic-sdk-go/v2"
          )

          func main() {
          	client := anthropic.NewClient()

          	externalKey, err := client.Organization.ExternalKeys.New(context.Background(), anthropic.OrganizationExternalKeyNewParams{
          		DisplayName: anthropic.String("<friendly-name>"),
          		Geo:         anthropic.OrganizationExternalKeyNewParamsGeoUs,
          		ProviderConfig: anthropic.OrganizationExternalKeyNewParamsProviderConfigUnion{
          			OfAWS: &anthropic.AWSExternalKeyConfigParam{
          				KMSARN: "<key-arn-from-create-key-step>",
          			},
          		},
          	})
          	if err != nil {
          		log.Fatal(err)
          	}

          	fmt.Printf("id: %s\n", externalKey.ID)
          	fmt.Printf("display_name: %s\n", externalKey.DisplayName)
          }
          ```

          ```java Java
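          import com.anthropic.client.AnthropicClient;
          import com.anthropic.client.okhttp.AnthropicOkHttpClient;
          import com.anthropic.models.organization.externalkeys.AwsExternalKeyConfig;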
          import com.anthropic.models.organization.externalkeys.ExternalKeyCreateParams;

          void main() {
              AnthropicClient client = AnthropicOkHttpClient.fromEnv();

              var params = ExternalKeyCreateParams.builder()
                  .displayName("<friendly-name>")
                  .geo(ExternalKeyCreateParams.Geo.US)
                  .providerConfig(AwsExternalKeyConfig.builder()
                      .kmsArn("<key-arn-from-create-key-step>")
                      .build())
                  .build();
              var externalKey = client.organization().externalKeys().create(params);

              IO.println("id: " + externalKey.id());
              IO.println("display_name: " + externalKey.displayName().orElseThrow());
          }
          ```

          ```php PHP
          use Anthropic\Client;
          use Anthropic\Organization\ExternalKeys\ExternalKeyCreateParams\Geo;
          // ...

          $client = new Client();

          $externalKey = $client->organization->externalKeys->create(
              displayName: '<friendly-name>',
              geo: Geo::US,
              providerConfig: [
                  'type' => 'aws',
                  'kmsARN' => '<key-arn-from-create-key-step>',
              ],
          );

          echo "id: {$externalKey->id}\n";
          echo "display_name: {$externalKey->displayName}\n";
          ```

          ```ruby Ruby
          require "anthropic"

          client = Anthropic::Client.new

          external_key = client.organization.external_keys.create(
            display_name: "<friendly-name>",
            geo: :us,
            provider_config: {
              type: :aws,
              kms_arn: "<key-arn-from-create-key-step>"
            }
          )

          puts "id: #{external_key.id}"
          puts "display_name: #{external_key.display_name}"
          ```

          ```rust Rust
          // cargo add anthropic --features admin
          use anthropic::{
              Client,
              types::organization::external_keys::{AwsExternalKeyConfig, ExternalKeyCreateParams},
          };

          #[tokio::main]
          async fn main() -> anthropic::Result<()> {
              let client = Client::from_env()?;

              let config = AwsExternalKeyConfig::new("<key-arn-from-create-key-step>");
              let params = ExternalKeyCreateParams::new(config)
                  .display_name("<friendly-name>")
                  .geo("us");
              let external_key = client.organization().external_keys().create(params).await?;

              println!("id: {}", external_key.id);
              println!(
                  "display_name: {}",
                  external_key.display_name.as_deref().unwrap_or("none")
              );
              Ok(())
          }
          ```
        </CodeGroup>
      </Tab>

      <Tab title="Google Cloud">
        Replace `<friendly-name>` with a display name. Replace the value that starts with `projects/` with the full key resource name.
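
        The resource name has four variable parts. This sketch assembles them in the format the requests use. `gcpKeyName` and the sample values are hypothetical; if you copied the full name during setup, use that instead.

        ```typescript
        // Hypothetical helper: build the full Cloud KMS key resource name.
        function gcpKeyName(projectId: string, region: string, keyRing: string, key: string): string {
          for (const part of [projectId, region, keyRing, key]) {
            // An empty part or a stray slash would shift the path segments.
            if (part === "" || part.includes("/")) {
              throw new Error(`invalid resource name part: "${part}"`);
            }
          }
          return `projects/${projectId}/locations/${region}/keyRings/${keyRing}/cryptoKeys/${key}`;
        }

        // Made-up values for illustration.
        console.log(gcpKeyName("my-project", "my-region", "my-keyring", "my-key"));
        // projects/my-project/locations/my-region/keyRings/my-keyring/cryptoKeys/my-key
        ```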

        <CodeGroup>
          ```bash cURL
          curl -sS "https://api.anthropic.com/v1/organizations/external_keys" \
            -H "authorization: Bearer $ANTHROPIC_AUTH_TOKEN" \
            -H "anthropic-version: 2026-10-21" \
            -H "content-type: application/json" \
            -d '{
              "display_name": "<friendly-name>",
              "geo": "us",
              "provider_config": {
                "type": "gcp",
                "key_name": "projects/<your-project-id>/locations/<region>/keyRings/<your-keyring-name>/cryptoKeys/<your-key-name>"
              }
            }'
          ```

          ```bash CLI
          ant organization:external-keys create <<'YAML'
          display_name: "<friendly-name>"
          geo: us
          provider_config:
            type: gcp
            key_name: "projects/<your-project-id>/locations/<region>/keyRings/<your-keyring-name>/cryptoKeys/<your-key-name>"
          YAML
          ```

          ```python Python
          import anthropic

          client = anthropic.Anthropic()

          external_key = client.organization.external_keys.create(
              display_name="<friendly-name>",
              geo="us",
              provider_config={
                  "type": "gcp",
                  "key_name": "projects/<your-project-id>/locations/<region>/keyRings/<your-keyring-name>/cryptoKeys/<your-key-name>",
              },
          )

          print(f"id: {external_key.id}")
          print(f"display_name: {external_key.display_name}")
          ```

          ```typescript TypeScript
          import Anthropic from "@anthropic-ai/sdk";

          const client = new Anthropic();

          const externalKey = await client.organization.externalKeys.create({
            display_name: "<friendly-name>",
            geo: "us",
            provider_config: {
              type: "gcp",
              key_name:
                "projects/<your-project-id>/locations/<region>/keyRings/<your-keyring-name>/cryptoKeys/<your-key-name>"
            }
          });

          console.log(`id: ${externalKey.id}`);
          console.log(`display_name: ${externalKey.display_name}`);
          ```

          ```csharp C#
          using Anthropic;
          using Anthropic.Models.Organization.ExternalKeys;

          AnthropicClient client = new();

          var externalKey = await client.Organization.ExternalKeys.Create(new()
          {
              DisplayName = "<friendly-name>",
              Geo = Geo.Us,
              ProviderConfig = new GcpExternalKeyConfig
              {
                  KeyName = "projects/<your-project-id>/locations/<region>/keyRings/<your-keyring-name>/cryptoKeys/<your-key-name>"
              }
          });

          Console.WriteLine($"id: {externalKey.ID}");
          Console.WriteLine($"display_name: {externalKey.DisplayName}");
          ```

          ```go Go
          package main

          import (
          	"context"
          	"fmt"
          	"log"

          	"github.com/anthropics/anthropic-sdk-go/v2"
          )

          func main() {
          	client := anthropic.NewClient()

          	externalKey, err := client.Organization.ExternalKeys.New(context.Background(), anthropic.OrganizationExternalKeyNewParams{
          		DisplayName: anthropic.String("<friendly-name>"),
          		Geo:         anthropic.OrganizationExternalKeyNewParamsGeoUs,
          		ProviderConfig: anthropic.OrganizationExternalKeyNewParamsProviderConfigUnion{
          			OfGCP: &anthropic.GCPExternalKeyConfigParam{
          				KeyName: "projects/<your-project-id>/locations/<region>/keyRings/<your-keyring-name>/cryptoKeys/<your-key-name>",
          			},
          		},
          	})
          	if err != nil {
          		log.Fatal(err)
          	}

          	fmt.Printf("id: %s\n", externalKey.ID)
          	fmt.Printf("display_name: %s\n", externalKey.DisplayName)
          }
          ```

          ```java Java
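          import com.anthropic.client.AnthropicClient;
          import com.anthropic.client.okhttp.AnthropicOkHttpClient;
          import com.anthropic.models.organization.externalkeys.ExternalKeyCreateParams;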

          void main() {
              AnthropicClient client = AnthropicOkHttpClient.fromEnv();

              var params = ExternalKeyCreateParams.builder()
                  .displayName("<friendly-name>")
                  .geo(ExternalKeyCreateParams.Geo.US)
                  .gcpProviderConfig("projects/<your-project-id>/locations/<region>/keyRings/<your-keyring-name>/cryptoKeys/<your-key-name>")
                  .build();
              var externalKey = client.organization().externalKeys().create(params);

              IO.println("id: " + externalKey.id());
              IO.println("display_name: " + externalKey.displayName().orElseThrow());
          }
          ```

          ```php PHP
          use Anthropic\Client;
          use Anthropic\Organization\ExternalKeys\ExternalKeyCreateParams\Geo;
          // ...

          $client = new Client();

          $externalKey = $client->organization->externalKeys->create(
              displayName: '<friendly-name>',
              geo: Geo::US,
              providerConfig: [
                  'type' => 'gcp',
                  'keyName' => 'projects/<your-project-id>/locations/<region>/keyRings/<your-keyring-name>/cryptoKeys/<your-key-name>',
              ],
          );

          echo "id: {$externalKey->id}\n";
          echo "display_name: {$externalKey->displayName}\n";
          ```

          ```ruby Ruby
          require "anthropic"

          client = Anthropic::Client.new

          external_key = client.organization.external_keys.create(
            display_name: "<friendly-name>",
            geo: :us,
            provider_config: {
              type: :gcp,
              key_name: "projects/<your-project-id>/locations/<region>/keyRings/<your-keyring-name>/cryptoKeys/<your-key-name>"
            }
          )

          puts "id: #{external_key.id}"
          puts "display_name: #{external_key.display_name}"
          ```

          ```rust Rust
          // cargo add anthropic --features admin
          use anthropic::{
              Client,
              types::organization::external_keys::{ExternalKeyCreateParams, GcpExternalKeyConfig},
          };

          #[tokio::main]
          async fn main() -> anthropic::Result<()> {
              let client = Client::from_env()?;

              let config = GcpExternalKeyConfig::new(
                  "projects/<your-project-id>/locations/<region>\
                   /keyRings/<your-keyring-name>/cryptoKeys/<your-key-name>",
              );
              let params = ExternalKeyCreateParams::new(config)
                  .display_name("<friendly-name>")
                  .geo("us");
              let external_key = client.organization().external_keys().create(params).await?;

              println!("id: {}", external_key.id);
              println!(
                  "display_name: {}",
                  external_key.display_name.as_deref().unwrap_or("none")
              );
              Ok(())
          }
          ```
        </CodeGroup>
      </Tab>

      <Tab title="Azure">
        Replace the placeholders:

        * `<friendly-name>`: a display name
        * `https://<your-vault-name>.vault.azure.net/`: the vault URI
        * `<your-key-name>`: the key name
        * `<your-tenant-id>`: the vault’s tenant ID
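
        This sketch shows how the vault, key, and tenant values map onto `provider_config`, and rejects any placeholder left unreplaced. `azureProviderConfig` and the sample values are hypothetical, and it assumes your vault URI follows the `vault.azure.net` pattern shown on this page.

        ```typescript
        interface AzureProviderConfig {
          type: "azure";
          vault_uri: string;
          key_name: string;
          tenant_id: string;
        }

        // Hypothetical helper: build provider_config for an Azure Key Vault key.
        function azureProviderConfig(vaultName: string, keyName: string, tenantId: string): AzureProviderConfig {
          for (const value of [vaultName, keyName, tenantId]) {
            // Angle brackets suggest a placeholder was not replaced.
            if (value === "" || /[<>]/.test(value)) {
              throw new Error(`replace the placeholder: "${value}"`);
            }
          }
          return {
            type: "azure",
            // Assumption: the vault URI uses the vault.azure.net suffix.
            vault_uri: `https://${vaultName}.vault.azure.net/`,
            key_name: keyName,
            tenant_id: tenantId
          };
        }

        // Made-up values for illustration.
        console.log(azureProviderConfig("my-vault", "my-key", "my-tenant").vault_uri);
        // https://my-vault.vault.azure.net/
        ```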

        <CodeGroup>
          ```bash cURL
          curl -sS "https://api.anthropic.com/v1/organizations/external_keys" \
            -H "authorization: Bearer $ANTHROPIC_AUTH_TOKEN" \
            -H "anthropic-version: 2026-10-21" \
            -H "content-type: application/json" \
            -d '{
              "display_name": "<friendly-name>",
              "geo": "us",
              "provider_config": {
                "type": "azure",
                "vault_uri": "https://<your-vault-name>.vault.azure.net/",
                "key_name": "<your-key-name>",
                "tenant_id": "<your-tenant-id>"
              }
            }'
          ```

          ```bash CLI
          ant organization:external-keys create <<'YAML'
          display_name: "<friendly-name>"
          geo: us
          provider_config:
            type: azure
            vault_uri: "https://<your-vault-name>.vault.azure.net/"
            key_name: "<your-key-name>"
            tenant_id: "<your-tenant-id>"
          YAML
          ```

          ```python Python
          import anthropic

          client = anthropic.Anthropic()

          external_key = client.organization.external_keys.create(
              display_name="<friendly-name>",
              geo="us",
              provider_config={
                  "type": "azure",
                  "vault_uri": "https://<your-vault-name>.vault.azure.net/",
                  "key_name": "<your-key-name>",
                  "tenant_id": "<your-tenant-id>",
              },
          )

          print(f"id: {external_key.id}")
          print(f"display_name: {external_key.display_name}")
          ```

          ```typescript TypeScript
          import Anthropic from "@anthropic-ai/sdk";

          const client = new Anthropic();

          const externalKey = await client.organization.externalKeys.create({
            display_name: "<friendly-name>",
            geo: "us",
            provider_config: {
              type: "azure",
              vault_uri: "https://<your-vault-name>.vault.azure.net/",
              key_name: "<your-key-name>",
              tenant_id: "<your-tenant-id>"
            }
          });

          console.log(`id: ${externalKey.id}`);
          console.log(`display_name: ${externalKey.display_name}`);
          ```

          ```csharp C#
          using Anthropic;
          using Anthropic.Models.Organization.ExternalKeys;

          AnthropicClient client = new();

          var externalKey = await client.Organization.ExternalKeys.Create(new()
          {
              DisplayName = "<friendly-name>",
              Geo = Geo.Us,
              ProviderConfig = new AzureExternalKeyConfigParam
              {
                  VaultUri = "https://<your-vault-name>.vault.azure.net/",
                  KeyName = "<your-key-name>",
                  TenantID = "<your-tenant-id>"
              }
          });

          Console.WriteLine($"id: {externalKey.ID}");
          Console.WriteLine($"display_name: {externalKey.DisplayName}");
          ```

          ```go Go
          package main

          import (
          	"context"
          	"fmt"
          	"log"

          	"github.com/anthropics/anthropic-sdk-go/v2"
          )

          func main() {
          	client := anthropic.NewClient()

          	externalKey, err := client.Organization.ExternalKeys.New(context.Background(), anthropic.OrganizationExternalKeyNewParams{
          		DisplayName: anthropic.String("<friendly-name>"),
          		Geo:         anthropic.OrganizationExternalKeyNewParamsGeoUs,
          		ProviderConfig: anthropic.OrganizationExternalKeyNewParamsProviderConfigUnion{
          			OfAzure: &anthropic.AzureExternalKeyConfigParam{
          				VaultURI: "https://<your-vault-name>.vault.azure.net/",
          				KeyName:  "<your-key-name>",
          				TenantID: "<your-tenant-id>",
          			},
          		},
          	})
          	if err != nil {
          		log.Fatal(err)
          	}

          	fmt.Printf("id: %s\n", externalKey.ID)
          	fmt.Printf("display_name: %s\n", externalKey.DisplayName)
          }
          ```

          ```java Java
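          import com.anthropic.client.AnthropicClient;
          import com.anthropic.client.okhttp.AnthropicOkHttpClient;
          import com.anthropic.models.organization.externalkeys.AzureExternalKeyConfigParam;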
          import com.anthropic.models.organization.externalkeys.ExternalKeyCreateParams;

          void main() {
              AnthropicClient client = AnthropicOkHttpClient.fromEnv();

              var params = ExternalKeyCreateParams.builder()
                  .displayName("<friendly-name>")
                  .geo(ExternalKeyCreateParams.Geo.US)
                  .providerConfig(AzureExternalKeyConfigParam.builder()
                      .vaultUri("https://<your-vault-name>.vault.azure.net/")
                      .keyName("<your-key-name>")
                      .tenantId("<your-tenant-id>")
                      .build())
                  .build();
              var externalKey = client.organization().externalKeys().create(params);

              IO.println("id: " + externalKey.id());
              IO.println("display_name: " + externalKey.displayName().orElseThrow());
          }
          ```

          ```php PHP
          use Anthropic\Client;
          use Anthropic\Organization\ExternalKeys\ExternalKeyCreateParams\Geo;
          // ...

          $client = new Client();

          $externalKey = $client->organization->externalKeys->create(
              displayName: '<friendly-name>',
              geo: Geo::US,
              providerConfig: [
                  'type' => 'azure',
                  'vaultURI' => 'https://<your-vault-name>.vault.azure.net/',
                  'keyName' => '<your-key-name>',
                  'tenantID' => '<your-tenant-id>',
              ],
          );

          echo "id: {$externalKey->id}\n";
          echo "display_name: {$externalKey->displayName}\n";
          ```

          ```ruby Ruby
          require "anthropic"

          client = Anthropic::Client.new

          external_key = client.organization.external_keys.create(
            display_name: "<friendly-name>",
            geo: :us,
            provider_config: {
              type: :azure,
              vault_uri: "https://<your-vault-name>.vault.azure.net/",
              key_name: "<your-key-name>",
              tenant_id: "<your-tenant-id>"
            }
          )

          puts "id: #{external_key.id}"
          puts "display_name: #{external_key.display_name}"
          ```

          ```rust Rust
          // cargo add anthropic --features admin
          use anthropic::{
              Client,
              types::organization::external_keys::{AzureExternalKeyConfigParam, ExternalKeyCreateParams},
          };

          #[tokio::main]
          async fn main() -> anthropic::Result<()> {
              let client = Client::from_env()?;

              let config = AzureExternalKeyConfigParam::builder()
                  .vault_uri("https://<your-vault-name>.vault.azure.net/")
                  .key_name("<your-key-name>")
                  .tenant_id("<your-tenant-id>")
                  .build();
              let params = ExternalKeyCreateParams::new(config)
                  .display_name("<friendly-name>")
                  .geo("us");
              let external_key = client.organization().external_keys().create(params).await?;

              println!("id: {}", external_key.id);
              println!(
                  "display_name: {}",
                  external_key.display_name.as_deref().unwrap_or("none")
              );
              Ok(())
          }
          ```
        </CodeGroup>
      </Tab>
    </Tabs>

    The `id` in the response is the external key ID. Copy it for the next two steps.

    ```json
    {
      "type": "external_key",
      "id": "ekey_<id>",
      "display_name": "<friendly-name>"
    }
    ```
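
    If you capture the raw response body in a script, check its shape before you reuse the ID. `curl -sS` doesn’t fail on an HTTP error status, so the captured body may be an error. This is a minimal sketch that relies only on the `type` and `id` fields shown above; `readExternalKeyId` and the sample ID are hypothetical.

    ```typescript
    // Hypothetical helper: pull the external key ID out of a create response body.
    function readExternalKeyId(body: string): string {
      const parsed = JSON.parse(body) as { type?: unknown; id?: unknown };
      // Anything that is not an external_key object is treated as a failed call.
      if (parsed.type !== "external_key" || typeof parsed.id !== "string") {
        throw new Error(`unexpected response: ${body}`);
      }
      return parsed.id;
    }

    // Made-up response body for illustration.
    console.log(readExternalKeyId('{"type":"external_key","id":"ekey_123","display_name":"demo"}'));
    // ekey_123
    ```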
  </Step>

  <Step title="Validate the key">
    Replace `ekey_<id>` with the external key ID.

    <CodeGroup>
      ```bash cURL
      curl -sS -X POST "https://api.anthropic.com/v1/organizations/external_keys/ekey_<id>/validate" \
        -H "authorization: Bearer $ANTHROPIC_AUTH_TOKEN" \
        -H "anthropic-version: 2026-10-21"
      ```

      ```bash CLI
      ant organization:external-keys validate --external-key-id "ekey_<id>"
      ```

      ```python Python
      import anthropic

      client = anthropic.Anthropic()

      validation = client.organization.external_keys.validate("ekey_<id>")

      print(f"status: {validation.status}")
      print(f"error: {validation.error}")
      ```

      ```typescript TypeScript
      import Anthropic from "@anthropic-ai/sdk";

      const client = new Anthropic();

      const validation = await client.organization.externalKeys.validate("ekey_<id>");

      console.log(`status: ${validation.status}`);
      console.log(`error: ${validation.error}`);
      ```

      ```csharp C#
      using Anthropic;

      AnthropicClient client = new();

      var validation = await client.Organization.ExternalKeys.Validate("ekey_<id>");

      Console.WriteLine($"status: {validation.Status.Raw()}");
      Console.WriteLine($"error: {validation.Error}");
      ```

      ```go Go
      package main

      import (
      	"context"
      	"fmt"
      	"github.com/anthropics/anthropic-sdk-go/v2"
      	"log"
      )

      func main() {
      	client := anthropic.NewClient()
      	validation, err := client.Organization.ExternalKeys.Validate(context.Background(), "ekey_<id>")
      	if err != nil {
      		log.Fatal(err)
      	}
      	fmt.Printf("status: %s\n", validation.Status)
      	fmt.Printf("error: %s\n", validation.Error)
      }
      ```

      ```java Java
      import com.anthropic.client.AnthropicClient;
      import com.anthropic.client.okhttp.AnthropicOkHttpClient;

      void main() {
          AnthropicClient client = AnthropicOkHttpClient.fromEnv();

          var validation = client.organization().externalKeys().validate("ekey_<id>");

          IO.println("status: " + validation.status().asString());
          IO.println("error: " + validation.error().orElse(""));
      }
      ```

      ```php PHP
      use Anthropic\Client;

      $client = new Client();

      $validation = $client->organization->externalKeys->validate(
          externalKeyID: 'ekey_<id>',
      );

      echo "status: {$validation->status}\n";
      echo "error: {$validation->error}\n";
      ```

      ```ruby Ruby
      require "anthropic"

      client = Anthropic::Client.new

      external_key_id = "ekey_<id>"
      validation = client.organization.external_keys.validate(external_key_id)

      puts "status: #{validation.status}"
      puts "error: #{validation.error}"
      ```

      ```rust Rust
      // cargo add anthropic --features admin
      use anthropic::Client;

      #[tokio::main]
      async fn main() -> anthropic::Result<()> {
          let client = Client::from_env()?;

          let external_keys = client.organization().external_keys();
          let validation = external_keys.validate("ekey_<id>").await?;

          println!("status: {}", validation.status);
          println!("error: {}", validation.error.as_deref().unwrap_or("none"));
          Ok(())
      }
      ```
    </CodeGroup>

    A successful response looks like this:

    ```json
    { "type": "external_key_validation", "status": "success", "error": null }
    ```

    If `status` is `failure`, the `error` field says why. See [Troubleshoot CMEK](https://platform.claude.com/docs/en/manage-claude/cmek-troubleshooting).
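
    In a script, you can stop on a failed validation so the key is never attached by accident. This minimal sketch uses the `status` and `error` fields shown above. `requireValidKey` is a hypothetical helper, and the sample error text is made up.

    ```typescript
    interface KeyValidation {
      status: string;
      error: string | null;
    }

    // Hypothetical helper: throw unless validation explicitly succeeded.
    function requireValidKey(validation: KeyValidation): void {
      // Checking for "success" also stops on any status value this script does not expect.
      if (validation.status !== "success") {
        throw new Error(`key validation failed: ${validation.error ?? "no error detail"}`);
      }
    }

    requireValidKey({ status: "success", error: null }); // returns without throwing

    try {
      requireValidKey({ status: "failure", error: "example reason" });
    } catch (err) {
      console.log((err as Error).message); // key validation failed: example reason
    }
    ```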
  </Step>

  <Step title="Attach the key to a workspace">
    <Warning>
      Attaching a key [can’t be undone](https://platform.claude.com/docs/en/manage-claude/cmek-key-lifecycle#what-each-action-does). If the key is deleted, Anthropic can’t recover the data it protects.
    </Warning>

    Replace `<workspace-id>` with the workspace ID, which starts with `wrkspc_`, and `ekey_<id>` with the external key ID.
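
    A prefix check can catch swapped or unreplaced IDs before you send the request. This is a minimal sketch based on the `wrkspc_` and `ekey_` prefixes; `checkAttachIds` and the sample IDs are hypothetical. It can’t tell whether you picked the right workspace.

    ```typescript
    // Hypothetical helper: list obvious problems with the two IDs.
    function checkAttachIds(workspaceId: string, externalKeyId: string): string[] {
      const problems: string[] = [];
      // "<" catches a placeholder such as ekey_<id> that was not replaced.
      if (!workspaceId.startsWith("wrkspc_") || workspaceId.includes("<")) {
        problems.push(`not a workspace ID: ${workspaceId}`);
      }
      if (!externalKeyId.startsWith("ekey_") || externalKeyId.includes("<")) {
        problems.push(`not an external key ID: ${externalKeyId}`);
      }
      return problems;
    }

    // Made-up IDs passed in the wrong order, so both are reported.
    console.log(checkAttachIds("ekey_123", "wrkspc_456").length); // 2
    ```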

    <CodeGroup>
      ```bash cURL
      curl -sS -X POST "https://api.anthropic.com/v1/organizations/workspaces/<workspace-id>" \
        -H "authorization: Bearer $ANTHROPIC_AUTH_TOKEN" \
        -H "anthropic-version: 2026-10-21" \
        -H "content-type: application/json" \
        -d '{
          "external_key_id": "ekey_<id>"
        }'
      ```

      ```bash CLI
      ant organization:workspaces update \
        --workspace-id "<workspace-id>" \
        --external-key-id "ekey_<id>"
      ```

      ```python Python
      import anthropic

      client = anthropic.Anthropic()

      workspace = client.organization.workspaces.update(
          "<workspace-id>", external_key_id="ekey_<id>"
      )

      print(f"id: {workspace.id}")
      print(f"external_key_id: {workspace.external_key_id}")
      ```

      ```typescript TypeScript
      import Anthropic from "@anthropic-ai/sdk";

      const client = new Anthropic();

      const workspace = await client.organization.workspaces.update("<workspace-id>", {
        external_key_id: "ekey_<id>"
      });

      console.log(`id: ${workspace.id}`);
      console.log(`external_key_id: ${workspace.external_key_id}`);
      ```

      ```csharp C#
      using Anthropic;

      AnthropicClient client = new();

      var workspace = await client.Organization.Workspaces.Update("<workspace-id>", new()
      {
          ExternalKeyID = "ekey_<id>"
      });

      Console.WriteLine($"id: {workspace.ID}");
      Console.WriteLine($"external_key_id: {workspace.ExternalKeyID}");
      ```

      ```go Go
      package main

      import (
      	"context"
      	"fmt"
      	"log"

      	"github.com/anthropics/anthropic-sdk-go/v2"
      )

      func main() {
      	client := anthropic.NewClient()

      	workspace, err := client.Organization.Workspaces.Update(
      		context.Background(),
      		"<workspace-id>",
      		anthropic.OrganizationWorkspaceUpdateParams{
      			ExternalKeyID: anthropic.String("ekey_<id>"),
      		},
      	)
      	if err != nil {
      		log.Fatal(err)
      	}

      	fmt.Printf("id: %s\n", workspace.ID)
      	fmt.Printf("external_key_id: %s\n", workspace.ExternalKeyID)
      }
      ```

      ```java Java
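      import com.anthropic.client.AnthropicClient;
      import com.anthropic.client.okhttp.AnthropicOkHttpClient;
      import com.anthropic.models.organization.workspaces.WorkspaceUpdateParams;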

      void main() {
          AnthropicClient client = AnthropicOkHttpClient.fromEnv();

          var params = WorkspaceUpdateParams.builder()
              .externalKeyId("ekey_<id>")
              .build();
          var workspace = client.organization().workspaces().update("<workspace-id>", params);

          IO.println("id: " + workspace.id());
          IO.println("external_key_id: " + workspace.externalKeyId().orElseThrow());
      }
      ```

      ```php PHP
      use Anthropic\Client;

      $client = new Client();

      $workspace = $client->organization->workspaces->update(
          workspaceID: '<workspace-id>',
          externalKeyID: 'ekey_<id>',
      );

      echo "id: {$workspace->id}\n";
      echo "external_key_id: {$workspace->externalKeyID}\n";
      ```

      ```ruby Ruby
      require "anthropic"

      client = Anthropic::Client.new

      workspace_id = "<workspace-id>"
      workspace = client.organization.workspaces.update(
        workspace_id,
        external_key_id: "ekey_<id>"
      )

      puts "id: #{workspace.id}"
      puts "external_key_id: #{workspace.external_key_id}"
      ```

      ```rust Rust
      let client = Client::from_env()?;

      let params = WorkspaceUpdateParams::new("<workspace-id>").external_key_id("ekey_<id>");
      let workspace = client.organization().workspaces().update(params).await?;

      println!("id: {}", workspace.id);
      println!(
          "external_key_id: {}",
          workspace.external_key_id.as_deref().unwrap_or("none")
      );
      ```
    </CodeGroup>

    The response shows the attached key’s ID in `external_key_id`. If the request is refused, see [Attaching or adding a key is refused](https://platform.claude.com/docs/en/manage-claude/cmek-troubleshooting#refused).
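
    To confirm the result in a script, compare that field with the ID you sent. This is a minimal sketch: `isKeyAttached` and the sample IDs are hypothetical.

    ```typescript
    interface WorkspaceResult {
      id: string;
      external_key_id?: string | null;
    }

    // Hypothetical helper: true only when the workspace reports the expected key.
    function isKeyAttached(workspace: WorkspaceResult, expectedKeyId: string): boolean {
      return workspace.external_key_id === expectedKeyId;
    }

    // Made-up IDs for illustration.
    console.log(isKeyAttached({ id: "wrkspc_456", external_key_id: "ekey_123" }, "ekey_123")); // true
    console.log(isKeyAttached({ id: "wrkspc_456", external_key_id: "ekey_789" }, "ekey_123")); // false
    ```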
  </Step>
</Steps>
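
The three steps above can be chained so that the attach call runs only after validation succeeds. This is a minimal sketch that reuses the paths, headers, and fields from the cURL examples. `makePost` and `addAndAttachKey` are hypothetical helpers, not SDK functions, and the sketch assumes a runtime with a global `fetch`, such as Node.js 18 or later.

```typescript
type Json = Record<string, unknown>;
type Post = (path: string, body?: Json) => Promise<Json>;

// Hypothetical helper: send authenticated POST requests to the Admin API.
// Assumption: a global fetch is available.
function makePost(token: string): Post {
  return async (path, body) => {
    const headers: Record<string, string> = {
      authorization: `Bearer ${token}`,
      "anthropic-version": "2026-10-21"
    };
    if (body !== undefined) {
      headers["content-type"] = "application/json";
    }
    const res = await fetch(`https://api.anthropic.com/v1/organizations${path}`, {
      method: "POST",
      headers,
      body: body === undefined ? undefined : JSON.stringify(body)
    });
    if (!res.ok) {
      throw new Error(`POST ${path} failed: ${res.status} ${await res.text()}`);
    }
    return (await res.json()) as Json;
  };
}

// Hypothetical helper: create, validate, then attach. Returns the external key ID.
async function addAndAttachKey(
  post: Post,
  displayName: string,
  providerConfig: Json,
  workspaceId: string
): Promise<string> {
  // Step 1: create the external key.
  const key = await post("/external_keys", {
    display_name: displayName,
    geo: "us",
    provider_config: providerConfig
  });
  const keyId = key["id"];
  if (typeof keyId !== "string") {
    throw new Error("create response has no id");
  }

  // Step 2: validate, and stop before the irreversible step on anything but success.
  const validation = await post(`/external_keys/${keyId}/validate`);
  if (validation["status"] !== "success") {
    throw new Error(`validation of ${keyId} failed: ${String(validation["error"])}`);
  }

  // Step 3: attach, then check that the workspace reports the same key.
  const workspace = await post(`/workspaces/${workspaceId}`, { external_key_id: keyId });
  if (workspace["external_key_id"] !== keyId) {
    throw new Error(`workspace ${workspaceId} does not report ${keyId}`);
  }
  return keyId;
}
```

Call it with `makePost` and your access token, a display name, the `provider_config` object for your cloud, and the workspace ID. Passing `post` as a parameter lets you test the ordering against a stub before you run it on a real workspace. The validation error includes the key ID, so you can fix the problem and validate the same key again.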