---
title: Limit an AWS KMS key to specific workspaces
url: https://platform.claude.com/docs/en/manage-claude/cmek-aws-kms-workspaces
description: Add a key policy condition that names the workspaces allowed to use your AWS KMS key.
---

The [key policy from setup](https://platform.claude.com/docs/en/manage-claude/cmek-aws-kms#key-policy) lets every workspace in your organization use the key. To restrict it, add an optional condition that lists the allowed workspaces. A workspace that isn’t listed can’t use the key.

Add a workspace’s [compartment ID](https://platform.claude.com/docs/en/manage-claude/cmek-how-it-works#what-one-key-protects) to the policy before you [attach the key](https://platform.claude.com/docs/en/manage-claude/cmek-aws-kms#register-the-key-with-anthropic) to that workspace. For a new workspace, create it without the key, add its compartment ID to the policy, and then attach the key.

## Copy the workspace’s compartment ID

In the Claude Console, open the [Data retention](https://platform.claude.com/data-controls/retention) page and select the workspace from the dropdown menu at the top. Copy the **Compartment ID** under **Encryption key**. The [Get Workspace](https://platform.claude.com/docs/en/api/organization/workspaces/retrieve) endpoint also returns this ID as `compartment_id`.
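
If you manage several workspaces, you can read the field from a script. The following is a minimal sketch. The `compartment_id` field comes from this page; the request URL and the use of an Admin API key are assumptions to check against the Get Workspace reference. The `get_compartment_id` helper and its parameters are hypothetical.

```python
import json
import urllib.parse
import urllib.request

# Assumption: confirm this URL against the Get Workspace reference.
WORKSPACES_URL = "https://api.anthropic.com/v1/organizations/workspaces"


def get_compartment_id(workspace_id, admin_key, opener=urllib.request.urlopen):
    """Hypothetical helper: return the compartment ID of one workspace."""
    quoted_id = urllib.parse.quote(workspace_id, safe="")
    request = urllib.request.Request(
        f"{WORKSPACES_URL}/{quoted_id}",
        # Assumption: Admin API key authentication.
        headers={"x-api-key": admin_key, "anthropic-version": "2026-10-21"},
    )
    with opener(request) as response:
        workspace = json.load(response)

    # Fail loudly so an empty value never ends up in the key policy.
    compartment_id = workspace.get("compartment_id")
    if not compartment_id:
        raise ValueError(f"No compartment_id for workspace {workspace_id}")
    return compartment_id
```

Call `get_compartment_id(workspace_id, admin_key)` once for each workspace that uses the key. The `opener` parameter lets you substitute a stub when testing without network access.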

A Claude Enterprise organization has one compartment ID. Copy it from your key in the **Encryption keys** section of the [Data and privacy](https://claude.ai/admin-settings/data-privacy-controls) page under **Organization settings** in claude.ai.

## Add the condition to the key policy

Replace the `AllowAnthropicCMEKCrypto` statement in your key policy with the following statement. Fill in your Anthropic organization ID and the compartment ID of every workspace that uses the key, one array entry per workspace. A key that already protects data [needs one more statement](https://platform.claude.com/docs/en/manage-claude/cmek-troubleshooting#existing-data).

```json
{
  "Sid": "AllowAnthropicCMEKCrypto",
  "Effect": "Allow",
  "Principal": {
    "AWS": "arn:aws:iam::915198916910:role/anthropic-cmek-client-us"
  },
  "Action": ["kms:Encrypt", "kms:Decrypt"],
  "Resource": "*",
  "Condition": {
    "StringEquals": {
      "kms:EncryptionContext:anthropic:org_uuid": ["<ORGANIZATION_UUID>"]
    },
    "StringEqualsIfExists": {
      "kms:EncryptionContext:anthropic:compartment_uuid": ["<COMPARTMENT_UUID>"]
    }
  }
}
```
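
To show how the two operators combine, the following is a simplified model of this `Condition` block with two workspaces listed. It is a sketch of standard IAM condition logic, not the AWS policy evaluator, and it ignores the principal, actions, and any other statements. The IDs and the `condition_matches` helper are hypothetical.

```python
ORG_KEY = "kms:EncryptionContext:anthropic:org_uuid"
COMPARTMENT_KEY = "kms:EncryptionContext:anthropic:compartment_uuid"

# Hypothetical IDs: one organization and two allowed workspaces.
condition = {
    "StringEquals": {ORG_KEY: ["org-1"]},
    "StringEqualsIfExists": {COMPARTMENT_KEY: ["comp-a", "comp-b"]},
}


def condition_matches(condition, request_context):
    """Hypothetical helper: every operator must pass for the block to match."""
    # StringEquals: the key must be present and equal one of the listed values.
    for key, allowed in condition["StringEquals"].items():
        if request_context.get(key) not in allowed:
            return False
    # StringEqualsIfExists: the value is checked only when the key is present.
    for key, allowed in condition["StringEqualsIfExists"].items():
        if key in request_context and request_context[key] not in allowed:
            return False
    return True


listed = condition_matches(condition, {ORG_KEY: "org-1", COMPARTMENT_KEY: "comp-b"})  # True
unlisted = condition_matches(condition, {ORG_KEY: "org-1", COMPARTMENT_KEY: "comp-c"})  # False
no_compartment = condition_matches(condition, {ORG_KEY: "org-1"})  # True
other_org = condition_matches(condition, {ORG_KEY: "org-2", COMPARTMENT_KEY: "comp-a"})  # False
```

A request that carries a compartment ID matches only if that ID is in the list. A request with no compartment ID in its encryption context passes the `IfExists` check but must still match the organization ID.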

## Replace the key policy on an existing key

1. In the [AWS KMS console](https://console.aws.amazon.com/kms), open the key and click the **Key policy** tab.
2. If you see **Switch to policy view**, click it.
3. Click **Edit**.
4. Replace the JSON with your complete, updated key policy.
5. Click **Save changes**.
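
The console steps can also be scripted. The following is a minimal sketch, assuming a boto3 KMS client whose credentials allow `kms:GetKeyPolicy` and `kms:PutKeyPolicy` on the key. It swaps the statement that has the same `Sid` and leaves the other statements unchanged. The helper names and their parameters are hypothetical.

```python
import json


def replace_statement(policy, new_statement):
    """Hypothetical helper: return a copy of policy with one statement swapped by Sid."""
    statements = policy["Statement"]
    if isinstance(statements, dict):  # A single statement can be a bare object.
        statements = [statements]

    sid = new_statement["Sid"]
    if sum(s.get("Sid") == sid for s in statements) != 1:
        raise ValueError(f"Expected exactly one statement with Sid {sid}")

    updated = [new_statement if s.get("Sid") == sid else s for s in statements]
    return {**policy, "Statement": updated}


def update_key_policy(kms, key_id, new_statement):
    """Hypothetical helper. Assumption: kms is a boto3 KMS client."""
    current = kms.get_key_policy(KeyId=key_id, PolicyName="default")["Policy"]
    policy = replace_statement(json.loads(current), new_statement)
    # put_key_policy overwrites the whole policy, so send every statement back.
    kms.put_key_policy(KeyId=key_id, PolicyName="default", Policy=json.dumps(policy))
    return policy
```

For example, load your filled-in `AllowAnthropicCMEKCrypto` statement with `json.load` and call `update_key_policy(boto3.client("kms"), key_id, statement)`. Reading the current policy first keeps the statements that grant your own administrators access to the key.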