---
title: Set up CMEK on Claude Platform on AWS
url: https://platform.claude.com/docs/en/manage-claude/cmek-claude-platform-on-aws
description: Create an AWS KMS key in your AWS account and attach it to a workspace on Claude Platform on AWS.
---

If your Claude Console sidebar doesn’t show **Account managed by AWS**, follow [Set up CMEK with AWS KMS](https://platform.claude.com/docs/en/manage-claude/cmek-aws-kms) instead.

## Before you start

* Customer-managed encryption keys (CMEK) are [turned on for your organization](https://platform.claude.com/docs/en/manage-claude/cmek#availability).

* In the AWS account that hosts your organization, you can create AWS KMS keys and set key policies (`kms:CreateKey` and `kms:PutKeyPolicy`).

* You have the **Admin** role in the [Claude Console](https://platform.claude.com/docs/en/build-with-claude/claude-platform-on-aws#using-the-claude-console).

* The IAM principal you sign in with has these permissions:

  * Sign in: `aws-external-anthropic:AssumeConsole`
  * Add a key: `aws-external-anthropic:RegisterKey`
  * View keys: `aws-external-anthropic:ListKeys` and `aws-external-anthropic:GetKey`
  * Attach a key: `aws-external-anthropic:UpdateWorkspace` or `aws-external-anthropic:CreateWorkspace`, plus `kms:DescribeKey`, `kms:Encrypt`, and `kms:Decrypt` on the key
  * Pick the key from a list (optional): `kms:ListKeys` and `kms:DescribeKey`

  To scope them, see [IAM actions](https://platform.claude.com/docs/en/api/claude-platform-on-aws-iam-actions#encryption-keys).

* The [Compliance API](https://platform.claude.com/docs/en/manage-claude/compliance-api-access#set-up-the-compliance-api) is on, and Anthropic has [approved your organization for Access Transparency](https://platform.claude.com/docs/en/manage-claude/access-transparency#access-transparency-with-customer-managed-keys). Otherwise, Anthropic can refuse to attach the key.

* You have a workspace with no key attached, ideally a new one, because [existing data stays under Anthropic’s key](https://platform.claude.com/docs/en/manage-claude/cmek-how-it-works#when-your-key-takes-effect). The workspace can’t be the Default Workspace. You need your workspace’s compartment ID for the sample key policy.

To find the compartment ID, open the [Data retention](https://platform.claude.com/data-controls/retention) page in the Claude Console and select the workspace from the dropdown menu at the top. Copy the **Compartment ID** under **Encryption key**. The [Get Workspace](https://platform.claude.com/docs/en/api/organization/workspaces/retrieve) endpoint also returns it, as `compartment_id`.
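
The IAM permissions in this list could be granted with an identity policy like the following minimal sketch. The action names come from the list. The file name, the `Sid` values, and `"Resource": "*"` on the `aws-external-anthropic` actions are assumptions, so narrow the resources to fit your account. The sketch assumes you attach the key to an existing workspace (`UpdateWorkspace`).

```bash
# Hypothetical file name and Sid values.
# Assumption: "*" is used for the aws-external-anthropic actions; scope it down if you can.
# <REGION>, <AWS_ACCOUNT_ID>, and <KEY_ID> are placeholders for your key's ARN.
# The PickKeyFromList statement is optional and only powers the key dropdown.
cat > claude-cmek-signin-policy.json <<'EOF'
{
  "Version": "2012-10-17",
  "Statement": [
    {
      "Sid": "ClaudeConsoleKeySetup",
      "Effect": "Allow",
      "Action": [
        "aws-external-anthropic:AssumeConsole",
        "aws-external-anthropic:RegisterKey",
        "aws-external-anthropic:ListKeys",
        "aws-external-anthropic:GetKey",
        "aws-external-anthropic:UpdateWorkspace"
      ],
      "Resource": "*"
    },
    {
      "Sid": "UseKeyWhenAttaching",
      "Effect": "Allow",
      "Action": ["kms:DescribeKey", "kms:Encrypt", "kms:Decrypt"],
      "Resource": "arn:aws:kms:<REGION>:<AWS_ACCOUNT_ID>:key/<KEY_ID>"
    },
    {
      "Sid": "PickKeyFromList",
      "Effect": "Allow",
      "Action": ["kms:ListKeys", "kms:DescribeKey"],
      "Resource": "*"
    }
  ]
}
EOF
```

The key ID exists only after you create the key, so fill in `<KEY_ID>` at that point.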

## In AWS: create the key

### Write the key policy

This policy gives the AWS service principal `aws-external-anthropic.amazonaws.com` access to your key. Use only the service principal name published on this page, never one sent to you by email or chat. Copy the policy into a text editor:

```json key-policy.json
{
  "Version": "2012-10-17",
  "Statement": [
    {
      "Sid": "AccountRootAdmin",
      "Effect": "Allow",
      "Principal": {
        "AWS": "arn:aws:iam::<AWS_ACCOUNT_ID>:root"
      },
      "Action": "kms:*",
      "Resource": "*"
    },
    {
      "Sid": "AllowClaudePlatformOnAWSCrypto",
      "Effect": "Allow",
      "Principal": {
        "Service": "aws-external-anthropic.amazonaws.com"
      },
      "Action": ["kms:Encrypt", "kms:Decrypt", "kms:GenerateDataKey"],
      "Resource": "*",
      "Condition": {
        "StringEquals": {
          "kms:EncryptionContext:anthropic:compartment_uuid": ["<COMPARTMENT_UUID>"]
        },
        "ArnLike": {
          "aws:SourceArn": "arn:aws:aws-external-anthropic:*:<AWS_ACCOUNT_ID>:workspace/*"
        }
      }
    },
    {
      "Sid": "AllowClaudePlatformOnAWSDescribe",
      "Effect": "Allow",
      "Principal": {
        "Service": "aws-external-anthropic.amazonaws.com"
      },
      "Action": "kms:DescribeKey",
      "Resource": "*",
      "Condition": {
        "ArnLike": {
          "aws:SourceArn": "arn:aws:aws-external-anthropic:*:<AWS_ACCOUNT_ID>:workspace/*"
        }
      }
    }
  ]
}
```

Keep `aws:SourceArn` on both service principal statements. Every organization on Claude Platform on AWS shares this service principal, and the condition limits its access to workspaces in your organization’s AWS account. Don’t add `aws:SourceAccount`, because Anthropic’s calls to your key send only the source ARN.

The conditions determine which workspaces can use the key. The sample policy uses the option in the second row of this table:

| Workspaces that can use the key | What to do |
| ----- | ----- |
| Every workspace in the account | Delete the `StringEquals` entry and keep the `ArnLike` entry. |
| Only the workspaces you list, for encryption and decryption | List each workspace’s compartment ID in the `StringEquals` entry. |
| Only the workspaces you list, for every call, `kms:DescribeKey` included | In both statements, replace the `aws:SourceArn` value with a JSON array of full [workspace ARNs](https://platform.claude.com/docs/en/api/claude-platform-on-aws-iam-actions#service-details). The `StringEquals` entry is then optional. |
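
To see how the first two rows differ, here is a small sketch that prints the `Condition` block for the `AllowClaudePlatformOnAWSCrypto` statement. The condition keys come from the sample policy. The `crypto_condition` helper, the account ID, and the compartment IDs are made up for illustration.

```bash
# Hypothetical helper. Usage: crypto_condition <account-id> [compartment-id ...]
crypto_condition() {
  account_id=$1
  shift
  printf '"Condition": {\n'
  # Add StringEquals only when compartment IDs are passed (second row).
  if [ "$#" -gt 0 ]; then
    ids=$(printf '"%s", ' "$@")
    printf '  "StringEquals": {\n'
    printf '    "kms:EncryptionContext:anthropic:compartment_uuid": [%s]\n' "${ids%, }"
    printf '  },\n'
  fi
  # ArnLike stays in both cases.
  printf '  "ArnLike": {\n'
  printf '    "aws:SourceArn": "arn:aws:aws-external-anthropic:*:%s:workspace/*"\n' "$account_id"
  printf '  }\n}\n'
}

# First row: every workspace in the account (example account ID).
crypto_condition 111122223333

# Second row: only two listed workspaces (example compartment IDs).
crypto_condition 111122223333 compartment-a compartment-b
```

A request must satisfy both `StringEquals` and `ArnLike`, but it needs to match only one value in the `StringEquals` array.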

A full workspace ARN has this form:

```text wrap
arn:aws:aws-external-anthropic:<REGION>:<AWS_ACCOUNT_ID>:workspace/<WORKSPACE_ID>
```

`<WORKSPACE_ID>` is the [workspace ID](https://platform.claude.com/docs/en/build-with-claude/claude-platform-on-aws#obtain-your-workspace-id), which starts with `wrkspc_`. It isn’t the compartment ID.
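
For the third row of the table, this sketch builds the `aws:SourceArn` array from workspace IDs and rejects any value without the `wrkspc_` prefix, such as a compartment ID pasted by mistake. The `source_arn_entry` helper, region, account ID, and workspace IDs are hypothetical.

```bash
# Hypothetical helper. Usage: source_arn_entry <region> <account-id> <workspace-id> ...
source_arn_entry() {
  region=$1
  account_id=$2
  shift 2
  arns=""
  for workspace_id in "$@"; do
    # Stop on anything that does not look like a workspace ID.
    case $workspace_id in
      wrkspc_*) ;;
      *) echo "not a workspace ID: $workspace_id" >&2; return 1 ;;
    esac
    # Append the quoted ARN, with a comma before every entry after the first.
    arns="${arns}${arns:+, }\"arn:aws:aws-external-anthropic:${region}:${account_id}:workspace/${workspace_id}\""
  done
  printf '"aws:SourceArn": [%s]\n' "$arns"
}

# Example values only.
source_arn_entry us-east-1 111122223333 wrkspc_example1 wrkspc_example2
```

Paste the printed line over the `aws:SourceArn` line in both service principal statements.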

Replace each `<AWS_ACCOUNT_ID>` with the [ID of the AWS account](https://docs.aws.amazon.com/IAM/latest/UserGuide/console-account-id.html) that hosts your organization, and `<COMPARTMENT_UUID>` with the [compartment ID](https://platform.claude.com/docs/en/manage-claude/cmek-claude-platform-on-aws#prerequisites).
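
One way to fill in both placeholders from the command line is sketched here, assuming you saved the unedited sample to a separate file. The `fill_policy` helper is hypothetical.

```bash
# Hypothetical helper. Usage: fill_policy <template-file> <account-id> <compartment-id>
fill_policy() {
  # AWS account IDs are 12 digits.
  if ! printf '%s\n' "$2" | grep -Eq '^[0-9]{12}$'; then
    echo "not a 12-digit account ID: $2" >&2
    return 1
  fi
  # Replace every occurrence of each placeholder and print the result.
  sed -e "s/<AWS_ACCOUNT_ID>/$2/g" -e "s/<COMPARTMENT_UUID>/$3/g" "$1"
}
```

For example, with a template named `key-policy.template.json` (an assumed name), run `fill_policy key-policy.template.json 111122223333 "$COMPARTMENT_ID" > key-policy.json`, using your own account ID. If your CLI credentials belong to the account that hosts your organization, `aws sts get-caller-identity --query Account --output text` prints that ID.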

In each list of compartment IDs or workspace ARNs, include every workspace the key is already attached to. Don’t use IP-based restrictions, such as `aws:SourceIp` conditions.
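
Before you create the key, a rough text check like this sketch can catch the mistakes this section warns about. It assumes the file is formatted like the sample, with each `aws:SourceArn` entry on its own line. The `check_policy` helper is hypothetical, and it doesn’t validate the JSON.

```bash
# Hypothetical helper. Usage: check_policy <policy-file>
check_policy() {
  result=0
  # Leftover placeholders such as <AWS_ACCOUNT_ID>.
  if grep -q '<[A-Z_]*>' "$1"; then
    echo "unfilled placeholder"; result=1
  fi
  # Assumption: one aws:SourceArn entry per line, as in the sample.
  count=$(grep -ci '"aws:SourceArn"' "$1" || true)
  if [ "$count" -lt 2 ]; then
    echo "aws:SourceArn must be on both service principal statements"; result=1
  fi
  if grep -qi '"aws:SourceAccount"' "$1"; then
    echo "remove aws:SourceAccount"; result=1
  fi
  # Two common IP condition keys; this list is not exhaustive.
  if grep -Eqi '"aws:(SourceIp|VpcSourceIp)"' "$1"; then
    echo "remove IP-based conditions"; result=1
  fi
  return "$result"
}
```

Run `check_policy key-policy.json`. It prints nothing and returns 0 when it finds none of these problems.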

### Create the key

Create the key in the AWS account that hosts your organization, in the same region as the workspace.

<Tabs>
  <Tab title="AWS Console">
    <Steps>
      <Step title="Open the Create key wizard">
        Open the [AWS KMS console](https://console.aws.amazon.com/kms) and switch to the region for the key. Go to **Customer managed keys** and click **Create key**.
      </Step>

      <Step title="Configure key">
        Make sure that these options are selected:

        * **Key type:** Symmetric
        * **Key usage:** Encrypt and decrypt
        * **Advanced options > Key material origin:** KMS
        * **Advanced options > Regionality:** Single-Region key

        Click **Next**.

        <Frame caption="Symmetric, encrypt and decrypt, single-Region key.">
          ![AWS KMS Configure key step with Symmetric key type, Encrypt and decrypt key usage, and Single-Region key selected.](https://platform.claude.com/docs/images/cmek/aws-configure-key.png)
        </Frame>
      </Step>

      <Step title="Add labels">
        Enter an **Alias** for the key, such as `anthropic-cmek`. Click **Next**.

        <Frame caption="An alias for the key.">
          ![AWS KMS Add labels step with an alias of anthropic-cmek and a description of Anthropic CMEK.](https://platform.claude.com/docs/images/cmek/aws-add-labels.png)
        </Frame>
      </Step>

      <Step title="Define key administrative permissions">
        Don’t select any key administrators. Your key policy already gives your AWS account full admin control. Click **Next**.

        <Frame caption="Leave key administrators empty.">
          ![AWS KMS Define key administrative permissions step listing IAM roles that can administer the key.](https://platform.claude.com/docs/images/cmek/aws-admin-permissions.png)
        </Frame>
      </Step>

      <Step title="Define key usage permissions">
        Don’t select any key users, and don’t add anything under **Other AWS accounts**. Your key policy already grants the access that’s needed. Click **Next**.
      </Step>

      <Step title="Edit key policy">
        Click **Edit**. Replace the whole policy with your key policy, then click **Next**.
      </Step>

      <Step title="Review">
        Click **Finish**.
      </Step>

      <Step title="Copy the key ARN">
        In **Customer managed keys**, open the new key and copy its ARN. Whoever adds the key in Claude needs it.
      </Step>
    </Steps>
  </Tab>

  <Tab title="AWS CLI">
    Save your key policy as `key-policy.json`, then create the key. Replace `<REGION>` with the key’s region.

    ```bash
    aws kms create-key \
      --region <REGION> \
      --description "Anthropic CMEK" \
      --key-usage ENCRYPT_DECRYPT \
      --policy file://key-policy.json
    ```

    Copy `KeyMetadata.Arn` from the output. Whoever adds the key in Claude needs the ARN.
  </Tab>
</Tabs>
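
Whichever way you created the key, you can confirm its settings before you hand off the ARN. This sketch rejects alias ARNs and multi-Region keys (their key IDs start with `mrk-`), then prints the key’s configuration. The `check_key` helper is hypothetical, and it assumes the standard `aws` partition and credentials that can call `kms:DescribeKey`.

```bash
# Hypothetical helper. Usage: check_key <key-arn>
check_key() {
  # Assumption: the key is in the standard "aws" partition.
  case $1 in
    arn:aws:kms:*:key/mrk-*) echo "multi-Region key: $1" >&2; return 1 ;;
    arn:aws:kms:*:key/*) ;;
    *) echo "not a key ARN (alias ARNs are rejected): $1" >&2; return 1 ;;
  esac
  # The region is the fourth colon-separated field of the ARN.
  region=$(printf '%s' "$1" | cut -d: -f4)
  aws kms describe-key \
    --region "$region" \
    --key-id "$1" \
    --query 'KeyMetadata.[KeySpec,KeyUsage,Origin,MultiRegion,KeyState]' \
    --output text
}
```

For a key set up as described here, look for `SYMMETRIC_DEFAULT`, `ENCRYPT_DECRYPT`, `AWS_KMS`, a false multi-Region value, and `Enabled`.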

## In Claude: add and attach the key

Sign in to the Claude Console through AWS. To script this part instead, use the endpoints listed in [IAM actions](https://platform.claude.com/docs/en/api/claude-platform-on-aws-iam-actions#encryption-keys).

<Steps>
  <Step title="Open the encryption key settings">
    In the Claude Console, open [Encryption keys](https://platform.claude.com/data-controls/retention#encryption-keys) on the Data retention page. If the section isn’t there, select **Organization** from the dropdown menu at the top.
  </Step>

  <Step title="Add the key">
    Under **Encryption keys**, click **Add key** and enter a **Display name**.
  </Step>

  <Step title="Enter the key ARN">
    In **KMS key ARN**, select your key. If it isn’t listed, click **Enter ARN manually** and paste the ARN. Anthropic rejects alias ARNs and multi-Region keys. Click **Add**.
  </Step>

  <Step title="Attach the key to a workspace">
    <Warning>
      Attaching a key [can’t be undone](https://platform.claude.com/docs/en/manage-claude/cmek-key-lifecycle#what-each-action-does). You can’t remove it from the workspace or replace it. If the key is deleted, Anthropic can’t recover the data it protects.
    </Warning>

    Attaching a key also turns on [Access Transparency](https://platform.claude.com/docs/en/manage-claude/enterprise-frontier-safeguards/human-review-and-access-transparency#check-access-transparency) for the workspace unless it’s already on. You can’t turn Access Transparency off.

    1. At the top of the Data retention page, select the workspace from the dropdown menu.
    2. Under **Encryption key**, select the key and click **Save**.
    3. Select the checkbox to confirm that you have read the CMEK documentation, then click **Confirm**.

    The Claude Console shows **Workspace settings updated.** Once the key [takes effect](https://platform.claude.com/docs/en/manage-claude/cmek-how-it-works#when-your-key-takes-effect), CloudTrail records the calls to your key.

    Attaching tests the key with one encrypt call and one decrypt call, so a key policy problem shows up at this step. If you get a KMS access error, see the [causes and fixes](https://platform.claude.com/docs/en/manage-claude/cmek-troubleshooting#claude-platform-on-aws).
  </Step>
</Steps>
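
To look at those calls from the AWS side, a minimal sketch is to search CloudTrail event history for `Encrypt` and `Decrypt` calls from the service principal. The `recent_key_events` helper is hypothetical. Your credentials need to allow `cloudtrail:LookupEvents`.

```bash
# Hypothetical helper. Usage: recent_key_events <key-arn>
recent_key_events() {
  # Event history is per region, so query the region in the key ARN.
  region=$(printf '%s' "$1" | cut -d: -f4)
  # Check the 20 most recent events of each name and keep those that name the service principal.
  for name in Encrypt Decrypt; do
    aws cloudtrail lookup-events \
      --region "$region" \
      --lookup-attributes "AttributeKey=EventName,AttributeValue=$name" \
      --max-items 20 \
      --query "Events[?contains(CloudTrailEvent, 'aws-external-anthropic.amazonaws.com')].[EventTime,EventName]" \
      --output text
  done
}
```

New events can take several minutes to appear in event history.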

## Add another workspace later

If your key policy lists specific workspaces, follow these steps:

1. If the workspace doesn’t exist yet, create it without the key. A workspace gets its compartment ID and ARN at creation.
2. [Edit the key policy](https://platform.claude.com/docs/en/manage-claude/cmek-aws-kms-workspaces#replace-the-key-policy). Add the workspace to each list your key policy has: its compartment ID in the `StringEquals` entry and its ARN in each `aws:SourceArn` array.
3. Attach the key by following the last step of [In Claude: add and attach the key](https://platform.claude.com/docs/en/manage-claude/cmek-claude-platform-on-aws#register-the-key-with-anthropic).
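
Step 2 can be sketched with the AWS CLI. `put-key-policy` replaces the whole policy, so this sketch refuses to apply an edit that drops a workspace ID or compartment ID from the current policy. Both helpers are hypothetical, and the check assumes compartment IDs are UUIDs and workspace IDs are alphanumeric after `wrkspc_`.

```bash
# Hypothetical helper. Usage: fetch_key_policy <key-arn> <output-file>
fetch_key_policy() {
  aws kms get-key-policy \
    --region "$(printf '%s' "$1" | cut -d: -f4)" \
    --key-id "$1" \
    --policy-name default \
    --query Policy \
    --output text > "$2"
}

# Hypothetical helper. Usage: apply_key_policy <key-arn> <current-file> <edited-file>
apply_key_policy() {
  # Assumption: these patterns match workspace IDs and compartment UUIDs.
  ids=$(grep -oE 'wrkspc_[A-Za-z0-9]+|[0-9a-fA-F]{8}(-[0-9a-fA-F]{4}){3}-[0-9a-fA-F]{12}' "$2" || true)
  for id in $ids; do
    # Stop if an ID from the current policy is missing from the edited one.
    if ! grep -qF "$id" "$3"; then
      echo "edited policy drops $id" >&2
      return 1
    fi
  done
  aws kms put-key-policy \
    --region "$(printf '%s' "$1" | cut -d: -f4)" \
    --key-id "$1" \
    --policy-name default \
    --policy "file://$3"
}
```

For example, run `fetch_key_policy "$KEY_ARN" current.json`, copy the file to `edited.json`, add the new workspace, then run `apply_key_policy "$KEY_ARN" current.json edited.json`. The file names and `KEY_ARN` are your choice.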