---
title: Set up CMEK with AWS KMS
url: https://platform.claude.com/docs/en/manage-claude/cmek-aws-kms
description: Create an AWS KMS key, give Anthropic access to it, and put it to use in Claude Platform or Claude Enterprise.
---

To let Claude Code set up this feature for you, run this command:

```text
/claude-api help me configure a customer-managed encryption key with AWS KMS
```

If your Claude Console sidebar shows **Account managed by AWS**, follow [Set up CMEK on Claude Platform on AWS](https://platform.claude.com/docs/en/manage-claude/cmek-claude-platform-on-aws) instead.

## Before you start

In Claude:

* Customer-managed encryption keys (CMEK) are [turned on for your organization](https://platform.claude.com/docs/en/manage-claude/cmek#availability).
* The Compliance API is on, and Anthropic has [approved your organization for Access Transparency](https://platform.claude.com/docs/en/manage-claude/access-transparency#access-transparency-with-customer-managed-keys).
* You have your Anthropic organization ID, the UUID without the `org_` prefix. Copy it from [Organization](https://platform.claude.com/settings/organization) in the Claude Console or from the **Organization and access** page under **Organization settings** in claude.ai. Whoever creates the key needs it.
* You’re an Organization Admin on Claude Platform, or an Owner or Primary Owner on Claude Enterprise.
* On Claude Platform, you have a workspace that [retains data](https://platform.claude.com/docs/en/manage-claude/cmek-data-retention#data-retention), ideally a new one, because [existing data stays under Anthropic’s key](https://platform.claude.com/docs/en/manage-claude/cmek-how-it-works#when-your-key-takes-effect).
* On Claude Enterprise, you know [which features turn off or change](https://platform.claude.com/docs/en/manage-claude/cmek-coverage-claude-enterprise#turned-off-or-changed).
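
The key policy needs the bare UUID, so it can help to clean up the organization ID before you pass it on. This is a minimal sketch: `normalize_org_id` is a hypothetical helper, and it assumes the ID uses the standard 8-4-4-4-12 UUID layout.

```bash
# Hypothetical helper: drop an optional org_ prefix and check the UUID shape.
# Assumption: the ID uses the standard 8-4-4-4-12 hexadecimal layout.
normalize_org_id() {
  local id="${1#org_}"
  if printf '%s\n' "$id" |
    grep -Eq '^[0-9a-fA-F]{8}(-[0-9a-fA-F]{4}){3}-[0-9a-fA-F]{12}$'; then
    printf '%s\n' "$id"
  else
    echo "Not a UUID: $1" >&2
    return 1
  fi
}

# Made-up ID for illustration.
normalize_org_id org_00000000-0000-4000-8000-000000000000
# prints 00000000-0000-4000-8000-000000000000
```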

In AWS:

* You can create AWS KMS keys and set their key policies (`kms:CreateKey` and `kms:PutKeyPolicy`).
* Any IP restriction on AWS KMS access allows [Anthropic’s outbound IP addresses](https://platform.claude.com/docs/en/api/ip-addresses#outbound-ip-addresses).
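
One way to check the two permissions ahead of time is the IAM policy simulator. This sketch assumes the AWS CLI is configured and that you’re allowed to call `iam:SimulatePrincipalPolicy`. `check_kms_permissions` is a hypothetical helper.

```bash
# Hypothetical helper: simulate the two KMS actions for an IAM user or role.
# $1: ARN of the IAM user or role that will create the key
check_kms_permissions() {
  local results
  results=$(aws iam simulate-principal-policy \
    --policy-source-arn "$1" \
    --action-names kms:CreateKey kms:PutKeyPolicy \
    --query 'EvaluationResults[].[EvalActionName,EvalDecision]' \
    --output text) || return 1
  printf '%s\n' "$results"
  # Fail if either decision is implicitDeny or explicitDeny.
  ! printf '%s\n' "$results" | grep -q 'Deny'
}

# Usage, with a hypothetical role name:
# check_kms_permissions arn:aws:iam::<AWS_ACCOUNT_ID>:role/key-admin
```

Pass the ARN of the role itself, not of an assumed-role session. A simulation might not reflect every condition in your account, so treat a pass as a good sign rather than a guarantee.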

## In AWS: create the key

If **Verify** or **Add** fails when you add the key in Claude, see the [fixes for AWS KMS](https://platform.claude.com/docs/en/manage-claude/cmek-troubleshooting#aws-kms).

### Write the key policy

This policy gives Anthropic’s IAM role access to your key. Use only the role ARN published on this page, never one sent by email or chat. Copy the policy into a text editor:

```json key-policy.json
{
  "Version": "2012-10-17",
  "Statement": [
    {
      "Sid": "AccountRootAdmin",
      "Effect": "Allow",
      "Principal": {
        "AWS": "arn:aws:iam::<AWS_ACCOUNT_ID>:root"
      },
      "Action": "kms:*",
      "Resource": "*"
    },
    {
      "Sid": "AllowAnthropicCMEKCrypto",
      "Effect": "Allow",
      "Principal": {
        "AWS": "arn:aws:iam::915198916910:role/anthropic-cmek-client-us"
      },
      "Action": ["kms:Encrypt", "kms:Decrypt"],
      "Resource": "*",
      "Condition": {
        "StringEquals": {
          "kms:EncryptionContext:anthropic:org_uuid": ["<ORGANIZATION_UUID>"]
        }
      }
    },
    {
      "Sid": "AllowAnthropicCMEKDescribe",
      "Effect": "Allow",
      "Principal": {
        "AWS": "arn:aws:iam::915198916910:role/anthropic-cmek-client-us"
      },
      "Action": "kms:DescribeKey",
      "Resource": "*"
    }
  ]
}
```

Replace `<AWS_ACCOUNT_ID>` with your [AWS account ID](https://docs.aws.amazon.com/IAM/latest/UserGuide/console-account-id.html) and `<ORGANIZATION_UUID>` with your [Anthropic organization ID](https://platform.claude.com/docs/en/manage-claude/cmek-aws-kms#prerequisites). Keep the `kms:EncryptionContext:anthropic:org_uuid` condition, or verification fails.
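
You can also fill in both placeholders from a shell. This is a minimal sketch that assumes the AWS CLI is signed in to the account that will own the key. `fill_key_policy` and the file name `key-policy.template.json` are hypothetical.

```bash
# Hypothetical helper: print the policy with both placeholders filled in.
# $1: file holding the unedited policy, $2: Anthropic organization UUID
fill_key_policy() {
  local account_id
  if [ -z "$2" ]; then
    echo "Missing organization UUID" >&2
    return 1
  fi
  # Assumption: the current credentials belong to the account that owns the key.
  account_id=$(aws sts get-caller-identity --query Account --output text) || return 1
  sed -e "s/<AWS_ACCOUNT_ID>/${account_id}/g" \
      -e "s/<ORGANIZATION_UUID>/$2/g" "$1"
}

# Usage, with a hypothetical template file name:
# fill_key_policy key-policy.template.json <ORGANIZATION_UUID> > key-policy.json
```

Write the output to a different file than the template. Redirecting into the input file empties it before `sed` reads it.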

You can also [limit the key to specific workspaces](https://platform.claude.com/docs/en/manage-claude/cmek-aws-kms-workspaces) by listing their compartment IDs. If you’re replacing the policy on a key that already protects Claude data, [add one more statement](https://platform.claude.com/docs/en/manage-claude/cmek-troubleshooting#existing-data).

### Create the key

You can create the key in any AWS commercial region. For the lowest latency, use `us-east-2`.

To use a key you already have in AWS KMS, [replace its key policy](https://platform.claude.com/docs/en/manage-claude/cmek-aws-kms-workspaces#replace-the-key-policy).
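
With the AWS CLI, replacing the policy might look like this sketch, which saves the current policy first. It assumes your new policy is in `key-policy.json`. `replace_key_policy` and the backup file name are hypothetical.

```bash
# Hypothetical helper: back up a key's policy, then replace it.
# $1: key ARN, in the form arn:aws:kms:<REGION>:<AWS_ACCOUNT_ID>:key/<KEY_ID>
replace_key_policy() {
  local region
  # The region is the fourth colon-separated field of the ARN.
  region=$(printf '%s' "$1" | cut -d: -f4)

  # Stop if the backup fails, so the old policy is never lost.
  aws kms get-key-policy --region "$region" --key-id "$1" \
    --policy-name default --query Policy --output text \
    > key-policy.backup.json || return 1

  # Assumption: the new policy is in key-policy.json in this directory.
  aws kms put-key-policy --region "$region" --key-id "$1" \
    --policy-name default --policy file://key-policy.json
}
```

The new policy replaces the old one completely, so carry over any statements that other workloads still need.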

<Tabs>
  <Tab title="AWS Console">
    <Steps>
      <Step title="Open the Create key wizard">
        Open the [AWS KMS console](https://console.aws.amazon.com/kms) and switch to the region for the key. Go to **Customer managed keys** and click **Create key**.
      </Step>

      <Step title="Configure key">
        Make sure that these options are selected:

        * **Key type:** Symmetric
        * **Key usage:** Encrypt and decrypt
        * **Advanced options > Key material origin:** KMS
        * **Advanced options > Regionality:** Single-Region key

        Click **Next**.

        <Frame caption="Symmetric, encrypt and decrypt, single-Region key.">
          ![AWS KMS Configure key step with Symmetric key type, Encrypt and decrypt key usage, and Single-Region key selected.](https://platform.claude.com/docs/images/cmek/aws-configure-key.png)
        </Frame>
      </Step>

      <Step title="Add labels">
        Enter an **Alias** for the key, such as `anthropic-cmek`. Click **Next**.

        <Frame caption="An alias for the key.">
          ![AWS KMS Add labels step with an alias of anthropic-cmek and a description of Anthropic CMEK.](https://platform.claude.com/docs/images/cmek/aws-add-labels.png)
        </Frame>
      </Step>

      <Step title="Define key administrative permissions">
        Don’t select any key administrators. The key policy you paste in the **Edit key policy** step gives your AWS account full admin control. Click **Next**.

        <Frame caption="Leave key administrators empty.">
          ![AWS KMS Define key administrative permissions step listing IAM roles that can administer the key.](https://platform.claude.com/docs/images/cmek/aws-admin-permissions.png)
        </Frame>
      </Step>

      <Step title="Define key usage permissions">
        Don’t select any key users, and don’t add anything under **Other AWS accounts**. The key policy you paste in the next step grants the access that Anthropic needs. Click **Next**.
      </Step>

      <Step title="Edit key policy">
        Click **Edit**. Replace the whole policy with your key policy, then click **Next**.
      </Step>

      <Step title="Review">
        Click **Finish**.
      </Step>

      <Step title="Copy the key ARN">
        In **Customer managed keys**, open the new key and copy its ARN. Whoever adds the key in Claude needs it.
      </Step>
    </Steps>
  </Tab>

  <Tab title="AWS CLI">
    Save your key policy as `key-policy.json`, then create the key. Replace `<REGION>` with the key’s region.

    ```bash
    aws kms create-key \
      --region <REGION> \
      --description "Anthropic CMEK" \
      --key-usage ENCRYPT_DECRYPT \
      --policy file://key-policy.json
    ```

    Copy `KeyMetadata.Arn` from the output. Whoever adds the key in Claude needs the ARN.
  </Tab>
</Tabs>
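
Whichever way you created the key, you can check that it has the settings listed in the **Configure key** step. This is a sketch: `check_key_settings` is a hypothetical helper, and it assumes those console options map to the `describe-key` values in the comments.

```bash
# Hypothetical helper: compare a key's metadata with the expected settings.
# $1: key ARN
check_key_settings() {
  local region actual expected
  region=$(printf '%s' "$1" | cut -d: -f4)
  actual=$(aws kms describe-key --region "$region" --key-id "$1" \
    --query 'KeyMetadata.[KeySpec,KeyUsage,Origin,MultiRegion]' \
    --output text) || return 1

  # Assumed mapping: symmetric, encrypt and decrypt, KMS origin, single-Region.
  expected=$(printf 'SYMMETRIC_DEFAULT\tENCRYPT_DECRYPT\tAWS_KMS\tFalse')
  if [ "$actual" = "$expected" ]; then
    echo "Key settings match"
  else
    echo "Unexpected key settings: $actual" >&2
    return 1
  fi
}
```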

Each check of the key in Claude adds four expected access-denied errors to CloudTrail. You can [filter them out](https://platform.claude.com/docs/en/manage-claude/cmek-troubleshooting#cloudtrail).
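
To compare what you see in CloudTrail with that number, you could count the errors with a sketch like this one. `count_anthropic_denials` is a hypothetical helper. It assumes each event includes the AWS account ID from Anthropic’s role ARN and has an `errorCode` that starts with `AccessDenied`.

```bash
# Hypothetical helper: count denied KMS calls that mention Anthropic's account.
# $1: region of the key, $2: start time, such as 2025-01-01T00:00:00Z
count_anthropic_denials() {
  # The inner brackets make the CLI print one event per line.
  # Assumption: matching events contain the account ID from the role ARN.
  # grep -c exits non-zero when the count is 0, so "|| true" hides that.
  aws cloudtrail lookup-events --region "$1" --start-time "$2" \
    --lookup-attributes AttributeKey=EventSource,AttributeValue=kms.amazonaws.com \
    --query 'Events[].[CloudTrailEvent]' --output text |
    grep '915198916910' |
    grep -c '"errorCode": *"AccessDenied' || true
}
```

Events can take a few minutes to show up in CloudTrail, so a count right after a check might be low.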

## In Claude: add and attach the key

To script this part on Claude Platform, [use the Admin API](https://platform.claude.com/docs/en/manage-claude/cmek-admin-api) instead.

<Tabs>
  <Tab title="Claude Platform">
    <Steps>
      <Step title="Open the encryption key settings">
        In the Claude Console, open [Encryption keys](https://platform.claude.com/data-controls/retention#encryption-keys) on the Data retention page. If the section isn’t there, select **Organization** from the dropdown menu at the top.
      </Step>

      <Step title="Add the key">
        Under **Encryption keys**, click **Add key**. Enter a **Display name**, select **AWS KMS**, and click **Continue**.
      </Step>

      <Step title="Enter the key ARN">
        Check that your [key policy](https://platform.claude.com/docs/en/manage-claude/cmek-aws-kms#key-policy) contains the **Organization ID for the key policy** shown in the dialog box. Paste the key ARN into **KMS key ARN** and click **Add**.
      </Step>

      <Step title="Verify the key">
        In the **Encryption keys** list, click **Verify** next to the key. **Connected** appears when the check passes. If **Connection failed** appears instead, see [Troubleshoot CMEK](https://platform.claude.com/docs/en/manage-claude/cmek-troubleshooting).
      </Step>

      <Step title="Attach the key to a workspace">
        <Warning>
          Attaching a key [can’t be undone](https://platform.claude.com/docs/en/manage-claude/cmek-key-lifecycle#what-each-action-does). You can’t remove it from the workspace or replace it. If the key is deleted, Anthropic can’t recover the data it protects.
        </Warning>

        1. At the top of the Data retention page, select the workspace from the dropdown menu.
        2. Under **Encryption key**, select the key and click **Save**.
        3. Select the checkbox to confirm that you have read the CMEK documentation, then click **Confirm**.

        **Workspace settings updated.** appears. Once the key [takes effect](https://platform.claude.com/docs/en/manage-claude/cmek-how-it-works#when-your-key-takes-effect), AWS CloudTrail shows Anthropic’s calls to the key.

        If your organization has [legacy zero data retention (Legacy ZDR)](https://platform.claude.com/docs/en/manage-claude/cmek-data-retention#zdr-organizations), there are two extra actions. After you select the workspace, choose **Standard data retention** so that **Encryption key** appears. After you click **Save**, click **Accept** on the data retention terms.
      </Step>
    </Steps>
  </Tab>

  <Tab title="Claude Enterprise">
    On Claude Enterprise, CMEK applies to the whole organization, and you can add only one key.

    <Warning>
      Adding a key [can’t be undone](https://platform.claude.com/docs/en/manage-claude/cmek-key-lifecycle#what-each-action-does). You can’t remove it from the organization or replace it. If the key is deleted, Anthropic can’t recover the data it protects.
    </Warning>

    Adding the key [turns off or changes some features](https://platform.claude.com/docs/en/manage-claude/cmek-coverage-claude-enterprise#turned-off-or-changed) for every user. To try CMEK first, use a separate organization.

    <Steps>
      <Step title="Open the encryption key settings">
        Open the [Data and privacy](https://claude.ai/admin-settings/data-privacy-controls) page under **Organization settings** in claude.ai and find **Encryption keys**.
      </Step>

      <Step title="Add the key">
        Click **Add key**. Enter a **Display name** and select **AWS KMS**. Select the checkbox to confirm that you have read the CMEK documentation, then click **Continue**.
      </Step>

      <Step title="Enter the key ARN">
        Check that your [key policy](https://platform.claude.com/docs/en/manage-claude/cmek-aws-kms#key-policy) contains the **Organization ID for the key policy** shown in the dialog box. Paste the key ARN into **KMS key ARN** and click **Add**.
      </Step>

      <Step title="Confirm that the key was added">
        The check can take up to 30 seconds. When **Encryption key configured.** appears, click **Done**. If **The encryption key couldn’t be added.** appears instead, [find the cause and retry](https://platform.claude.com/docs/en/manage-claude/cmek-troubleshooting#claude-ai-add-fails).

        Your key protects data written from then on. Tell your users [which features changed](https://platform.claude.com/docs/en/manage-claude/cmek-coverage-claude-enterprise#turned-off-or-changed).
      </Step>
    </Steps>
  </Tab>
</Tabs>
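
The **Enter the key ARN** step asks you to check the organization ID in your key policy. To check the policy that’s actually attached to the key rather than your local copy, you could use a sketch like this one. `policy_has_org_id` is a hypothetical helper.

```bash
# Hypothetical helper: check that the key's live policy contains the ID.
# $1: key ARN, $2: the "Organization ID for the key policy" from the dialog box
policy_has_org_id() {
  local region policy
  region=$(printf '%s' "$1" | cut -d: -f4)
  policy=$(aws kms get-key-policy --region "$region" --key-id "$1" \
    --policy-name default --query Policy --output text) || return 1

  # Match the ID as a whole quoted JSON string, not as a fragment.
  if printf '%s\n' "$policy" | grep -qF "\"$2\""; then
    echo "Organization ID found"
  else
    echo "Organization ID not found in the key policy" >&2
    return 1
  fi
}
```

This is a plain text match. It doesn’t confirm that the ID sits under the `kms:EncryptionContext:anthropic:org_uuid` condition.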