---
title: Set up CMEK with Azure Key Vault
url: https://platform.claude.com/docs/en/manage-claude/cmek-azure-key-vault
description: Create an Azure Key Vault key, give Anthropic access to it, and put it to use in Claude Platform or Claude Enterprise.
---

To let Claude Code set up this feature for you, run:

```text
/claude-api help me configure a customer-managed encryption key with Azure Key Vault
```

## Before you start

In Claude:

* Customer-managed encryption keys (CMEK) are [turned on for your organization](https://platform.claude.com/docs/en/manage-claude/cmek#availability).
* The Compliance API is on, and Anthropic has [approved your organization for Access Transparency](https://platform.claude.com/docs/en/manage-claude/access-transparency#access-transparency-with-customer-managed-keys).
* You have your Anthropic organization ID (the UUID without the `org_` prefix). Copy it from [Organization](https://platform.claude.com/settings/organization) in the Claude Console or from the **Organization and access** page under **Organization settings** in claude.ai. Whoever creates the key in Azure needs this ID.
* You’re an Organization Admin on Claude Platform, or an Owner or Primary Owner on Claude Enterprise.
* On Claude Platform, you have a workspace that [retains data](https://platform.claude.com/docs/en/manage-claude/cmek-data-retention#data-retention), ideally a new one, because [existing data stays under Anthropic’s key](https://platform.claude.com/docs/en/manage-claude/cmek-how-it-works#when-your-key-takes-effect).
* On Claude Enterprise, you know [which features turn off or change](https://platform.claude.com/docs/en/manage-claude/cmek-coverage-claude-enterprise#turned-off-or-changed).

In Azure:

* You can create keys in your key vault and assign RBAC roles on it.
* You can create service principals in your Entra tenant (Application Administrator, Cloud Application Administrator, or an equivalent custom role).
* The vault has a diagnostic setting for the `AuditEvent` log category. Without one, Anthropic’s key operations leave no audit trail.
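
If the vault has no diagnostic setting yet, the following is a minimal sketch of one way to add it, assuming you send logs to an existing Log Analytics workspace. The function name `enable_audit_logs` and the setting name `cmek-audit` are hypothetical, and Log Analytics is only one possible destination.

```bash
# Sketch: route a vault's AuditEvent logs to a Log Analytics workspace.
# Assumptions: the function name and the setting name "cmek-audit" are hypothetical.
# Usage: enable_audit_logs VAULT_NAME WORKSPACE_RESOURCE_ID
enable_audit_logs() {
  local vault_name="$1" workspace_id="$2" vault_id

  # Diagnostic settings attach to the vault's full resource ID.
  vault_id=$(az keyvault show --name "$vault_name" --query id -o tsv) || return 1

  az monitor diagnostic-settings create \
    --name cmek-audit \
    --resource "$vault_id" \
    --workspace "$workspace_id" \
    --logs '[{"category":"AuditEvent","enabled":true}]'
}
```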

## In Azure: create the key

If **Verify** or **Add** fails when you add the key in Claude, see the [fixes for Azure Key Vault](https://platform.claude.com/docs/en/manage-claude/cmek-troubleshooting#azure-key-vault).

The steps in this section give Anthropic’s multitenant application access to your key. The application is identified by:

* **Name:** `anthropic-cmek-client-us`
* **Client ID:** `8635ae1a-3e5d-44e8-a4ed-e0f614466f87`

Use only this client ID and name. Never use values sent to you by email or chat. The application requests no Microsoft Graph permissions. The role you assign lets it read your key’s metadata and use the key to wrap and unwrap other keys.

### Check the vault

For the lowest latency, use a vault in `northcentralus` or `eastus2`. Before you create the key, run this command in the Azure CLI or Cloud Shell and compare the output with the required values:

```bash
az keyvault show --name <your-vault-name> \
  --query "{sku:properties.sku.name, rbac:properties.enableRbacAuthorization, purge:properties.enablePurgeProtection, pub:properties.publicNetworkAccess, net:properties.networkAcls.defaultAction, ipRules:properties.networkAcls.ipRules, uri:properties.vaultUri, tenantId:properties.tenantId}"
```

| Field | Required value |
| ----- | ----- |
| `sku` | `"premium"` for an [AES key](https://platform.claude.com/docs/en/manage-claude/cmek-azure-key-vault#choose-a-key-type). `"standard"` supports only software-protected RSA keys. |
| `rbac` | `true` |
| `purge` | `true`. If it’s `false` or `null`, turn on purge protection first. You can’t turn it off again. |
| `pub` | `"Enabled"`. Private endpoints aren’t supported. |
| `net` | `"Allow"`, or `"Deny"` with [Anthropic’s outbound IP addresses](https://platform.claude.com/docs/en/api/ip-addresses#outbound-ip-addresses) in `ipRules` |
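
If `purge` or `net` doesn’t match the table, these helpers sketch one way to fix it. The function names are hypothetical, and the address ranges are whatever Anthropic’s outbound IP addresses page lists; none are hard-coded here.

```bash
# Sketch only: both function names are hypothetical.

# Usage: enable_purge_protection VAULT_NAME
# Purge protection can't be turned off again once it's on.
enable_purge_protection() {
  az keyvault update --name "$1" --enable-purge-protection true
}

# Usage: allow_ip_ranges VAULT_NAME RANGE [RANGE...]
# Adds one firewall rule per address range and stops at the first failure.
allow_ip_ranges() {
  local vault_name="$1" range
  shift
  for range in "$@"; do
    az keyvault network-rule add --name "$vault_name" --ip-address "$range" || return 1
  done
}
```

After either change, run the `az keyvault show` command again to confirm the new values.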

Copy `uri` (the vault URI) and `tenantId` (the tenant ID). You need both to add the key in Claude.
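
To script the check, the table’s rules can be sketched as follows. The function name `check_vault` and its messages are hypothetical. The sketch doesn’t compare `ipRules` with Anthropic’s addresses, so it only warns when `net` isn’t `Allow`.

```bash
# Sketch: compare a vault's settings with the required values.
# Assumption: check_vault is a hypothetical helper. It returns 1 if a check fails.
# Usage: check_vault VAULT_NAME
check_vault() {
  local fields sku rbac purge pub net status=0

  # to_string() turns booleans and nulls into words so all five fields are present.
  fields=$(az keyvault show --name "$1" -o tsv --query "join(' ', [
    to_string(properties.sku.name),
    to_string(properties.enableRbacAuthorization),
    to_string(properties.enablePurgeProtection),
    to_string(properties.publicNetworkAccess),
    to_string(properties.networkAcls.defaultAction)])") || return 1
  read -r sku rbac purge pub net <<< "$fields"
  sku=$(printf '%s' "$sku" | tr '[:upper:]' '[:lower:]')

  [ "$sku" = premium ] || echo "WARN sku=$sku: software-protected RSA keys only"
  [ "$rbac" = true ] || { echo "FAIL rbac=$rbac"; status=1; }
  [ "$purge" = true ] || { echo "FAIL purge=$purge"; status=1; }
  [ "$pub" = Enabled ] || { echo "FAIL pub=$pub"; status=1; }
  [ "$net" = Allow ] || echo "WARN net=$net: check the firewall and ipRules by hand"

  return "$status"
}
```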

### Choose a key type

For every new key, Anthropic strongly recommends 256-bit AES. An AES key requires a Premium vault. RSA keys are also supported.

| Key type | `--kty` value | Size | Vault `sku` |
| ----- | ----- | ----- | ----- |
| AES, hardware-protected (strongly recommended) | `oct-HSM` | 256-bit | Premium |
| RSA, hardware-protected | `RSA-HSM` | 3072-bit or larger | Premium |
| RSA, software-protected | `RSA` | 3072-bit or larger | Standard or Premium |

If you already use an RSA key for CMEK, don’t add an AES version to it. Moving an existing key to AES isn’t currently supported.
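
For a new key, the table reduces to a simple rule: use AES when the vault allows it, and software-protected RSA otherwise. A minimal sketch, assuming a hypothetical `key_type_args` helper and the smallest RSA size the table allows:

```bash
# Sketch: pick --kty and --size values for a new key from the vault's sku.
# Assumption: key_type_args is a hypothetical helper.
key_type_args() {
  case "$(printf '%s' "$1" | tr '[:upper:]' '[:lower:]')" in
    premium) echo "--kty oct-HSM --size 256" ;;  # AES, strongly recommended
    standard) echo "--kty RSA --size 3072" ;;    # the only supported type on Standard
    *) echo "unknown sku: $1" >&2; return 1 ;;
  esac
}

key_type_args premium   # --kty oct-HSM --size 256
key_type_args standard  # --kty RSA --size 3072
```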

### Create the key and grant access

On this page, `<ORGANIZATION_UUID>` is your [Anthropic organization ID](https://platform.claude.com/docs/en/manage-claude/cmek-azure-key-vault#prerequisites) in lowercase. To use a key you already have, [add the organization tag](https://platform.claude.com/docs/en/manage-claude/cmek-azure-key-vault#organization-tag) first. If the vault’s `net` is `"Deny"`, run this page’s `az keyvault key` commands from an address the vault allows.
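
The tag must use the lowercase ID without the `org_` prefix, so it can help to build it from the value you copied. In this sketch, the `org_tag` helper and the sample ID are hypothetical, and the format check assumes a standard 8-4-4-4-12 UUID.

```bash
# Sketch: build the value for --tags from an organization ID.
# Assumptions: org_tag is a hypothetical helper; the ID is a standard UUID.
org_tag() {
  local id
  # Drop an "org_" prefix if there is one, then lowercase the rest.
  id=$(printf '%s' "${1#org_}" | tr '[:upper:]' '[:lower:]')

  if ! printf '%s\n' "$id" | grep -Eq '^[0-9a-f]{8}(-[0-9a-f]{4}){3}-[0-9a-f]{12}$'; then
    echo "not a UUID: $id" >&2
    return 1
  fi
  printf 'anthropic-org-%s=true\n' "$id"
}

# Hypothetical ID for illustration.
org_tag 1A2B3C4D-0000-4000-8000-ABCDEF012345
# anthropic-org-1a2b3c4d-0000-4000-8000-abcdef012345=true
```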

<Tabs>
  <Tab title="Azure portal">
    <Steps>
      <Step title="Create Anthropic’s service principal">
        Open Cloud Shell from the portal’s top navigation bar. Run this command:

        ```bash
        az ad sp create --id 8635ae1a-3e5d-44e8-a4ed-e0f614466f87
        ```

        If the service principal already exists, continue to the next step.
      </Step>

      <Step title="Confirm the service principal exists">
        Go to **Microsoft Entra ID > Enterprise applications** and clear the default application-type filter. Search for `anthropic-cmek-client-us`.

        <Frame caption="The anthropic-cmek-client-us service principal in Entra enterprise applications.">
          ![Microsoft Entra enterprise application overview for anthropic-cmek-client-us, showing its Application ID and Object ID.](https://platform.claude.com/docs/images/cmek/azure-service-principal.png)
        </Frame>
      </Step>

      <Step title="Create the key in your vault">
        In Cloud Shell, switch to Bash and run this command. It creates an AES key, limits it to wrapping and unwrapping, and adds the organization tag.

        ```bash
        az keyvault key create \
          --vault-name <your-vault-name> \
          --name <your-key-name> \
          --kty oct-HSM --size 256 \
          --ops wrapKey unwrapKey \
          --tags anthropic-org-<ORGANIZATION_UUID>=true
        ```

        Replace the placeholders:

        * **`<your-vault-name>`:** the name of your key vault
        * **`<your-key-name>`:** a name that no other key in the vault uses (reusing a name adds a new version to the existing key)
        * **`<ORGANIZATION_UUID>`:** your Anthropic organization ID in lowercase

        To create an RSA key instead, replace `--kty oct-HSM --size 256` with `--kty RSA-HSM --size 3072` in a Premium vault or `--kty RSA --size 3072` in any vault.
      </Step>

      <Step title="Open the key’s access control">
        Open your key vault and select **Keys**. Open the key itself, not the vault. Select its **Access control (IAM)** tab and click **Add > Add role assignment**.
      </Step>

      <Step title="Select the role">
        On the **Role** tab, select **Key Vault Crypto Service Encryption User**. Click **Next**.
      </Step>

      <Step title="Add Anthropic’s service principal">
        On the **Members** tab, click **Select members**. Search for `anthropic-cmek-client-us` and select it. Click **Select**, then click **Next**.
      </Step>

      <Step title="Review and assign">
        On the **Review + assign** tab, click **Review + assign**.
      </Step>
    </Steps>
  </Tab>

  <Tab title="Azure CLI">
    <Steps>
      <Step title="Create Anthropic’s service principal">
        ```bash
        az ad sp create --id 8635ae1a-3e5d-44e8-a4ed-e0f614466f87
        ```

        Copy the `id` field from the output.

        If the command exits with an “already exists” error, get the `id` with this command instead:

        ```bash
        az ad sp show --id 8635ae1a-3e5d-44e8-a4ed-e0f614466f87 --query id -o tsv
        ```
      </Step>

      <Step title="Create the key in your vault">
        This command creates an AES key, limits it to wrapping and unwrapping, and adds the organization tag.

        ```bash
        az keyvault key create \
          --vault-name <your-vault-name> \
          --name <your-key-name> \
          --kty oct-HSM --size 256 \
          --ops wrapKey unwrapKey \
          --tags anthropic-org-<ORGANIZATION_UUID>=true
        ```

        Replace the placeholders:

        * **`<your-vault-name>`:** the name of your key vault
        * **`<your-key-name>`:** a name that no other key in the vault uses (reusing a name adds a new version to the existing key)
        * **`<ORGANIZATION_UUID>`:** your Anthropic organization ID in lowercase

        To create an RSA key instead, replace `--kty oct-HSM --size 256` with `--kty RSA-HSM --size 3072` in a Premium vault or `--kty RSA --size 3072` in any vault.
      </Step>

      <Step title="Grant the Anthropic service principal access to your key">
        These commands assign the role on the key itself, not on the whole vault.

        ```bash
        VAULT_ID=$(az keyvault show --name <your-vault-name> --query id -o tsv)

        az role assignment create \
          --role "Key Vault Crypto Service Encryption User" \
          --assignee-object-id <sp-object-id> \
          --assignee-principal-type ServicePrincipal \
          --scope "${VAULT_ID}/keys/<your-key-name>"
        ```

        Replace the placeholders:

        * **`<your-vault-name>`:** the name of your key vault
        * **`<sp-object-id>`:** the `id` value from the first step
        * **`<your-key-name>`:** the name of the key
      </Step>
    </Steps>
  </Tab>
</Tabs>
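
Before you hand the key off, you can check the Azure side yourself. This is a minimal sketch, not the check Claude runs: the `verify_setup` helper and its messages are hypothetical, and it assumes you can read the key and its role assignments.

```bash
# Sketch: confirm the service principal, key operations, tag, and role assignment.
# Assumption: verify_setup is a hypothetical helper. It returns 1 if a check fails.
# Usage: verify_setup VAULT_NAME KEY_NAME ORGANIZATION_UUID
verify_setup() {
  local vault="$1" key="$2" org_uuid="$3" status=0
  local client_id="8635ae1a-3e5d-44e8-a4ed-e0f614466f87"
  local sp_name ops tag vault_id roles

  sp_name=$(az ad sp show --id "$client_id" --query displayName -o tsv)
  ops=$(az keyvault key show --vault-name "$vault" --name "$key" \
    --query "join(',', sort(key.keyOps))" -o tsv)
  tag=$(az keyvault key show --vault-name "$vault" --name "$key" \
    --query "tags.\"anthropic-org-${org_uuid}\"" -o tsv)
  vault_id=$(az keyvault show --name "$vault" --query id -o tsv)
  roles=$(az role assignment list --assignee "$client_id" \
    --scope "${vault_id}/keys/${key}" --query "[].roleDefinitionName" -o tsv)

  [ "$sp_name" = anthropic-cmek-client-us ] || { echo "FAIL service principal"; status=1; }
  [ "$ops" = "unwrapKey,wrapKey" ] || { echo "FAIL key operations: $ops"; status=1; }
  [ "$tag" = true ] || { echo "FAIL organization tag"; status=1; }
  printf '%s\n' "$roles" | grep -Fqx "Key Vault Crypto Service Encryption User" \
    || { echo "FAIL role assignment"; status=1; }

  return "$status"
}
```

A new role assignment can take a few minutes to take effect, so a passing result here doesn’t guarantee that the check in Claude passes right away.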

Whoever adds the key in Claude needs the vault URI, the key name, and the tenant ID.
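
One way to collect the three values, labeled as they appear in Claude, is sketched here. The `print_key_details` helper is hypothetical.

```bash
# Sketch: print the values to enter when adding the key in Claude.
# Assumption: print_key_details is a hypothetical helper.
# Usage: print_key_details VAULT_NAME KEY_NAME
print_key_details() {
  local vault="$1" key="$2" uri tenant
  uri=$(az keyvault show --name "$vault" --query properties.vaultUri -o tsv) || return 1
  tenant=$(az keyvault show --name "$vault" --query properties.tenantId -o tsv) || return 1
  printf 'Vault URI: %s\nKey name: %s\nTenant ID: %s\n' "$uri" "$key" "$tenant"
}
```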

### Add the organization tag to a key you already have

Verification fails without the organization tag. The key must be one of the [supported types](https://platform.claude.com/docs/en/manage-claude/cmek-azure-key-vault#choose-a-key-type).

Instead of creating a key, run this command in the Azure CLI or Cloud Shell. It limits the key to `wrapKey` and `unwrapKey`. It also replaces the current version’s tags, so list any you want to keep in `--tags` as `name=value`.

```bash
az keyvault key set-attributes \
  --vault-name <your-vault-name> \
  --name <your-key-name> \
  --ops wrapKey unwrapKey \
  --tags anthropic-org-<ORGANIZATION_UUID>=true
```
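
If the key has many tags, you can read them first and pass them back with the organization tag. A minimal sketch, assuming a hypothetical `add_org_tag` helper and tag names and values that contain no double quotes, tabs, or line breaks:

```bash
# Sketch: add the organization tag and keep the current version's other tags.
# Assumptions: add_org_tag is a hypothetical helper; tags contain no quotes, tabs, or newlines.
# Usage: add_org_tag VAULT_NAME KEY_NAME ORGANIZATION_UUID
add_org_tag() {
  local vault="$1" key="$2" org_tag="anthropic-org-$3" names name value
  local tags=()

  # List existing tag names; the {} fallback covers a key with no tags.
  names=$(az keyvault key show --vault-name "$vault" --name "$key" \
    --query 'keys(tags || `{}`)' -o tsv) || return 1

  while IFS= read -r name; do
    # Skip blank lines and any earlier copy of the organization tag.
    if [ -z "$name" ] || [ "$name" = "$org_tag" ]; then
      continue
    fi
    value=$(az keyvault key show --vault-name "$vault" --name "$key" \
      --query "tags.\"${name}\"" -o tsv < /dev/null) || return 1
    tags+=("${name}=${value}")
  done <<< "$names"
  tags+=("${org_tag}=true")

  az keyvault key set-attributes --vault-name "$vault" --name "$key" \
    --ops wrapKey unwrapKey --tags "${tags[@]}"
}
```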

You still need to create Anthropic’s service principal and assign it the role on this key, as described in **Create the key and grant access**.

## In Claude: add and attach the key

To script this part on Claude Platform, [use the Admin API](https://platform.claude.com/docs/en/manage-claude/cmek-admin-api) instead.

<Tabs>
  <Tab title="Claude Platform">
    <Steps>
      <Step title="Open the encryption key settings">
        In the Claude Console, open [Encryption keys](https://platform.claude.com/data-controls/retention#encryption-keys) on the Data retention page. If the section isn’t there, select **Organization** from the dropdown menu at the top.
      </Step>

      <Step title="Add the key">
        Under **Encryption keys**, click **Add key**. Enter a **Display name**, select **Azure Key Vault**, and click **Continue**.
      </Step>

      <Step title="Enter the key details">
        Check that your key has the **Organization tag** shown in the dialog box. Enter the **Vault URI**, **Key name**, and **Tenant ID**, leave **Client ID** empty, and click **Add**.
      </Step>

      <Step title="Verify the key">
        In the **Encryption keys** list, click **Verify** next to the key. **Connected** appears when the check passes. If **Connection failed** appears instead, see [Troubleshoot CMEK](https://platform.claude.com/docs/en/manage-claude/cmek-troubleshooting).
      </Step>

      <Step title="Attach the key to a workspace">
        <Warning>
          Attaching a key [can’t be undone](https://platform.claude.com/docs/en/manage-claude/cmek-key-lifecycle#what-each-action-does). You can’t remove it from the workspace or replace it. If the key is deleted, Anthropic can’t recover the data it protects.
        </Warning>

        1. At the top of the Data retention page, select the workspace from the dropdown menu.
        2. Under **Encryption key**, select the key and click **Save**.
        3. Select the checkbox to confirm that you have read the CMEK documentation, then click **Confirm**.

        **Workspace settings updated.** appears. Once the key [takes effect](https://platform.claude.com/docs/en/manage-claude/cmek-how-it-works#when-your-key-takes-effect), the vault’s audit log shows Anthropic’s calls to the key.

        If your organization has [legacy zero data retention (Legacy ZDR)](https://platform.claude.com/docs/en/manage-claude/cmek-data-retention#zdr-organizations), select the workspace, then select **Standard data retention** so that **Encryption key** appears. After you click **Save**, click **Accept** on the data retention terms.
      </Step>
    </Steps>
  </Tab>

  <Tab title="Claude Enterprise">
    On Claude Enterprise, CMEK applies to the whole organization, and you can add only one key.

    <Warning>
      Adding a key [can’t be undone](https://platform.claude.com/docs/en/manage-claude/cmek-key-lifecycle#what-each-action-does). You can’t remove it from the organization or replace it. If the key is deleted, Anthropic can’t recover the data it protects.
    </Warning>

    Adding the key [turns off or changes some features](https://platform.claude.com/docs/en/manage-claude/cmek-coverage-claude-enterprise#turned-off-or-changed) for every user. To try CMEK first, use a separate organization.

    <Steps>
      <Step title="Open the encryption key settings">
        Open the [Data and privacy](https://claude.ai/admin-settings/data-privacy-controls) page under **Organization settings** in claude.ai and find **Encryption keys**.
      </Step>

      <Step title="Add the key">
        Click **Add key**. Enter a **Display name** and select **Azure Key Vault**. Select the checkbox to confirm that you have read the CMEK documentation, then click **Continue**.
      </Step>

      <Step title="Enter the key details">
        Check that your key has the **Organization tag** shown in the dialog box. Enter the **Vault URI**, **Key name**, and **Tenant ID**, leave **Client ID** empty, and click **Add**.
      </Step>

      <Step title="Confirm that the key was added">
        The check can take up to 30 seconds. When **Encryption key configured.** appears, click **Done**. If **The encryption key couldn’t be added.** appears instead, [find the cause and retry](https://platform.claude.com/docs/en/manage-claude/cmek-troubleshooting#claude-ai-add-fails).

        Your key protects data written from then on. Tell your users [which features changed](https://platform.claude.com/docs/en/manage-claude/cmek-coverage-claude-enterprise#turned-off-or-changed).
      </Step>
    </Steps>
  </Tab>
</Tabs>
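
Once the key is in use, you can look for Anthropic’s calls in the vault’s `AuditEvent` logs. This sketch assumes that the logs go to a Log Analytics workspace’s `AzureDiagnostics` table, that the caller’s client ID appears in the `identity_claim_appid_g` column, and that the Azure CLI’s `log-analytics` extension is installed. The `recent_key_calls` helper is hypothetical.

```bash
# Sketch: list the past day's Key Vault calls made by Anthropic's application.
# Assumptions: recent_key_calls is a hypothetical helper; logs land in AzureDiagnostics
# with the caller's client ID in identity_claim_appid_g.
# Usage: recent_key_calls WORKSPACE_GUID
recent_key_calls() {
  local client_id="8635ae1a-3e5d-44e8-a4ed-e0f614466f87"
  local query="AzureDiagnostics
    | where ResourceProvider == 'MICROSOFT.KEYVAULT'
    | where identity_claim_appid_g == '${client_id}'
    | project TimeGenerated, OperationName, ResultSignature
    | order by TimeGenerated desc"

  # --workspace takes the workspace's GUID, not its resource ID. P1D means one day.
  az monitor log-analytics query --workspace "$1" \
    --analytics-query "$query" --timespan P1D -o table
}
```

If your diagnostic setting writes to resource-specific tables instead, the table and column names differ, so adjust the query to match.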