---
title: Set up CMEK with Google Cloud KMS
url: https://platform.claude.com/docs/en/manage-claude/cmek-google-cloud-kms
description: Create a Google Cloud KMS key, give Anthropic access to it, and put it to use in Claude Platform, Claude Enterprise, or Claude Models on Google Cloud (Anthropic managed).
---

To let Claude Code set up this feature for you, run:

```text
/claude-api help me configure a customer-managed encryption key with Google Cloud KMS
```

## Before you start

In Claude:

* Customer-managed encryption keys (CMEK) are [turned on for your organization](https://platform.claude.com/docs/en/manage-claude/cmek#availability).
* The Compliance API is on, and Anthropic has [approved your organization for Access Transparency](https://platform.claude.com/docs/en/manage-claude/access-transparency#access-transparency-with-customer-managed-keys).
* You have your Anthropic organization ID, the UUID without the `org_` prefix. Copy it from [Organization](https://platform.claude.com/settings/organization) in the Claude Console or from the **Organization and access** page under **Organization settings** in claude.ai. Whoever creates the key needs it.
* You’re an Organization Admin on Claude Platform, or an Owner or Primary Owner on Claude Enterprise.
* On Claude Platform, you have a workspace that [retains data](https://platform.claude.com/docs/en/manage-claude/cmek-data-retention#data-retention), ideally a new one, because [existing data stays under Anthropic’s key](https://platform.claude.com/docs/en/manage-claude/cmek-how-it-works#when-your-key-takes-effect).
* On Claude Enterprise, you know [which features turn off or change](https://platform.claude.com/docs/en/manage-claude/cmek-coverage-claude-enterprise#turned-off-or-changed).

In Google Cloud:

* The Cloud KMS API is turned on.
* You can create key rings and keys, and set IAM policy on them (`roles/cloudkms.admin` or equivalent).
* Cloud KMS [Data Access audit logs](https://docs.cloud.google.com/logging/docs/audit/configure-data-access) (Data Read and Data Write) are on, so Cloud Logging records Anthropic’s use of your key. They’re off by default.
* If your Google Cloud organization enforces domain restricted sharing (`constraints/iam.allowedPolicyMemberDomains`), the constraint blocks the grant to Anthropic’s service account. Add a project-level exception, or allow Anthropic’s Cloud Identity customer ID. Contact Anthropic for the ID.
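
You can check most of these Google Cloud items from a shell before you start. This is a minimal, read-only sketch. The `kms_preflight` helper is hypothetical, and it assumes `gcloud` is signed in with permission to read the project’s services, IAM policy, and organization policies.

```bash
# Hypothetical helper: print the settings this guide depends on. Changes nothing.
# Assumption: gcloud is authenticated with read access to the project.
kms_preflight() {
  local project="$1"

  echo "Cloud KMS API (no line below means it is off):"
  gcloud services list --enabled --project="$project" \
    --filter="config.name=cloudkms.googleapis.com" \
    --format="value(config.name)"

  echo "Audit log settings on the project (look for DATA_READ and DATA_WRITE):"
  gcloud projects get-iam-policy "$project" --format="yaml(auditConfigs)"

  echo "Effective domain restricted sharing policy:"
  gcloud resource-manager org-policies describe iam.allowedPolicyMemberDomains \
    --project="$project" --effective
}

# Usage, with a made-up project ID:
# kms_preflight my-project
```

The audit log check reads only the project’s own policy, so settings inherited from a folder or the organization don’t appear there.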

On [Claude Models on Google Cloud (Anthropic managed)](https://platform.claude.com/docs/en/build-with-claude/claude-models-on-google-cloud/anthropic-managed), follow the Claude Platform items and the items that name no product. You need the `roles/claude.admin` IAM role instead of Organization Admin, and you [open the Claude Console from Google Cloud](https://platform.claude.com/docs/en/build-with-claude/claude-models-on-google-cloud/anthropic-managed#using-the-claude-console).

## In Google Cloud: create the key

If **Verify** or **Add** fails later in Claude, see the [fixes for Google Cloud KMS](https://platform.claude.com/docs/en/manage-claude/cmek-troubleshooting#google-cloud-kms).

These steps label the key with your Anthropic organization ID in lowercase (`<ORGANIZATION_UUID>`) and grant access to Anthropic’s service account:

```text wrap
anthropic-cmek-client-us@gcp-anthropic-cmek-clients.iam.gserviceaccount.com
```

Use only this address, never one sent by email or chat.
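
An `org_` prefix or an uppercase letter gives you the wrong label. This minimal sketch builds the label key from the ID you copied. The `org_label_key` helper and the sample ID are hypothetical.

```bash
# Hypothetical helper: print the label key for an Anthropic organization ID.
org_label_key() {
  local uuid
  # Lowercase the ID.
  uuid=$(printf '%s' "$1" | tr '[:upper:]' '[:lower:]')

  # Reject anything that is not in the 8-4-4-4-12 hexadecimal UUID layout.
  if ! printf '%s\n' "$uuid" | grep -Eq '^[0-9a-f]{8}(-[0-9a-f]{4}){3}-[0-9a-f]{12}$'; then
    echo "Not a UUID: $1" >&2
    return 1
  fi

  printf 'anthropic-org-%s\n' "$uuid"
}

# Made-up organization ID.
org_label_key "ABCDEF01-2345-6789-ABCD-EF0123456789"
# prints anthropic-org-abcdef01-2345-6789-abcd-ef0123456789
```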

You can use any Cloud KMS location. For the lowest latency, use `us-east5` or `us-central1`. Anthropic strongly recommends HSM protection.
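
To confirm that a location supports HSM keys before you create a key ring there, you can query its metadata. This is a minimal sketch: the `hsm_available` helper is hypothetical, and it assumes the location reports HSM support in the `metadata.hsmAvailable` field.

```bash
# Hypothetical helper: print whether a Cloud KMS location supports HSM keys.
# Assumption: the location exposes this in metadata.hsmAvailable.
hsm_available() {
  local project="$1" location="$2"
  gcloud kms locations list \
    --project="$project" \
    --filter="locationId=$location" \
    --format="value(metadata.hsmAvailable)"
}

# Usage, with a made-up project ID:
# hsm_available my-project us-east5
```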

To use a key you already have, [add the organization label](https://platform.claude.com/docs/en/manage-claude/cmek-google-cloud-kms#organization-label) first.

<Tabs>
  <Tab title="Google Cloud Console">
    <Steps>
      <Step title="Create or choose a key ring">
        In the Google Cloud console, go to the [Key management](https://console.cloud.google.com/security/kms) page. Open a key ring, or create one in a location such as `us-east5`.
      </Step>

      <Step title="Configure the key">
        Click **Create key** and enter a name. Select these options:

        * **Protection level:** HSM
        * **Key material:** Generated key
        * **Purpose:** Symmetric encrypt/decrypt
        * **Algorithm:** Google symmetric key
      </Step>

      <Step title="Add the organization label">
        Click **Additional settings**, then **Add label**. Enter the organization label:

        * **Key 1:** `anthropic-org-<ORGANIZATION_UUID>`
        * **Value 1:** `true`

        Click **Create**.

        <Frame caption="An HSM-protected symmetric encrypt/decrypt key with the organization label.">
          ![Google Cloud KMS Create key page with HSM protection, symmetric encrypt/decrypt, and the anthropic-org label set to true.](https://platform.claude.com/docs/images/cmek/gcp-create-key-label.png)
        </Frame>
      </Step>

      <Step title="Open the key’s permissions">
        On the key ring details page, select the checkbox next to the key. Open the **Permissions** panel and click **Grant access**.
      </Step>

      <Step title="Grant Anthropic’s service account access to the key">
        Check that **Resource** shows the key, not the key ring or project. Enter these values:

        * **New principals:** `anthropic-cmek-client-us@gcp-anthropic-cmek-clients.iam.gserviceaccount.com`
        * **Role:** Cloud KMS CryptoKey Encrypter/Decrypter

        Click **Add another role** and select **Cloud KMS Viewer**. Click **Save**.

        <Frame caption="Grant the Anthropic service account both roles, scoped to the key.">
          ![Grant access dialog with the Anthropic service account assigned Cloud KMS CryptoKey Encrypter/Decrypter and Viewer roles.](https://platform.claude.com/docs/images/cmek/gcp-grant-access.png)
        </Frame>
      </Step>

      <Step title="Copy the full key resource name">
        On the key ring details page, open the key’s **Actions** menu and click **Copy resource name**.

        <Frame caption="Copy the key's full resource name from the actions menu.">
          ![Google Cloud key ring details with the Copy resource name action highlighted in the key's actions menu.](https://platform.claude.com/docs/images/cmek/gcp-copy-resource-name.png)
        </Frame>
      </Step>
    </Steps>
  </Tab>

  <Tab title="gcloud CLI">
    In each command, replace these placeholders:

    * **`<your-project-id>`:** your Google Cloud project ID
    * **`<region>`:** the key’s location, such as `us-east5`
    * **`<your-keyring-name>`:** the key ring’s name
    * **`<your-key-name>`:** the key’s name
    * **`<ORGANIZATION_UUID>`:** your Anthropic organization ID in lowercase

    <Steps>
      <Step title="Create or choose a key ring">
        Skip this step if you already have a key ring to reuse.

        ```bash
        gcloud kms keyrings create <your-keyring-name> \
          --project=<your-project-id> \
          --location=<region>
        ```
      </Step>

      <Step title="Create the key">
        ```bash
        gcloud kms keys create <your-key-name> \
          --project=<your-project-id> \
          --location=<region> \
          --keyring=<your-keyring-name> \
          --purpose=encryption \
          --protection-level=hsm \
          --labels=anthropic-org-<ORGANIZATION_UUID>=true
        ```

        For software protection, omit `--protection-level=hsm`.
      </Step>

      <Step title="Grant Anthropic’s service account access to the key">
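        Run both commands. The first lets Anthropic encrypt and decrypt with the key, and the second lets it read the key’s metadata: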

        ```bash
        gcloud kms keys add-iam-policy-binding <your-key-name> \
          --project=<your-project-id> \
          --location=<region> \
          --keyring=<your-keyring-name> \
          --member="serviceAccount:anthropic-cmek-client-us@gcp-anthropic-cmek-clients.iam.gserviceaccount.com" \
          --role=roles/cloudkms.cryptoKeyEncrypterDecrypter
        ```

        ```bash
        gcloud kms keys add-iam-policy-binding <your-key-name> \
          --project=<your-project-id> \
          --location=<region> \
          --keyring=<your-keyring-name> \
          --member="serviceAccount:anthropic-cmek-client-us@gcp-anthropic-cmek-clients.iam.gserviceaccount.com" \
          --role=roles/cloudkms.viewer
        ```
      </Step>

      <Step title="Get the full key resource name">
        ```bash
        gcloud kms keys describe <your-key-name> \
          --project=<your-project-id> \
          --location=<region> \
          --keyring=<your-keyring-name> \
          --format="value(name)"
        ```
      </Step>
    </Steps>
  </Tab>
</Tabs>
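
Whichever tab you followed, you can confirm that both roles landed on the key itself. This is a minimal sketch: the `check_anthropic_roles` helper and its arguments are hypothetical, and it assumes you can read the key’s IAM policy.

```bash
# Hypothetical helper: succeed only if both roles are bound on the key.
# Assumption: the caller can read the key's IAM policy.
check_anthropic_roles() {
  local project="$1" region="$2" keyring="$3" key="$4"
  local account="anthropic-cmek-client-us@gcp-anthropic-cmek-clients.iam.gserviceaccount.com"
  local roles role

  # List one role per line for the bindings that include the service account.
  roles=$(gcloud kms keys get-iam-policy "$key" \
    --project="$project" \
    --location="$region" \
    --keyring="$keyring" \
    --flatten="bindings[].members" \
    --filter="bindings.members:$account" \
    --format="value(bindings.role)") || return 1

  for role in roles/cloudkms.cryptoKeyEncrypterDecrypter roles/cloudkms.viewer; do
    if ! printf '%s\n' "$roles" | grep -Fqx "$role"; then
      echo "Missing role: $role" >&2
      return 1
    fi
  done

  echo "Both roles are granted on the key."
}

# Usage, with made-up names:
# check_anthropic_roles my-project us-east5 my-keyring my-key
```

The command reads only the key’s own policy, so a grant made on the key ring or project by mistake shows up as a missing role.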

Whoever adds the key in Claude needs its full resource name, in this format:

```text wrap
projects/<your-project-id>/locations/<region>/keyRings/<your-keyring-name>/cryptoKeys/<your-key-name>
```
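
Before you hand the name over, you can check that it matches this format. A key ring name stops too early, and a key version name has an extra `/cryptoKeyVersions/` segment. This is a minimal sketch; the `is_key_resource_name` helper and the sample names are hypothetical, and it checks only the shape, not whether the key exists.

```bash
# Hypothetical helper: succeed only for a name that ends at the key segment.
is_key_resource_name() {
  printf '%s\n' "$1" |
    grep -Eq '^projects/[^/]+/locations/[^/]+/keyRings/[^/]+/cryptoKeys/[^/]+$'
}

# Made-up names: a key, then one of its versions.
key="projects/my-project/locations/us-east5/keyRings/my-keyring/cryptoKeys/my-key"
for name in "$key" "$key/cryptoKeyVersions/1"; do
  if is_key_resource_name "$name"; then echo "valid"; else echo "invalid"; fi
done
# prints valid, then invalid
```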

### Add the organization label to a key you already have

Verification fails unless the key has the label `anthropic-org-<ORGANIZATION_UUID>` set to `true`, with your Anthropic organization ID in lowercase. To add the label, run:

```bash
gcloud kms keys update <your-key-name> \
  --project=<your-project-id> \
  --location=<region> \
  --keyring=<your-keyring-name> \
  --update-labels=anthropic-org-<ORGANIZATION_UUID>=true
```

Take the project ID, region, key ring name, and key name from the key’s full resource name. The command keeps the key’s existing labels. Then continue with [the steps that grant access](https://platform.claude.com/docs/en/manage-claude/cmek-google-cloud-kms#encryption-key-setup).
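
If you have the resource name at hand, a script can pull those values out and run the same command. This is a minimal sketch: the `add_org_label` helper and the sample values are hypothetical, and it assumes you pass a full key resource name and the UUID without the `org_` prefix.

```bash
# Hypothetical helper: add the organization label using the key's resource name.
# Assumption: $1 is a full key resource name and $2 is the UUID without org_.
add_org_label() {
  local name="$1" uuid project region keyring key
  uuid=$(printf '%s' "$2" | tr '[:upper:]' '[:lower:]')

  # The values sit in the even-numbered, slash-separated fields.
  project=$(printf '%s\n' "$name" | cut -d/ -f2)
  region=$(printf '%s\n' "$name" | cut -d/ -f4)
  keyring=$(printf '%s\n' "$name" | cut -d/ -f6)
  key=$(printf '%s\n' "$name" | cut -d/ -f8)

  gcloud kms keys update "$key" \
    --project="$project" \
    --location="$region" \
    --keyring="$keyring" \
    --update-labels="anthropic-org-$uuid=true"
}

# Usage, with made-up values:
# add_org_label projects/my-project/locations/us-east5/keyRings/my-keyring/cryptoKeys/my-key \
#   abcdef01-2345-6789-abcd-ef0123456789
```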

## In Claude: add and attach the key

To script this part on Claude Platform, [use the Admin API](https://platform.claude.com/docs/en/manage-claude/cmek-admin-api) instead.

On Claude Models on Google Cloud (Anthropic managed), follow the steps in the **Claude Platform** tab.

<Tabs>
  <Tab title="Claude Platform">
    <Steps>
      <Step title="Open the encryption key settings">
        In the Claude Console, open [Encryption keys](https://platform.claude.com/data-controls/retention#encryption-keys) on the Data retention page. If the section isn’t there, select **Organization** from the dropdown menu at the top.
      </Step>

      <Step title="Add the key">
        Under **Encryption keys**, click **Add key** and enter a **Display name**. If the dialog box asks for a provider, select **Google Cloud KMS** and click **Continue**.
      </Step>

      <Step title="Enter the key resource name">
        Check that your key has the **Organization label** shown in the dialog box. Paste the key’s full resource name into **Key resource name** and click **Add**.
      </Step>

      <Step title="Verify the key">
        In the **Encryption keys** list, click **Verify** next to the key. **Connected** appears when the check passes. If **Connection failed** appears instead, see [Troubleshoot CMEK](https://platform.claude.com/docs/en/manage-claude/cmek-troubleshooting).
      </Step>

      <Step title="Attach the key to a workspace">
        <Warning>
          Attaching a key [can’t be undone](https://platform.claude.com/docs/en/manage-claude/cmek-key-lifecycle#what-each-action-does). You can’t remove it from the workspace or replace it. If the key is deleted, Anthropic can’t recover the data it protects.
        </Warning>

        1. At the top of the Data retention page, select the workspace from the dropdown menu.
        2. Under **Encryption key**, select the key and click **Save**.
        3. Select the checkbox to confirm that you have read the CMEK documentation, then click **Confirm**.

        **Workspace settings updated.** appears. Once the key [takes effect](https://platform.claude.com/docs/en/manage-claude/cmek-how-it-works#when-your-key-takes-effect), the Cloud KMS Data Access audit logs in Cloud Logging show Anthropic’s calls to the key.

        If your organization has [legacy zero data retention (Legacy ZDR)](https://platform.claude.com/docs/en/manage-claude/cmek-data-retention#zdr-organizations), select **Standard data retention** after you select the workspace so that **Encryption key** appears. After you click **Save**, click **Accept** on the data retention terms.
      </Step>
    </Steps>
  </Tab>

  <Tab title="Claude Enterprise">
    On Claude Enterprise, CMEK applies to the whole organization, and you can add only one key.

    <Warning>
      Adding a key [can’t be undone](https://platform.claude.com/docs/en/manage-claude/cmek-key-lifecycle#what-each-action-does). You can’t remove it from the organization or replace it. If the key is deleted, Anthropic can’t recover the data it protects.
    </Warning>

    Adding the key [turns off or changes some features](https://platform.claude.com/docs/en/manage-claude/cmek-coverage-claude-enterprise#turned-off-or-changed) for every user. To try CMEK first, use a separate organization.

    <Steps>
      <Step title="Open the encryption key settings">
        Open the [Data and privacy](https://claude.ai/admin-settings/data-privacy-controls) page under **Organization settings** in claude.ai and find **Encryption keys**.
      </Step>

      <Step title="Add the key">
        Click **Add key**. Enter a **Display name** and select **Google Cloud KMS**. Select the checkbox to confirm that you have read the CMEK documentation, then click **Continue**.
      </Step>

      <Step title="Enter the key resource name">
        Check that your key has the **Organization label** shown in the dialog box. Paste the key’s full resource name into **Key resource name** and click **Add**.
      </Step>

      <Step title="Confirm that the key was added">
        The check can take up to 30 seconds. When **Encryption key configured.** appears, click **Done**. If **The encryption key couldn’t be added.** appears instead, [find the cause and retry](https://platform.claude.com/docs/en/manage-claude/cmek-troubleshooting#claude-ai-add-fails).

        Your key protects data written from then on. Tell your users [which features changed](https://platform.claude.com/docs/en/manage-claude/cmek-coverage-claude-enterprise#turned-off-or-changed).
      </Step>
    </Steps>
  </Tab>
</Tabs>
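
Once the key is in use, you can look for Anthropic’s calls in Cloud Logging. This is a minimal sketch: the `anthropic_key_calls` helper and the one-day, 20-entry window are hypothetical choices. It assumes Data Access audit logs are on and that the entries record Anthropic’s service account as the caller.

```bash
# Hypothetical helper: list recent Cloud KMS calls by Anthropic's service account.
# Assumptions: Data Access audit logs are on, and entries record the caller's email.
anthropic_key_calls() {
  local project="$1" key_name="$2"
  local account="anthropic-cmek-client-us@gcp-anthropic-cmek-clients.iam.gserviceaccount.com"
  local filter

  filter="protoPayload.serviceName=\"cloudkms.googleapis.com\""
  filter="$filter AND protoPayload.authenticationInfo.principalEmail=\"$account\""
  # The ":" operator matches a substring, so entries for key versions match too.
  filter="$filter AND protoPayload.resourceName:\"$key_name\""

  gcloud logging read "$filter" \
    --project="$project" \
    --freshness=1d \
    --limit=20 \
    --format="table(timestamp, protoPayload.methodName)"
}

# Usage, with made-up names:
# anthropic_key_calls my-project \
#   projects/my-project/locations/us-east5/keyRings/my-keyring/cryptoKeys/my-key
```

An empty result can mean that the key hasn’t taken effect yet or that the audit logs are off.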