---
title: Troubleshoot CMEK
url: https://platform.claude.com/docs/en/manage-claude/cmek-troubleshooting
description: Find the cause and fix for a CMEK error message, a failed verification, or an unexpected log entry.
---

**Verify** in the Claude Console, **Add** on claude.ai, and the Admin API’s validate call all run the same check on your key. When the check fails (**Connection failed** in the Claude Console), see the causes for [AWS KMS](https://platform.claude.com/docs/en/manage-claude/cmek-troubleshooting#aws-kms), [Google Cloud KMS](https://platform.claude.com/docs/en/manage-claude/cmek-troubleshooting#google-cloud-kms), or [Azure Key Vault](https://platform.claude.com/docs/en/manage-claude/cmek-troubleshooting#azure-key-vault).

If a feature stopped working, it might be one that customer-managed encryption keys (CMEK) turn off. Check the [Claude Platform list](https://platform.claude.com/docs/en/manage-claude/cmek-coverage-claude-platform#turned-off-or-changed) or [Claude Enterprise list](https://platform.claude.com/docs/en/manage-claude/cmek-coverage-claude-enterprise#turned-off-or-changed).

If nothing here fits, contact your Anthropic account team.

## Requests fail after setup

### `cmek_key_disabled`

```text wrap
Customer-managed encryption key is disabled or revoked. Re-enable the key to restore access.
```

This 400 error means your key management service refused Anthropic’s call. Check these causes in order:

1. The key is disabled.
2. Anthropic’s access to the key was removed. [Your setup page](https://platform.claude.com/docs/en/manage-claude/cmek#set-it-up) shows the access Anthropic needs.
3. On AWS KMS, the key policy [lists workspaces](https://platform.claude.com/docs/en/manage-claude/cmek-aws-kms-workspaces) but not this one.
4. On AWS KMS, an IP condition blocks [Anthropic’s outbound IP addresses](https://platform.claude.com/docs/en/api/ip-addresses#outbound-ip-addresses).

Fix the cause to restore access. [Two limits apply](https://platform.claude.com/docs/en/manage-claude/cmek-key-lifecycle#restore-access) when access returns.
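
For a key in AWS KMS, you can check causes 1 and 4 from the command line. This is a minimal sketch, assuming the AWS CLI is signed in to the key’s account and that any IP condition uses the `aws:SourceIp` condition key. The `check_disabled_causes` name is hypothetical.

```bash
# Hypothetical helper: checks causes 1 and 4 for a key in AWS KMS.
check_disabled_causes() {
  local region="$1" key_arn="$2" key_state policy

  # Cause 1: print the key state, for example Enabled or Disabled.
  key_state=$(aws kms describe-key --region "$region" --key-id "$key_arn" \
    --query KeyMetadata.KeyState --output text) || return 1
  echo "Key state: $key_state"

  # Cause 4: search the key policy text for an IP condition.
  # Assumption: the condition uses aws:SourceIp.
  policy=$(aws kms get-key-policy --region "$region" --key-id "$key_arn" \
    --policy-name default --query Policy --output text) || return 1
  if printf '%s\n' "$policy" | grep -qi 'aws:SourceIp'; then
    echo "IP condition: found"
  else
    echo "IP condition: none"
  fi
}
```

Run it as `check_disabled_causes <REGION> <KEY_ARN>`. A found IP condition isn’t always the cause, so compare its ranges with Anthropic’s outbound IP addresses.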

### `cmek_key_network_blocked`

```text wrap
The request to your key management service was blocked by its network access controls (for example, a KMS firewall or IP allowlist). Verify that your KMS network rules allow requests from Anthropic's published IP addresses, or contact Anthropic support if your configuration looks correct.
```

This 400 error means your key management service’s network rules blocked Anthropic’s call, so the key itself might be healthy. Allow [Anthropic’s published IP addresses](https://platform.claude.com/docs/en/api/ip-addresses) in those rules.
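
As one example, this sketch adds IP ranges to the firewall of an Azure key vault. It assumes the Azure CLI is signed in with permission to change the vault and that you copy the ranges from the published list. The `allow_ranges_on_vault` name is hypothetical, and other key management services use different commands.

```bash
# Hypothetical helper: adds each given IP range to an Azure key vault's firewall.
# Assumption: the ranges are copied from Anthropic's published IP address list.
allow_ranges_on_vault() {
  local vault="$1" range
  shift

  for range in "$@"; do
    # Add one rule per range, and stop at the first failure.
    az keyvault network-rule add --name "$vault" --ip-address "$range" \
      --output none || return 1
  done
}
```

Run it as `allow_ranges_on_vault <VAULT_NAME> <IP_RANGE_1> <IP_RANGE_2>`.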

### `cmek_key_unreachable`

```text wrap
The workspace's customer-managed encryption key could not be reached. Try again shortly. If this continues, check that the key is available in your key management service, or contact Anthropic support.
```

This 503 error means [Anthropic couldn’t reach your key](https://platform.claude.com/docs/en/manage-claude/cmek-key-lifecycle#unreachable-key). Retry the request.
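
One way to retry is with exponential backoff. This minimal sketch assumes you send the request with `curl` and decides from the HTTP status alone. The `retry_on_503` name, the `response.json` file, the five-attempt limit, and the delays are illustrative assumptions, not Anthropic recommendations.

```bash
# Hypothetical helper: repeats a curl request while it returns HTTP 503.
# Prints the final status code and saves the last body to response.json.
retry_on_503() {
  # Assumption: five attempts and a one-second first delay are example values.
  local max_attempts=5 attempt=1 delay=1 http_code

  while true; do
    http_code=$(curl --silent --output response.json \
      --write-out '%{http_code}' "$@") || return 1

    # Stop on any other status, or when no attempts are left.
    if [ "$http_code" != 503 ] || [ "$attempt" -ge "$max_attempts" ]; then
      echo "$http_code"
      return 0
    fi

    # Wait, then double the delay for the next attempt.
    sleep "$delay"
    delay=$((delay * 2))
    attempt=$((attempt + 1))
  done
}
```

Pass it the same arguments you would pass to `curl`. It doesn’t retry a 400, because `cmek_key_disabled` and `cmek_key_network_blocked` need a fix on your side first.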

## Verification fails: AWS KMS

| Cause | Fix |
| ----- | ----- |
| Wrong organization ID | The `org_uuid` condition must list [your Anthropic organization ID](https://platform.claude.com/docs/en/manage-claude/cmek-aws-kms#prerequisites), the UUID without the `org_` prefix. |
| A workspace is missing from the policy | A `compartment_uuid` condition must [list the compartment ID](https://platform.claude.com/docs/en/manage-claude/cmek-aws-kms-workspaces) of each workspace the key is attached to. |
| Access granted through IAM instead of the key policy | Anthropic’s role needs access in [the key policy itself](https://platform.claude.com/docs/en/manage-claude/cmek-aws-kms#key-policy). |

To print the key policy, run:

```bash
# Print the policy as plain JSON instead of an escaped string.
aws kms get-key-policy \
  --region <REGION> \
  --key-id <KEY_ARN> \
  --policy-name default \
  --query Policy \
  --output text
```
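
The three causes in the table can be sketched as a text search of the policy. This assumes the AWS CLI is signed in to the key’s account and that `anthropic-cmek-client-us` is the role your setup page lists. The `check_policy_values` name is hypothetical.

```bash
# Hypothetical helper: reports which expected values appear in the key policy.
check_policy_values() {
  local region="$1" key_arn="$2" org_uuid="$3" policy value
  # Assumption: this is the Anthropic role that your setup page lists.
  local role="arn:aws:iam::915198916910:role/anthropic-cmek-client-us"
  shift 3  # The remaining arguments are compartment IDs.

  policy=$(aws kms get-key-policy --region "$region" --key-id "$key_arn" \
    --policy-name default --query Policy --output text) || return 1

  for value in "$org_uuid" "$role" "$@"; do
    # Match the quotes too, so an ID that still has the org_ prefix is missing.
    if printf '%s\n' "$policy" | grep -qF "\"$value\""; then
      echo "found: $value"
    else
      echo "missing: $value"
    fi
  done
}
```

Run it as `check_policy_values <REGION> <KEY_ARN> <ORG_UUID> <COMPARTMENT_UUID>`, and leave out the compartment IDs if your policy has no `compartment_uuid` condition. The search only shows that a value is present, so read the policy to confirm it’s in the right statement.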

### A key that already protects data

If you’re [replacing the policy on a key](https://platform.claude.com/docs/en/manage-claude/cmek-aws-kms-workspaces#replace-the-key-policy) that already protects data, add this statement so Anthropic can still decrypt that data. In its condition, list the compartment ID of every workspace the key is or was attached to.

```json
{
  "Sid": "AllowAnthropicCMEKDecryptExistingData",
  "Effect": "Allow",
  "Principal": {
    "AWS": "arn:aws:iam::915198916910:role/anthropic-cmek-client-us"
  },
  "Action": "kms:Decrypt",
  "Resource": "*",
  "Condition": {
    "StringEquals": {
      "kms:EncryptionContext:anthropic:compartment_uuid": ["<COMPARTMENT_UUID>"]
    }
  }
}
```
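
If the key covers several workspaces, you can fill in the list and append the statement with `jq`. This is a minimal sketch, assuming `jq` 1.6 or later, the statement above saved to a file, and a new policy file whose `Statement` is an array. The `add_decrypt_statement` name and the file names are hypothetical.

```bash
# Hypothetical helper: prints the policy with the decrypt statement appended.
# Assumption: the policy's Statement field is a JSON array.
add_decrypt_statement() {
  local policy_file="$1" statement_file="$2"
  shift 2  # The remaining arguments are compartment IDs.

  # Replace the placeholder list with the IDs, then append the statement.
  jq --slurpfile stmt "$statement_file" '
    .Statement += [
      $stmt[0]
      | .Condition.StringEquals["kms:EncryptionContext:anthropic:compartment_uuid"] = $ARGS.positional
    ]' --args "$@" < "$policy_file"
}
```

Run it as `add_decrypt_statement policy.json statement.json <COMPARTMENT_UUID_1> <COMPARTMENT_UUID_2> > new-policy.json`. It changes nothing in AWS, so you can review the result before you apply it.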

## Verification fails: Google Cloud KMS

| Cause | Fix |
| ----- | ----- |
| Wrong organization label | The key needs the [organization label](https://platform.claude.com/docs/en/manage-claude/cmek-google-cloud-kms#organization-label), with your Anthropic organization ID in lowercase. |
| Domain restricted sharing | This organization policy blocks the grant to Anthropic’s service account. [Add an exception](https://platform.claude.com/docs/en/manage-claude/cmek-google-cloud-kms#prerequisites). |
| Disabled or destroyed key version | The key’s primary version must be enabled. |

To check the grant to Anthropic’s service account, print the key’s IAM policy:

```bash
gcloud kms keys get-iam-policy <your-key-name> \
  --project=<your-project-id> \
  --location=<region> \
  --keyring=<your-keyring-name>
```
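
The label and key version causes can be checked in a similar way. This minimal sketch assumes the `gcloud` CLI is signed in with read access to the key. It searches the key's labels for `anthropic-org-<ORGANIZATION_UUID>=true`, with your organization ID in lowercase. The `check_gcp_key` name is hypothetical.

```bash
# Hypothetical helper: prints the primary version's state and looks for the organization label.
check_gcp_key() {
  local project="$1" location="$2" keyring="$3" key="$4" org_id version_state labels

  # The organization ID in the label must be lowercase, so lowercase the ID before searching.
  org_id=$(printf '%s' "$5" | tr '[:upper:]' '[:lower:]')

  version_state=$(gcloud kms keys describe "$key" --project="$project" \
    --location="$location" --keyring="$keyring" \
    --format='value(primary.state)') || return 1
  echo "Primary version: $version_state"

  # The label is anthropic-org-<ORGANIZATION_UUID>=true.
  labels=$(gcloud kms keys describe "$key" --project="$project" \
    --location="$location" --keyring="$keyring" \
    --format='json(labels)') || return 1
  if printf '%s\n' "$labels" | grep -qF "\"anthropic-org-$org_id\": \"true\""; then
    echo "Organization label: found"
  else
    echo "Organization label: missing"
  fi
}
```

Run it as `check_gcp_key <your-project-id> <region> <your-keyring-name> <your-key-name> <your-organization-id>`. The primary version should be `ENABLED`.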

## Verification fails: Azure Key Vault

| Cause | Fix |
| ----- | ----- |
| Wrong organization tag | The key’s current version needs the [organization tag](https://platform.claude.com/docs/en/manage-claude/cmek-azure-key-vault#organization-tag). |
| Unsupported key type, or an AES key shorter than 256 bits | [Create a key](https://platform.claude.com/docs/en/manage-claude/cmek-azure-key-vault#create-the-key-and-grant-access) of a [supported type](https://platform.claude.com/docs/en/manage-claude/cmek-azure-key-vault#choose-a-key-type), then add that key instead. |
| Role assignment not yet in effect | A new role assignment can take a few minutes. Wait, then try again. |
| The vault’s network rules block Anthropic | Check the rules against the [vault settings Anthropic needs](https://platform.claude.com/docs/en/manage-claude/cmek-azure-key-vault#check-your-vault-configuration). |
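
To see the settings behind these causes in one place, you can print them with the Azure CLI. This read-only sketch assumes a standard key vault (not a Managed HSM) and an account that can read the key, the vault, and its role assignments. The `show_azure_key_setup` name is hypothetical.

```bash
# Hypothetical helper: prints the settings to compare with the setup page.
# Assumption: the key is in a standard key vault, not a Managed HSM.
show_azure_key_setup() {
  local vault="$1" key="$2" vault_id

  # Tags and key type. Without --version, this shows the latest key version.
  az keyvault key show --vault-name "$vault" --name "$key" \
    --query '{tags: tags, keyType: key.kty}' || return 1

  # Role assignments on the key, including those inherited from parent scopes.
  vault_id=$(az keyvault show --name "$vault" --query id --output tsv) || return 1
  az role assignment list --scope "$vault_id/keys/$key" \
    --include-inherited --output table || return 1

  # The vault's network rules.
  az keyvault network-rule list --name "$vault"
}
```

Run it as `show_azure_key_setup <VAULT_NAME> <KEY_NAME>`.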

## Attaching fails on Claude Platform on AWS

Claude Platform on AWS has no **Verify** step, so a problem with the key shows when you attach it.

| Cause | Fix |
| ----- | ----- |
| Key policy mismatch | Print the key policy with the [`get-key-policy` command](https://platform.claude.com/docs/en/manage-claude/cmek-troubleshooting#aws-kms) and compare it with the [policy on the setup page](https://platform.claude.com/docs/en/manage-claude/cmek-claude-platform-on-aws#prepare-the-key-policy). |
| The key policy leaves out the workspace | If your key policy lists workspaces, [add this workspace to each list](https://platform.claude.com/docs/en/manage-claude/cmek-claude-platform-on-aws#add-a-workspace). If it doesn’t, check that the [`aws:SourceArn` condition](https://platform.claude.com/docs/en/manage-claude/cmek-claude-platform-on-aws#source-arn-condition) matches this workspace’s ARN. Don’t remove that condition. |
| The key policy has an `aws:SourceAccount` condition | Remove it from both service principal statements and keep `aws:SourceArn`. Anthropic’s calls to your key send only the source ARN. |
| Key selected while creating a workspace | A key policy that lists workspaces can’t list one that doesn’t exist yet. Create the workspace without the key, then [add it to the key policy](https://platform.claude.com/docs/en/manage-claude/cmek-claude-platform-on-aws#add-a-workspace). |
| Key state or location | The key must be enabled, single-Region, and in the same AWS account and Region as the workspace. |
| Missing permissions | The principal you’re signed in as needs `kms:DescribeKey`, `kms:Encrypt`, and `kms:Decrypt` on the key. |
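
The key state, location, and `aws:SourceAccount` causes can be sketched as one check. This assumes a key ARN in the standard `aws` partition and an AWS CLI signed in as the same principal you use to attach the key. The `check_key_for_attach` name is hypothetical.

```bash
# Hypothetical helper: checks a key's location, state, and policy before attaching.
check_key_for_attach() {
  local key_arn="$1" account="$2" region="$3" policy

  # A key ARN contains its Region and account, so compare them with the workspace's.
  # Assumption: the key is in the standard aws partition.
  case "$key_arn" in
    arn:aws:kms:"$region":"$account":key/*) echo "Location: match" ;;
    *) echo "Location: mismatch"; return 1 ;;
  esac

  # Print the state and whether the key is multi-Region.
  aws kms describe-key --region "$region" --key-id "$key_arn" \
    --query 'KeyMetadata.{State: KeyState, MultiRegion: MultiRegion}' || return 1

  # Search the key policy text for the condition that must be removed.
  policy=$(aws kms get-key-policy --region "$region" --key-id "$key_arn" \
    --policy-name default --query Policy --output text) || return 1
  if printf '%s\n' "$policy" | grep -qi 'aws:SourceAccount'; then
    echo "aws:SourceAccount: found"
  else
    echo "aws:SourceAccount: none"
  fi
}
```

Run it as `check_key_for_attach <KEY_ARN> <AWS_ACCOUNT_ID> <REGION>` with the workspace’s account and Region. It doesn’t test `kms:Encrypt` or `kms:Decrypt`.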

If attaching still fails, find the denied `kms:` event in CloudTrail in the key’s account. It shows the calling principal and, for cryptographic calls, the encryption context. Fix the cause, then click **Save** again.
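
One way to find that event is to search CloudTrail event history from the command line. This minimal sketch assumes the AWS CLI is signed in to the key’s account, `jq` is installed, and the denial is logged with an error code that starts with `AccessDenied`. The `list_denied_kms_events` name is hypothetical.

```bash
# Hypothetical helper: lists denied KMS calls since the given start time.
list_denied_kms_events() {
  local region="$1" start_time="$2"

  # Each CloudTrailEvent value is a JSON string, so jq parses it with fromjson.
  # Assumption: the denial's errorCode starts with AccessDenied.
  aws cloudtrail lookup-events --region "$region" \
    --lookup-attributes AttributeKey=EventSource,AttributeValue=kms.amazonaws.com \
    --start-time "$start_time" \
    --query 'Events[].CloudTrailEvent' --output json |
    jq -c '.[] | fromjson
      | select((.errorCode // "") | startswith("AccessDenied"))
      | {eventTime, eventName, caller: .userIdentity,
         context: .requestParameters.encryptionContext}'
}
```

Run it as `list_denied_kms_events <REGION> <START_TIME>`, with a start time just before the failed attempt. `context` is `null` when the event has no encryption context.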

## Attaching or adding a key is refused

### The workspace doesn’t retain data

```text wrap
CMEK keys can only be attached to workspaces in this organization that have inference data retention enabled.
```

[Your organization uses legacy zero data retention (Legacy ZDR)](https://platform.claude.com/docs/en/manage-claude/cmek-data-retention#zdr-organizations), and a key needs a workspace that retains data. Switch the workspace to **Standard data retention** first.

### The workspace has no Encryption key setting

Only [a workspace that retains data](https://platform.claude.com/docs/en/manage-claude/cmek-data-retention#data-retention) has this setting, so select **Standard data retention** for the workspace first.

### There is no Encryption keys section

In the Claude Console, select **Organization** from the dropdown menu at the top of the Data retention page. If the section is still missing, either your role doesn’t include access to it or CMEK isn’t turned on for your organization. Your Anthropic account team turns CMEK on.

### The workspace already has a key

```text wrap
This workspace already has a different external key attached.
```

A workspace’s key can’t be replaced, so [create a new workspace](https://platform.claude.com/docs/en/manage-claude/cmek-key-lifecycle#change-keys) for a different key.

### Adding a key on claude.ai fails

```text wrap
The encryption key couldn’t be added.
```

The check on your key failed. Find the cause for [AWS KMS](https://platform.claude.com/docs/en/manage-claude/cmek-troubleshooting#aws-kms), [Google Cloud KMS](https://platform.claude.com/docs/en/manage-claude/cmek-troubleshooting#google-cloud-kms), or [Azure Key Vault](https://platform.claude.com/docs/en/manage-claude/cmek-troubleshooting#azure-key-vault). To retry, click **Add key** again. The dialog box opens with your earlier details. Select the checkbox, click **Continue**, then click **Add**.

## Expected errors in CloudTrail

On Claude Platform and Claude Enterprise, Anthropic checks the key whenever you verify it, attach it to a workspace, or view it on claude.ai. Each check adds four expected access-denied errors to CloudTrail.

To filter them out, match all three of these event fields:

* `requestParameters.encryptionContext.associatedData`: `Y21lay12YWxpZGF0aW9u`
* `userIdentity.accountId`: `915198916910`
* `resources.ARN`: `arn:aws:kms:<REGION>:<AWS_ACCOUNT_ID>:key/<KEY_ID>`

The first value alone isn’t enough, because any caller can set it.
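
The three-value match can be sketched as a `jq` filter. This assumes `jq` is installed and the input is an uncompressed CloudTrail log file with a top-level `Records` array. The `drop_expected_errors` name is hypothetical.

```bash
# Hypothetical helper: prints every event except those that match all three values.
# Assumption: standard input is a CloudTrail log file with a Records array.
drop_expected_errors() {
  local key_arn="$1"

  jq -c --arg arn "$key_arn" '
    .Records[]
    | select(
        (.requestParameters.encryptionContext.associatedData == "Y21lay12YWxpZGF0aW9u"
          and .userIdentity.accountId == "915198916910"
          and any(.resources[]?; .ARN == $arn))
        | not
      )'
}
```

Run it as `gunzip -c <LOG_FILE>.json.gz | drop_expected_errors <KEY_ARN>`. The filter compares parsed fields rather than searching the raw text, so an event from another account stays visible even when it sends the same `associatedData` value (base64 for `cmek-validation`).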