---
title: What happens when you rotate, disable, or delete your encryption key
url: https://platform.claude.com/docs/en/manage-claude/cmek-key-lifecycle
description: What each action on your key does to your data, how soon, and whether you can undo it.
---

With customer-managed encryption keys (CMEK), your key lives in your key management service (KMS), and Claude keeps a record that points to it. Deleting the key and deleting the record are different actions.

## What each action does

<Frame>
  ![Key states: attaching is one-way, a disabled key can be re-enabled, and Anthropic can't recover data once the key is deleted.](https://platform.claude.com/docs/images/cmek/key-states.svg)

  * Key states
    * Not attached
    * In use: Claude reads and writes your data
    * Unavailable: requests fail
    * Deleted: Anthropic can't recover your data
  * What moves a key between states
    * From Not attached to In use: attach the key
    * From In use to Unavailable: disable the key or remove access (within 1 hour)
    * From Unavailable to In use: re-enable the key or restore access
    * From In use to Deleted: delete the key
    * From Unavailable to Deleted: delete the key
</Frame>
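
If you write runbooks or tooling around your key, it can help to model the diagram as a transition table. This is a minimal sketch. The `KeyState` enum, the action labels, and both functions are hypothetical names for illustration and aren’t part of any Claude API.

```python
from enum import Enum


class KeyState(Enum):
    """Hypothetical names for the four states in the diagram."""

    NOT_ATTACHED = "not attached"
    IN_USE = "in use"
    UNAVAILABLE = "unavailable"
    DELETED = "deleted"


# One entry per arrow in the diagram. The action labels are hypothetical.
TRANSITIONS = {
    (KeyState.NOT_ATTACHED, "attach"): KeyState.IN_USE,
    (KeyState.IN_USE, "disable_or_revoke"): KeyState.UNAVAILABLE,
    (KeyState.UNAVAILABLE, "re_enable_or_restore"): KeyState.IN_USE,
    (KeyState.IN_USE, "delete"): KeyState.DELETED,
    (KeyState.UNAVAILABLE, "delete"): KeyState.DELETED,
}


def next_state(state: KeyState, action: str) -> KeyState:
    """Return the state an action leads to, or raise if no arrow exists."""
    try:
        return TRANSITIONS[(state, action)]
    except KeyError:
        raise ValueError(f"can't {action} from {state.value}") from None


def is_reversible(state: KeyState, action: str) -> bool:
    """Return True if some arrow leads straight back to the starting state."""
    target = next_state(state, action)
    return any(
        source is target and destination is state
        for (source, _), destination in TRANSITIONS.items()
    )
```

No arrow leads back to Not attached and none leaves Deleted, so `is_reversible` returns `False` for attaching and for deleting.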

| Action | What happens | Can you undo it? |
| ----- | ----- | ----- |
| Attach the key to a workspace (on Claude Enterprise, add it to the organization) | Your key protects data written [after it takes effect](https://platform.claude.com/docs/en/manage-claude/cmek-how-it-works#when-your-key-takes-effect). On Claude Platform, attaching also locks the workspace’s [data retention setting](https://platform.claude.com/docs/en/manage-claude/cmek-data-retention#data-retention). | No. The key can’t be removed or replaced. |
| Rotate the key material within the same key | You rotate it in your KMS, on your own schedule. Rotation needs no action in Claude. | Nothing to undo. Keep earlier key versions enabled. |
| Disable the key, or remove (revoke) Anthropic’s access to it | The change can take up to 1 hour to apply, and requests in flight during that hour might still succeed. After that, requests fail. Within about an hour after you disable your key, Anthropic can no longer decrypt the data it protects. | Yes. Re-enable the key or restore Anthropic’s access. Two limits apply. See [What disabling does, and what comes back](https://platform.claude.com/docs/en/manage-claude/cmek-key-lifecycle#restore-access). |
| Delete the key in your KMS, schedule it for deletion, or destroy its key material | Anthropic can’t recover the data the key protects. | Not by Anthropic. It keeps no copy of your key. |
| Delete the key’s record in Claude (**Delete encryption key** in the Claude Console) | Claude removes the record that points to your key. You can do this only while no workspace, including an archived one, uses the key. | No. |
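
Archived workspaces are easy to overlook before you delete a key’s record. As a rough sketch, a pre-check over your own inventory of workspaces might look like this. The `Workspace` type, its fields, and the function name are hypothetical, and the sketch assumes you already track which key each workspace uses.

```python
from dataclasses import dataclass
from typing import Iterable, List, Optional


@dataclass(frozen=True)
class Workspace:
    """Hypothetical entry in your own workspace inventory."""

    name: str
    key_id: Optional[str]  # None means the workspace has no key attached
    archived: bool = False


def workspaces_blocking_deletion(
    workspaces: Iterable[Workspace], key_id: str
) -> List[str]:
    """List the workspaces that still use the key, sorted by name."""
    # Don't filter on `archived`: archived workspaces block deletion too.
    return sorted(w.name for w in workspaces if w.key_id == key_id)
```

An empty result suggests the record can be deleted, as far as your inventory is current.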

## What disabling does, and what comes back

While the key is disabled, Messages API requests in a workspace that uses it return [a 400 error with the code `cmek_key_disabled`](https://platform.claude.com/docs/en/manage-claude/cmek-troubleshooting#cmek-key-disabled).

Re-enabling the key, or restoring Anthropic’s access to it, brings back access to the data the key protects. Two limits apply:

* Requests that failed while the key was disabled aren’t retried.
* Disabling the key doesn’t pause retention periods.
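
Because failed requests aren’t retried, your application has to hold on to any it wants to resend. One possible approach is sketched here. `ApiError`, `ReplayQueue`, and the `send` callable are hypothetical, and the sketch assumes your client code raises `ApiError` with the HTTP status and error code it read from the response.

```python
from collections import deque


class ApiError(Exception):
    """Hypothetical error carrying the HTTP status and error code."""

    def __init__(self, status, code):
        super().__init__(f"{status} {code}")
        self.status = status
        self.code = code


def key_disabled(error):
    """Return True for the 400 `cmek_key_disabled` error."""
    return error.status == 400 and error.code == "cmek_key_disabled"


class ReplayQueue:
    """Hypothetical helper that holds requests rejected while the key is disabled."""

    def __init__(self, send):
        self._send = send  # assumed: send(request) returns a response
        self.pending = deque()

    def submit(self, request):
        """Send a request. Queue it and return None if the key is disabled."""
        try:
            return self._send(request)
        except ApiError as error:
            if not key_disabled(error):
                raise
            self.pending.append(request)
            return None

    def replay(self):
        """Yield responses for queued requests, oldest first."""
        while self.pending:
            try:
                response = self._send(self.pending[0])
            except ApiError as error:
                if key_disabled(error):
                    return  # still disabled, so keep the queue for later
                raise
            self.pending.popleft()  # remove only after a successful send
            yield response
```

The queue lives in memory to keep the sketch short, so it wouldn’t survive a restart.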

On the Claude API, an organization with [organization webhooks](https://platform.claude.com/docs/en/manage-claude/organization-webhooks#encryption-key-events) (beta) can get an event after someone disables a key or removes Anthropic’s access. It gets another when the key works again. For the cases that send no event, see [When an encryption key event might not arrive](https://platform.claude.com/docs/en/manage-claude/organization-webhooks#when-an-encryption-key-event-might-not-arrive).
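
Since an event might not arrive, you may want to treat events as one signal among several. This sketch tracks key status from events, API errors, and an occasional test request. It sets the flag on the `external_key.failed` event, and `KeyStatusTracker` and its methods are hypothetical.

```python
class KeyStatusTracker:
    """Hypothetical tracker for whether to send traffic that uses a key."""

    def __init__(self):
        self._unavailable = set()

    def on_event(self, kind, key_id):
        """Apply a webhook event."""
        if kind == "external_key.failed":
            self._unavailable.add(key_id)

    def on_api_error(self, key_id, code):
        """Fall back on the error code when no event arrived."""
        if code == "cmek_key_disabled":
            self._unavailable.add(key_id)

    def on_probe_success(self, key_id):
        """Clear the flag after a periodic test request succeeds."""
        self._unavailable.discard(key_id)

    def is_available(self, key_id):
        return key_id not in self._unavailable
```

A test request can still succeed for up to 1 hour after someone disables the key, so the flag might clear early. In that case, the next `cmek_key_disabled` error sets it again.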

## If Anthropic can’t reach your key

Anthropic might be unable to reach your key, for example during an outage of your KMS. When that happens, requests that store data under your key might still succeed for up to 1 hour. After that, they fail until Anthropic can reach your key again. On Claude Enterprise, these requests include messages in chat and in voice mode.

On the Messages API, requests that fail this way return a 503 error with the code `cmek_key_unreachable`, and you can retry them. The Message Batches API retries them for you until your key is available or the batch expires.
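
One way to retry these Messages API failures is exponential backoff with random jitter, as in this minimal sketch. `ApiError`, `send_with_retry`, and the attempt and delay values are assumptions for illustration. The sketch assumes your client code raises `ApiError` with the HTTP status and error code it read from the response.

```python
import random
import time


class ApiError(Exception):
    """Hypothetical error carrying the HTTP status and error code."""

    def __init__(self, status, code):
        super().__init__(f"{status} {code}")
        self.status = status
        self.code = code


def send_with_retry(send, max_attempts=5, base_delay=1.0, max_delay=60.0,
                    sleep=time.sleep):
    """Call send(), retrying only the 503 `cmek_key_unreachable` error.

    The attempt count and delays (in seconds) are illustrative defaults.
    """
    for attempt in range(max_attempts):
        try:
            return send()
        except ApiError as error:
            retryable = (
                error.status == 503 and error.code == "cmek_key_unreachable"
            )
            if not retryable or attempt == max_attempts - 1:
                raise
            # Wait a random time up to a cap that doubles on each attempt.
            cap = min(max_delay, base_delay * 2 ** attempt)
            sleep(random.uniform(0, cap))
```

The sketch raises `cmek_key_disabled` right away, because that error continues until someone re-enables the key or restores Anthropic’s access to it.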

## Change keys or stop using CMEK

A workspace or organization can’t switch to a different key or go back to having none. On Claude Platform, you can create a new workspace with a different key, or with no key, and move your traffic to it. On Claude Enterprise, there’s no way to change keys or stop using CMEK within the organization.
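
On Claude Platform, you could move traffic to the new workspace in stages. This sketch uses hash-based bucketing so that each caller stays on one side while the percentage grows. `choose_workspace`, the caller ID, and the `old` and `new` labels are hypothetical, and the sketch assumes your application maps each label to that workspace’s credentials.

```python
import hashlib


def choose_workspace(caller_id: str, percent_new: int) -> str:
    """Return "new" or "old" (hypothetical labels) for a caller."""
    if not 0 <= percent_new <= 100:
        raise ValueError("percent_new must be between 0 and 100")
    # Hash the caller ID into a stable bucket from 0 to 99.
    digest = hashlib.sha256(caller_id.encode("utf-8")).digest()
    bucket = int.from_bytes(digest[:8], "big") % 100
    # Raising percent_new only ever moves callers from "old" to "new".
    return "new" if bucket < percent_new else "old"
```

The old workspace still uses its original key, so keep that key enabled for as long as you need the data it protects.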
