---
title: Configure Inference hooks
url: https://platform.claude.com/docs/en/manage-claude/inference-hooks-configuration
description: Connect your AI security server, control enforcement and rollout, and, in beta, check uploaded files and their Microsoft Purview sensitivity labels (MIP labels).
---

<Note>
  Inference hooks are available only to Claude Enterprise organizations. Configuring them requires the `organization:manage` permission, which only the Owner and Primary owner roles hold.
</Note>

Inference hooks send the items you select for checking to an AI security server that you choose, and hold each item for an allow or deny verdict before Claude processes it. By default, those items are prompts and tool calls. This page walks through turning the feature on, connecting your server, choosing what to check, and controlling enforcement. To learn what Inference hooks are and when to use them, see the [Inference hooks overview](https://platform.claude.com/docs/en/manage-claude/inference-hooks). To build the AI security server itself, see [Develop an Inference hooks integration](https://platform.claude.com/docs/en/manage-claude/inference-hooks-endpoint).

## Before you start

You need:

* The `organization:manage` permission in claude.ai, which only the **Owner** and **Primary owner** roles hold. The **Admin** role doesn’t have it.
* An AI security server HTTPS endpoint that accepts verdict requests: an `https://` URL on port 443, on a publicly routable host, reachable without redirects. Reverse-tunnel hosts (ngrok and similar tunnel services) are not supported: Anthropic’s network policy blocks them. Don’t test through a tunnel; host your server on a domain you control. For the full [hosting requirements](https://platform.claude.com/docs/en/manage-claude/inference-hooks-endpoint#receive-a-request), and to build the server and verify signed requests, see [Develop an Inference hooks integration](https://platform.claude.com/docs/en/manage-claude/inference-hooks-endpoint).
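
You can catch most URL mistakes locally before you open the settings page. The following is a minimal sketch that checks the scheme, the port, and literal IP hosts. The function name, its messages, and `hooks.example.com` are hypothetical, and the sketch approximates Anthropic’s check rather than reproducing it.

```python
import ipaddress
from typing import Optional
from urllib.parse import urlsplit


def endpoint_url_problem(url: str) -> Optional[str]:
    """Hypothetical pre-check: describe a problem, or return None if none is found."""
    try:
        parts = urlsplit(url)
        port = parts.port  # Raises ValueError for a non-numeric or out-of-range port.
    except ValueError:
        return "URL can't be parsed"
    if parts.scheme != "https":
        return "scheme must be https"
    if port not in (None, 443):  # No explicit port means 443 for https.
        return "port must be 443"
    host = parts.hostname
    if not host:
        return "URL has no host"
    if host == "localhost":
        return "localhost isn't publicly routable"
    try:
        ip = ipaddress.ip_address(host)
    except ValueError:
        return None  # A hostname: this sketch doesn't resolve DNS.
    if ip.version == 6:
        return "IPv6 addresses aren't accepted"
    if not ip.is_global:
        return "private or internal IP address"
    return None


print(endpoint_url_problem("https://hooks.example.com:8443/verdict"))  # port must be 443
```

The sketch doesn’t detect redirects, tunnel hosts, or a hostname that resolves to a private address, so it doesn’t replace **Test connection**.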

## Set up Inference hooks

There are three enforcement states:

* **Off:** With **Enforce verdicts** off, your AI security server is never contacted and nothing is inspected.
* **Shadow:** With **Enforce verdicts** on and **Mode** set to **Shadow mode**, your AI security server receives what you chose to check and returns verdicts, but a deny blocks nothing.
* **Enforcing:** With **Enforce verdicts** on and **Mode** set to **Allow the request** or **Block the request**, a deny blocks the request.
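
These states follow from two settings, as this small sketch models. The `Mode` enum and both function names are hypothetical; only the setting labels come from the settings page.

```python
from enum import Enum


class Mode(Enum):
    """Hypothetical model of the Mode dropdown menu."""

    ALLOW = "Allow the request"
    BLOCK = "Block the request"
    SHADOW = "Shadow mode"


def enforcement_state(enforce_verdicts: bool, mode: Mode) -> str:
    # With Enforce verdicts off, Mode has no effect: the server is never contacted.
    if not enforce_verdicts:
        return "off"
    return "shadow" if mode is Mode.SHADOW else "enforcing"


def deny_blocks(enforce_verdicts: bool, mode: Mode) -> bool:
    # Only the enforcing state acts on a deny verdict.
    return enforcement_state(enforce_verdicts, mode) == "enforcing"


print(deny_blocks(True, Mode.ALLOW))  # True
```

**Allow the request** still enforces a deny: that option applies only when your server can’t deliver a verdict.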

The following steps take a new configuration from off to enforcing.

<Steps>
  <Step title="Allow Inference hooks for your organization">
    In claude.ai, open the **Data and privacy** page under **Organization settings** and find the **Inference hooks** section. Turn on **Allow for your organization**.

    Turning this on unlocks the Inference hooks settings page and always forces **Enforce verdicts** off, so allowing the feature never starts inspection by itself. Even if your configuration previously had enforcement on, nothing is inspected until you turn **Enforce verdicts** back on in the final step.
  </Step>

  <Step title="Open the Inference hooks settings page">
    Still in **Data and privacy**, open the **Inference hooks** section to reach the Inference hooks settings page. It lives under **Data and privacy** rather than as its own entry in the settings nav, so its breadcrumb reads **Data and privacy / Inference hooks**. Until you save an endpoint, the page warns that prompts aren’t being inspected yet, and **Enforce verdicts** stays off with a **Requires endpoint** badge.
  </Step>

  <Step title="Configure your endpoint">
    Click **Configure** to open the **Set up endpoint** dialog box and enter the **Endpoint URL**: the `https://` URL that receives verdict requests. Only `https://` URLs are accepted.

    The dialog box asks for nothing else at this point: custom request headers come in step 5, and failure handling in step 6. Click **Next** to save. Once an endpoint is saved, the button reads **Edit**.
  </Step>

  <Step title="Store your signing secret">
    The first save generates your webhook signing secret and reveals it once. Copy it and store it securely before clicking **Next**: the secret cannot be retrieved later, only [rotated](https://platform.claude.com/docs/en/manage-claude/inference-hooks-configuration#rotate-your-signing-secret).

    Your AI security server uses this secret to verify the signature on every request it receives, including the connection test in the next step. For the verification procedure, see [Verify the signature](https://platform.claude.com/docs/en/manage-claude/inference-hooks-endpoint#verify-the-signature).
  </Step>

  <Step title="Add request headers and test the connection">
    Clicking **Next** on the signing secret dialog box reopens the endpoint dialog box, now with two more controls:

    * **Custom request headers:** up to 16 static headers sent with every verdict request so your AI security server can authenticate the caller. Header values are stored encrypted and never shown again; after saving, only the header names are displayed. Because values are write-only, saving any change to the headers requires re-entering every value. Changing the endpoint URL clears all stored header values so your credentials are never sent to a new destination; re-enter them after a URL change. Header names must use standard HTTP token characters with `-` rather than `_`, and must not collide with reserved names (request-framing headers such as `Content-*` and `Host`, proxy and cookie headers, client-address headers such as `X-Forwarded-*`, the `webhook-*` signature headers, and the `X-Anthropic-*` prefix). Values must be printable ASCII.
    * **Test connection:** Claude sends a synthetic test prompt to the URL and headers currently in the form, not the saved values, so re-enter any stored header values before testing. On success, the result reports whether your AI security server returned an allow or a deny verdict for the test prompt, which surfaces a deny-everything default before you start enforcing. It also shows the round-trip time Anthropic measured for that one test request, on a new connection, including the connection handshake. The test sends no file frame. A verdict shows only that your server answered, not that it inspects file frames or accepts large request bodies; see the **Turn on file checks (beta)** step.

    Click **Save** to store any headers you entered.

    Common failure results:

    | Result | What to check |
    | ----- | ----- |
    | URL rejected | The URL failed a structural check. Use an `https://` URL on port 443. |
    | Private or internal IP | The URL’s host is a private or internal IP address, an IPv6 address, or `localhost`. Use a publicly routable host. |
    | Timeout | The AI security server did not return a verdict within the timeout. |
    | Transport error | DNS resolution, the TLS handshake, or the connection failed, or the hostname resolves to a private address. |
    | Non-200 status | The AI security server responded with a status other than 200. Verdicts must come back as HTTP 200; redirects are not followed and count as failures. |
    | Unparseable response | The AI security server responded, but the body is not a valid verdict. |
    | Signing secret required | Your organization has no signing secret, so the test would be sent unsigned. Click **Generate secret** under **Request signing**, then test again. |
  </Step>

  <Step title="Choose failure handling and timeout">
    Under **Failure handling**, set **Mode** to choose what happens when the AI security server is unreachable or a verdict times out:

    * **Block the request:** stop inference when your AI security server can’t deliver a verdict (fail closed).
    * **Allow the request:** let the request proceed to the model without inspection (fail open).

    For a file, **Block the request** refuses the file and **Allow the request** lets it proceed, with some exceptions. Some failures can cause a file to be refused under either setting, even with file checks off. If Anthropic can’t read whether your organization may use Inference hooks, a file proceeds unchecked even under **Block the request**, and your size limit doesn’t apply.

    The dropdown menu’s third option, **Shadow mode**, is a rollout tool rather than a failure policy; see [Shadow mode](https://platform.claude.com/docs/en/manage-claude/inference-hooks-configuration#shadow-mode).

    Then set **Prompt verdict timeout (ms)**, under the **Check prompts and tool calls** switch: 1 to 10,000ms, with a default of 5,000ms. If the page doesn’t show that switch, the timeout is under **Failure handling**. The budget covers the entire exchange, and a slower verdict counts as an unreachable server, so set the lowest value your server can reliably meet. You can change it while **Check prompts and tool calls** is off, because **Test connection** and the circuit breaker’s recovery checks also use it. File checks have a timeout of their own; see [Choose what to check](https://platform.claude.com/docs/en/manage-claude/inference-hooks-configuration#choose-what-to-check).

    **Mode** saves when you select an option. To save a new timeout, click **Save changes**. When you first save the endpoint, the defaults are **Allow the request** and 5,000ms.
  </Step>

  <Step title="Turn on file checks (beta)">
    <Warning>
      A server that hasn’t been updated for file frames normally answers `allow` to them, because the protocol tells it to allow a frame type that it doesn’t recognize. That server allows every file, whatever your **Failure handling** setting; see [Forward compatibility](https://platform.claude.com/docs/en/manage-claude/inference-hooks-endpoint#forward-compatibility).
    </Warning>

    First, add your rules for the [file frame](https://platform.claude.com/docs/en/manage-claude/inference-hooks-endpoint#the-file-frame). Make your server return a verdict for prompts too, even if it handles only files: **Test connection** sends only a test prompt, and after the [circuit breaker](https://platform.claude.com/docs/en/manage-claude/inference-hooks-configuration#circuit-breaker) trips, recovery checks send only a prompt. If your server doesn’t answer that prompt, the breaker stays tripped until you turn **Enforce verdicts** back on.

    To try your rules first, note your current **Mode**, then use [shadow mode](https://platform.claude.com/docs/en/manage-claude/inference-hooks-configuration#shadow-mode). There’s no shadow mode for files alone, so it also stops blocking prompts and tool calls. To keep enforcing those, stay in your current **Mode**, return `allow` for each file frame, and log the verdict that you would have returned. In that case, failed file frames count toward the circuit breaker, and a trip also stops prompt checks.

    Then, turn on **Check files** and confirm. Change **Largest file size (MB)** or **File verdict timeout (ms)** if you need to, and click **Save changes**; see [Choose what to check](https://platform.claude.com/docs/en/manage-claude/inference-hooks-configuration#choose-what-to-check). Turn on **Send file content** only if your server needs the file’s bytes and accepts [request bodies up to 64 MiB](https://platform.claude.com/docs/en/manage-claude/inference-hooks-endpoint#request-size), or lower **Largest file size (MB)** so that file frames fit.
  </Step>

  <Step title="Choose a rollout percentage">
    Under **Rollout**, set **Requests inspected (%)** to run inspection on a percentage of requests while you bring your AI security server up. The value ranges from 0 to 100: 100 inspects everything, and 0 turns inspection off.

    Each request is sampled once, and the result applies to its whole conversation turn, so a single conversation can have some turns inspected and others not. Requests and files outside the sampled percentage proceed without inspection, even when failure handling is set to **Block the request**.
  </Step>

  <Step title="Turn on Enforce verdicts">
    To evaluate verdicts against live traffic without blocking anyone at first, set **Mode** to **Shadow mode** (step 6) before turning on enforcement; see [Shadow mode](https://platform.claude.com/docs/en/manage-claude/inference-hooks-configuration#shadow-mode).

    Turn on **Enforce verdicts** to gate Claude on your AI security server’s verdict for each check you turn on, then confirm in the dialog box, which restates your failure handling choice. Allow about a minute for the change to reach every Anthropic server; requests already in flight complete under the old setting. Turning it off stops all checks, again within about a minute; your configuration is kept.

    **Validate tool calls** sends the tool calls in each of Claude’s responses to your AI security server and waits for its verdict before they run; see [The tool call frame](https://platform.claude.com/docs/en/manage-claude/inference-hooks-endpoint#the-tool-call-frame). It is on by default in a new configuration. It has no effect while **Enforce verdicts** is off. While **Check prompts and tool calls** is off, it shows as off and you can’t change it. A change to it takes about a minute to reach every Anthropic server, as with **Enforce verdicts**.

    If you turned on file checks and your server’s records look right, set **Mode** back to the one you noted. If you never changed **Mode**, start returning your real verdicts instead. Once you’re enforcing, wait about a minute. Then, in a chat on claude.ai, upload one file that your rules deny and confirm that it’s refused. Don’t use a plain text or code file, because it might get no file check. Check that your server’s records show the deny. If the file goes through, look at **Recent errors**, your rules, **Enforce verdicts**, **Mode**, **Requests inspected (%)**, and **Who is inspected**.
  </Step>
</Steps>
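
Because any header change means re-entering every value, it can help to check your headers against the step 5 rules before you paste them in. This is a minimal sketch: the function name is hypothetical, and the reserved lists are partial assumptions built from the examples in step 5, so the dialog box can still reject a name that passes here.

```python
import re

MAX_HEADERS = 16
# HTTP token characters, with "_" left out as step 5 requires.
NAME_PATTERN = re.compile(r"[!#$%&'*+\-.^`|~0-9A-Za-z]+")
# Assumption: partial lists only; the full reserved set isn't given on this page.
RESERVED_PREFIXES = ("content-", "proxy-", "x-forwarded-", "webhook-", "x-anthropic-")
RESERVED_NAMES = {"host", "cookie", "set-cookie"}


def header_problems(headers: dict[str, str]) -> list[str]:
    """Hypothetical pre-check: list every rule that the headers break."""
    problems = []
    if len(headers) > MAX_HEADERS:
        problems.append(f"more than {MAX_HEADERS} headers")
    for name, value in headers.items():
        lower = name.lower()  # HTTP header names are case-insensitive.
        if not NAME_PATTERN.fullmatch(name):
            problems.append(f"{name}: invalid name")
        elif lower in RESERVED_NAMES or lower.startswith(RESERVED_PREFIXES):
            problems.append(f"{name}: reserved name")
        # Printable ASCII runs from space (0x20) to "~" (0x7E).
        if not all(0x20 <= ord(ch) <= 0x7E for ch in value):
            problems.append(f"{name}: value isn't printable ASCII")
    return problems


# "X_Tenant" is a hypothetical header name.
print(header_problems({"X_Tenant": "acme"}))  # ['X_Tenant: invalid name']
```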

## Choose what to check

On the Inference hooks settings page, choose what goes to your AI security server. **Enforce verdicts** is the main control, so none of these switches sends anything while it’s off.

* **Check prompts and tool calls:** sends each prompt to your server. It’s on by default.
* **Validate tool calls:** also sends each tool call. It’s on by default, and it works only while **Check prompts and tool calls** is on.
* **Check files:** sends a file frame for each file that a file check covers, and waits for the verdict. It’s off by default.
* **Send file content:** adds the whole file to file frames, where the upload route can send it. The whole file can include parts that the app doesn’t show. It’s off by default, and you can turn it on only while **Check files** is on. See [File content in the file frame](https://platform.claude.com/docs/en/manage-claude/inference-hooks-endpoint#file-frame-content).

Each switch asks you to confirm, then saves on its own.
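
The switches depend on one another, so a sketch can show what reaches your server for a given combination. The class, field names, and return values are hypothetical; the defaults and dependencies follow the list above.

```python
from dataclasses import dataclass


@dataclass
class Switches:
    """Hypothetical model of the settings page, with the documented defaults."""

    enforce_verdicts: bool = False
    check_prompts_and_tool_calls: bool = True
    validate_tool_calls: bool = True
    check_files: bool = False
    send_file_content: bool = False


def what_is_sent(s: Switches) -> set[str]:
    sent: set[str] = set()
    if not s.enforce_verdicts:
        return sent  # The main control: nothing is sent while it's off.
    if s.check_prompts_and_tool_calls:
        sent.add("prompts")
        if s.validate_tool_calls:  # Depends on the prompt switch.
            sent.add("tool calls")
    if s.check_files:
        sent.add("file frames")
        if s.send_file_content:  # Depends on Check files.
            sent.add("file content")
    return sent


print(sorted(what_is_sent(Switches(enforce_verdicts=True))))  # ['prompts', 'tool calls']
```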

Before you turn on **Check files**, update your server: a server that allows unknown frames allows every file. The **Turn on file checks (beta)** step in [Set up Inference hooks](https://platform.claude.com/docs/en/manage-claude/inference-hooks-configuration#set-up-inference-hooks) explains how. A file check doesn’t cover every upload; see [What a file check covers](https://platform.claude.com/docs/en/manage-claude/inference-hooks-file-checks#what-a-file-check-covers). Organizations on a HIPAA-ready Enterprise plan, and a few other organization types, don’t see the file settings and can’t use them. They also can’t turn off **Check prompts and tool calls**. An organization that moves to that plan loses its file checks, with no notice on the settings page.

You can set these values under **Check files**, even while that switch is off:

* **File verdict timeout (ms):** 1 to 10,000ms, with a default of 10,000ms. It covers the entire exchange, including sending the frame, and a slower verdict counts as an unreachable server.
* **Largest file size (MB):** whole numbers from 1 to 30, with a default of 30. You can lower the limit, but you can’t raise it above 30. A covered file over your limit is refused, except in the cases under [What a file check doesn’t cover](https://platform.claude.com/docs/en/manage-claude/inference-hooks-file-checks#what-a-file-check-doesnt-cover). Here, 1 MB means 1,048,576 bytes.

To save a change to either one, click **Save changes** or press Enter. **Discard** drops your edit.

Also under **Check files**, **Files over the limit** sets what happens to a covered file over your size limit. Your choice saves right away:

* **Block (default):** refuses the file, except in shadow mode or outside the rollout percentage.
* **Allow with no check:** passes the file with no file frame, so a member can skip the check by making a file larger than the limit.

Turning **Check files** off also turns **Send file content** off, and your file size limit no longer applies. If you turn it back on, **Send file content** stays off until you turn it on again.
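
The size rules above can be sketched for a single covered file while **Enforce verdicts** is on. The function, its parameters, and its return values are hypothetical, and it assumes that a file exactly at the limit counts as within it.

```python
BYTES_PER_MB = 1_048_576  # The definition of 1 MB that the setting uses.


def size_outcome(
    size_bytes: int,
    limit_mb: int = 30,
    over_limit: str = "block",  # Hypothetical values: "block" or "allow".
    check_files: bool = True,
    shadow: bool = False,
    sampled: bool = True,
) -> str:
    if not 1 <= limit_mb <= 30:
        raise ValueError("Largest file size (MB) must be from 1 to 30")
    if not check_files or not sampled:
        return "no check"  # The file proceeds and the size limit isn't applied.
    # Assumption: a file exactly at the limit is within it.
    if size_bytes <= limit_mb * BYTES_PER_MB:
        return "file frame sent"
    if over_limit == "allow":
        return "no check"  # A member can skip the check with a larger file.
    return "not refused" if shadow else "refused"


print(size_outcome(12 * BYTES_PER_MB, limit_mb=10))  # refused
```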

A change to a switch or value here takes about a minute to reach every Anthropic server.

### Check Microsoft Purview sensitivity labels (MIP labels) without file content

Your AI security server can decide on a file from its sensitivity labels alone. With **Send file content** off, which is the default, a file frame holds none of the file’s bytes or text.

That’s true of file frames only. While **Check prompts and tool calls** is on, which is the default, Anthropic also sends your server prompt frames, and a prompt frame can hold text extracted from a file that you allowed.

With that switch off, your server doesn’t get that text. It also gets no member prompts, no tool calls, and no [text that an app puts in a message](https://platform.claude.com/docs/en/manage-claude/inference-hooks-file-checks#what-a-file-check-doesnt-cover), so it checks none of those.

Follow the **Turn on file checks (beta)** step in [Set up Inference hooks](https://platform.claude.com/docs/en/manage-claude/inference-hooks-configuration#set-up-inference-hooks). When you add your rules, include one that reads `file.sensitivity_labels.type` in each [file frame](https://platform.claude.com/docs/en/manage-claude/inference-hooks-endpoint#the-file-frame). Anthropic reads Microsoft Purview Information Protection labels from Word, Excel, PowerPoint, and PDF files. It reads them from the file’s own bytes, whether **Send file content** is on or off. The frame gives one of four answers in `sensitivity_labels.type`. What your rule does with each answer is your policy, but the rule must say what to do with `not_checked` and `unreadable`. Treat a value that you don’t recognize as `not_checked`.

| Answer | What it means | What to consider |
| ----- | ----- | ----- |
| `found` | `labels` lists the labels that Anthropic found, up to 16. | Compare each `label_id` with the GUIDs of the labels that your rule blocks, and deny on a match. A file names only the label that was applied, so list each sublabel too. Microsoft’s [Create and configure sensitivity labels and their policies](https://learn.microsoft.com/purview/create-sensitivity-labels) shows how to list them. The list can be empty or incomplete, so a file with no match can still carry one of your labels. If `labels` is empty, apply your policy for unlabeled files. |
| `unreadable` | The file can hold a label, but Anthropic couldn’t read one. | If your rule denies this answer, it blocks old Office files with no label. It also blocks encrypted newer Office files and PDF files that need a password or key, if they have no readable label, and files with any other `unreadable` reason, such as damaged files. If your rule allows this answer, a person can get a file past it by causing this answer, for example by encrypting the file. |
| `not_applicable` | Anthropic doesn’t read labels from this kind of file, such as an image or a text file. | Labels tell you nothing about it. A person can cause this answer, for example by putting a labeled file in a ZIP file. Choose allow or deny from the frame’s other fields, and its content if you send it. |
| `not_checked` | Anthropic didn’t read the labels, or the read didn’t finish. Label reads are part of the beta, and while Anthropic pauses them, files that can hold a label give this answer. | If your rule denies this answer, it blocks harmless files at times, because Anthropic can skip a read, and a read can be slow or fail. If it allows this answer, a labeled file gets through whenever a read is skipped or fails, as it does during a pause. A file can also be built to make the read fail. |

A rule that denies `unreadable` doesn’t block every encrypted file: a PDF file that opens with no password normally gives `found`, and an encrypted ZIP file normally gives `not_applicable`. For every answer, reason, and field, see [Sensitivity labels in the file frame](https://platform.claude.com/docs/en/manage-claude/inference-hooks-endpoint#file-frame-sensitivity-labels).
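
The table above can be sketched as a label rule. It assumes that `labels` sits next to `type` inside `file.sensitivity_labels` and that each entry is an object with a `label_id`; check the frame reference for the exact shape. The GUID, the `POLICY` choices, and the `next_rule` result are hypothetical examples, not recommendations.

```python
# Hypothetical GUID: list each blocked label and sublabel, in lowercase.
BLOCKED_LABEL_IDS = {"00000000-0000-0000-0000-000000000001"}

# Example policy only. "next_rule" hands the file to your other rules.
POLICY = {
    "unlabeled": "next_rule",
    "unreadable": "deny",
    "not_applicable": "next_rule",
    "not_checked": "deny",
}


def label_rule(frame: dict) -> str:
    info = frame.get("file", {}).get("sensitivity_labels") or {}
    answer = info.get("type")
    if answer not in ("found", "unreadable", "not_applicable", "not_checked"):
        answer = "not_checked"  # Treat unknown or missing values as not_checked.
    if answer != "found":
        return POLICY[answer]
    # Assumption: "labels" is a list of objects that each carry a "label_id".
    labels = info.get("labels") or []
    if not labels:
        return POLICY["unlabeled"]
    found_ids = {str(label.get("label_id", "")).lower() for label in labels}
    return "deny" if found_ids & BLOCKED_LABEL_IDS else "next_rule"


print(label_rule({"file": {"sensitivity_labels": {"type": "something_new"}}}))  # deny
```

The rule never returns `allow` by itself, because a missing match doesn’t prove that a file is safe.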

Before you rely on your rule, test it with files that your organization labeled.

A label is only text in the file, and anyone who can edit a file can change or remove its labels. A label rule therefore catches mistakes, not a member who sets out to get around it. Don’t allow a file only because no label was found.

## Shadow mode

Shadow mode runs your hook against live traffic so that you can see its verdicts. Your AI security server receives what you chose to check and returns verdicts exactly as it would when enforcing, but a deny blocks nothing: a request proceeds to the model, even when your server denies it or can’t be reached. Use it to tune your policy against your organization’s real traffic before you start enforcing. With **Validate tool calls** on, your server also receives tool call frames in shadow mode, and no tool call is blocked.

With **Check files** on, a few files are still refused in shadow mode, for example if Anthropic can’t read your organization’s settings.

To use shadow mode, set **Mode** to **Shadow mode** under **Failure handling**, then turn on **Enforce verdicts** so prompts flow to your AI security server. While it is active, the settings page shows a **Shadow mode — not blocking** badge. To leave shadow mode, set **Mode** back to **Allow the request** or **Block the request**; verdicts are enforced again once enforcement is on.
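
There’s no shadow mode for files alone, but your server can approximate one: enforce prompt and tool call verdicts, and only log file verdicts. This minimal sketch takes an `is_file` flag that your own code sets for file frames. The `evaluate` callback and the `is_file` and `enforce_files` flags are hypothetical.

```python
import logging
from typing import Callable

log = logging.getLogger("inference_hooks")


def decide(
    frame: dict,
    is_file: bool,
    evaluate: Callable[[dict], str],
    enforce_files: bool = False,
) -> str:
    """Return "allow" or "deny", holding back file denials until enforce_files is set."""
    verdict = evaluate(frame)  # Hypothetical: your real policy rules.
    if is_file and not enforce_files:
        log.info("file verdict withheld: would have returned %s", verdict)
        return "allow"
    return verdict


def deny_everything(frame: dict) -> str:
    return "deny"


print(decide({}, True, deny_everything))  # allow
print(decide({}, False, deny_everything))  # deny
```

Unlike real shadow mode, this approach leaves you enforcing, so failed file frames count toward the circuit breaker.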

## Exclusions

Under **Who is inspected**, with **Limit by role** turned on, select the roles to exclude from Inference hooks. A member who is assigned an excluded role is left out of inspection only if that member is set to **Custom roles**. With **Check files** on, a member who is left out also has no file check, and your [size limit](https://platform.claude.com/docs/en/manage-claude/inference-hooks-file-checks#what-a-file-check-doesnt-cover) doesn’t apply to that member.

Only custom roles your organization created can be excluded; the built-in roles aren’t offered. Select the roles in the role selector, whose placeholder reads **Select roles to exclude**, and manage who holds each role from the roles admin page (**Manage roles**). Changing exclusions requires identity management permission. The list is empty by default. With no roles excluded, every governed request is inspected, unless **Inspect** is set to **Only selected roles**.

Exclusion applies to a user’s interactive sessions. Changes to the exclusion list are recorded in your organization’s [Activity Feed](https://platform.claude.com/docs/en/manage-claude/compliance-activity-feed) as role permission changes (`rbac_role_permission_added` and `rbac_role_permission_removed`).

### Inspect only selected roles

Everything in the **Who is inspected** section sits behind one switch, **Limit by role**. When you turn the switch on, **Inspect** starts on **Everyone except excluded roles**, and the excluded roles are selected under it as described above.

To try Inference hooks on part of your organization first, turn on **Limit by role**, set **Inspect** to **Only selected roles**, and select the roles in the dialog box that opens. From then on, only members who are set to **Custom roles** and are assigned a selected role are inspected. Members set to any other role, such as **User** or **Owner**, are not inspected, even if they are assigned a selected role. That includes you if you are set to **Owner** or **Primary owner**.

Remove every excluded role before you switch: an organization uses exclusions or selected roles, not both. After the switch, add or remove roles in the role selector under **Inspect**. To go back to inspecting everyone, turn **Limit by role** off: after you confirm, this removes every excluded role and turns **Only selected roles** off.

While **Only selected roles** is set:

* A custom role whose **Capability access** is **All capabilities** or **All generally available** counts only if you select it, like any other role.
* If no member set to **Custom roles** is assigned a selected role, no member is inspected.
* Requests with no member behind them are not inspected, such as requests made with API keys, and Claude Tag conversations in Slack.

Changes to **Inspect** and to the inspected roles are recorded in your organization’s [Activity Feed](https://platform.claude.com/docs/en/manage-claude/compliance-activity-feed).
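
The two role modes can be compared side by side in a sketch that decides whether one governed request is inspected. The `Member` class, the parameter names, and the `pilot` role are hypothetical. The sketch assumes that exclusions leave a request with no member inspected, and it ignores the rollout percentage.

```python
from dataclasses import dataclass, field
from typing import Optional


@dataclass
class Member:
    """Hypothetical model of a member's role settings."""

    set_to: str  # For example "Custom roles", "User", or "Owner".
    assigned_roles: set[str] = field(default_factory=set)


def is_inspected(
    member: Optional[Member], limit_by_role: bool, inspect: str, roles: set[str]
) -> bool:
    if not limit_by_role:
        return True
    # A listed role counts only for a member who is set to Custom roles.
    matches = (
        member is not None
        and member.set_to == "Custom roles"
        and bool(member.assigned_roles & roles)
    )
    if inspect == "Only selected roles":
        return matches  # A request with no member never matches.
    # Everyone except excluded roles. Assumption: no member means no exclusion.
    return not matches


owner = Member("Owner", {"pilot"})
print(is_inspected(owner, True, "Only selected roles", {"pilot"}))  # False
```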

## Custom blocked prompt message

Under **Custom blocked prompt message**, set custom text of up to 500 characters that is appended to the error an end user sees when your AI security server denies a request or a file (typically who to contact or where to request an exception). The final message is your AI security server’s per-request `deny_reason` (when present), a blank line, then this text. With no custom text configured, a built-in default directs the user to contact their administrators; you can also switch the appended message off entirely so the user sees only the `deny_reason`.
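
To preview what a user sees, you can assemble the message in the same order. In this sketch, the function name and the `DEFAULT_TEXT` wording are placeholders, not the built-in text.

```python
from typing import Optional

# Placeholder: the real built-in default wording isn't given on this page.
DEFAULT_TEXT = "Contact your administrators."


def blocked_message(
    deny_reason: Optional[str], custom_text: Optional[str] = None, append: bool = True
) -> str:
    if custom_text is not None and len(custom_text) > 500:
        raise ValueError("custom text is limited to 500 characters")
    parts = [deny_reason] if deny_reason else []
    if append:  # The appended message can be switched off entirely.
        parts.append(custom_text or DEFAULT_TEXT)
    return "\n\n".join(parts)  # A blank line separates the two parts.


print(blocked_message("Contains card numbers.", "Ask the security team for an exception."))
```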

## Monitor your AI security server

The endpoint health area of the Inference hooks settings page shows:

* **Endpoint status:** Healthy, Tripped, Not enforcing, or Not configured (before an endpoint is saved).
* **Failures per minute:** webhook failures over the last 2 minutes, averaged.
* **Block rate:** denials as a share of your AI security server’s verdicts, shown while the rollout percentage is below 100.
* **Circuit breaker tripped:** when the breaker last tripped, if it has.
* **Recent errors:** each entry shows when the failure occurred, an error type, and a category. The category is `webhook_error` for a problem with your endpoint or the connection to it, or `relay_error` for a failure inside Anthropic’s systems. A `DlpWebhookStatusError` entry can also show the HTTP status your AI security server returned and the size of the request body Anthropic sent, such as `HTTP 413` · `1.3 MB`. Entries never include request content or your endpoint URL. The list keeps the 10 most recent failures and clears an hour after the last one.

The error types in **Recent errors** mean:

| Error shown | What it means | Counts toward the circuit breaker |
| ----- | ----- | ----- |
| `DlpWebhookTimeoutError` · `webhook_error` | Your AI security server didn’t return a verdict within the timeout you set. | Yes |
| `DlpWebhookStatusError` · `webhook_error` | Your AI security server answered with an HTTP status other than 200, such as a redirect. | Yes |
| `DlpWebhookResponseError` · `webhook_error` | Your AI security server answered 200, but the body isn’t a valid verdict or is larger than 64 KiB. | Yes |
| `DlpWebhookTransportError` · `webhook_error` | The connection failed or dropped before a complete answer arrived: for example, the hostname didn’t resolve or resolved to a private address, the connection was refused or reset, or the TLS handshake failed. A network problem on Anthropic’s side can also show up this way. | No |
| `DlpWebhookDisallowedAddressError` · `webhook_error` | The endpoint URL’s host is a private or internal IP address, an IPv6 address, or `localhost`. A hostname that resolves to such an address shows as a transport error instead. | Yes |
| `DlpWebhookBlockedError` · `webhook_error` | The endpoint URL isn’t an `https://` URL on port 443, or can’t be parsed, so no request was sent. | No |
| `DlpWebhookRelayError` · `relay_error` | The failure was inside Anthropic’s systems, and your AI security server usually wasn’t contacted. | No |

In shadow mode, no error counts toward the circuit breaker.

The panel is best-effort: if Anthropic cannot read the counters, the panel shows zero failures and no errors rather than an error of its own. A healthy-looking panel is therefore not, by itself, proof that your AI security server is healthy. **Failures per minute** counts every failure, including the network and DNS errors that never trip the circuit breaker, so it can be high while **Circuit breaker tripped** stays empty.
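
A short sketch shows how the total failure count and the count that matters to the breaker can diverge. The error types come from the table above; the function and the sample list are hypothetical, and you would copy the entries from **Recent errors** yourself.

```python
# Error types marked "Yes" in the table.
COUNTS_TOWARD_BREAKER = {
    "DlpWebhookTimeoutError",
    "DlpWebhookStatusError",
    "DlpWebhookResponseError",
    "DlpWebhookDisallowedAddressError",
}


def summarize(errors: list[str], shadow: bool = False) -> tuple[int, int]:
    """Hypothetical helper: return (all failures, failures the breaker counts)."""
    if shadow:
        return len(errors), 0  # No error counts toward the breaker in shadow mode.
    return len(errors), sum(error in COUNTS_TOWARD_BREAKER for error in errors)


sample = ["DlpWebhookTransportError"] * 4 + ["DlpWebhookTimeoutError"]
print(summarize(sample))  # (5, 1)
```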

## Circuit breaker

Sustained webhook failures attributable to your AI security server trip the circuit breaker, which stops enforcement: your server is no longer contacted, and your **Failure handling** choice applies to every inspected request. With **Block the request** selected, users in your organization are blocked until the breaker resets. When the breaker trips, administrators are also notified in the claude.ai notification center.
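
A tripped breaker behaves like a missing verdict on every inspected request. This sketch puts that together with the rollout percentage and **Mode** for a prompt, assuming **Enforce verdicts** is on. The function and its parameters are hypothetical, and it leaves out the exceptions that apply to files.

```python
from typing import Optional


def prompt_proceeds(
    mode: str, sampled: bool, breaker_tripped: bool, verdict: Optional[str]
) -> bool:
    """Hypothetical model: verdict is "allow", "deny", or None if none arrived."""
    if not sampled:
        return True  # Outside the rollout percentage: never inspected.
    if mode == "Shadow mode":
        return True  # Neither a deny nor a failure blocks a prompt.
    if breaker_tripped or verdict is None:
        return mode == "Allow the request"  # Fail open, or else fail closed.
    return verdict == "allow"


print(prompt_proceeds("Block the request", True, True, None))  # False
```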

Failed file checks count toward the same breaker as failed prompt and tool call checks, and a trip stops checks of every kind. An HTTP `413` from your server is a failure, so if **Send file content** is on and your server refuses large request bodies, repeated large uploads can trip the breaker. Prompts and files are then blocked or go uninspected, depending on your **Failure handling** setting. Make your server [accept the full request size](https://platform.claude.com/docs/en/manage-claude/inference-hooks-endpoint#request-size). If it can’t, lower **Largest file size (MB)** so that file frames stay under what it accepts.
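
To estimate a safe value, work backward from your server’s body limit. A frame with content is about a third larger than the file, so this sketch uses that ratio and reserves 1 MB as its own safety margin. The function name is hypothetical.

```python
BYTES_PER_MB = 1_048_576


def largest_file_size_mb(max_body_bytes: int, reserve_bytes: int = BYTES_PER_MB) -> int:
    """Estimate a Largest file size (MB) value that keeps frames under the body limit."""
    usable = max_body_bytes - reserve_bytes  # Safety margin.
    raw_bytes = (usable // 4) * 3  # A frame is about a third larger than the file.
    whole_mb = raw_bytes // BYTES_PER_MB  # The setting takes whole numbers only.
    if whole_mb < 1:
        raise ValueError("body limit is too small for the 1 MB minimum")
    return min(whole_mb, 30)  # The setting can't go above 30.


print(largest_file_size_mb(10 * BYTES_PER_MB))  # 6
```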

Each trip is also recorded in your organization’s [Activity Feed](https://platform.claude.com/docs/en/manage-claude/compliance-activity-feed) as an `inference_hooks_circuit_breaker_tripped` activity, so your security team or vendor can alert on trips from monitoring they already run, such as a SIEM that ingests the feed. One activity is recorded for each trip, not one for each affected request. Recording requires the Compliance API to be enabled for your organization; see [Set up the Compliance API](https://platform.claude.com/docs/en/manage-claude/compliance-api-access).

To recover, fix the server, then turn **Enforce verdicts** back on to reset the breaker.

The breaker can also reset on its own. Starting 3 minutes after the trip, Anthropic checks whether your server has recovered. At most about once per minute, it sends your server a test request in the background. No user request is involved. If your server responds with a valid verdict, allow or deny, the breaker resets and enforcement resumes. Otherwise, the breaker stays tripped and the checks continue. That request is a prompt, so a server that handles only files must answer it too; see the **Turn on file checks (beta)** step in [Set up Inference hooks](https://platform.claude.com/docs/en/manage-claude/inference-hooks-configuration#set-up-inference-hooks).

Automatic recovery runs only while your Inference hooks settings are unchanged since the trip. If you change any Inference hooks setting after a trip, including rotating the signing secret, the checks stop and the breaker no longer resets on its own; turn **Enforce verdicts** back on when your server is fixed. Automatic recovery applies only to trips: if you turn **Enforce verdicts** off yourself, enforcement stays off until you turn it back on.
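
The recovery timing can be sketched to show roughly when to expect a test request in your server’s logs. The function and its parameters are hypothetical, and the 1-minute gap is approximate.

```python
from datetime import datetime, timedelta
from typing import Optional

FIRST_CHECK_DELAY = timedelta(minutes=3)
MIN_CHECK_GAP = timedelta(minutes=1)  # Approximate: "about once per minute".


def recovery_check_possible(
    now: datetime,
    tripped_at: datetime,
    last_check_at: Optional[datetime],
    settings_changed: bool,
) -> bool:
    """Hypothetical model: can a background test request be sent at `now`?"""
    if settings_changed:
        return False  # Any change after the trip stops automatic recovery.
    if now - tripped_at < FIRST_CHECK_DELAY:
        return False
    return last_check_at is None or now - last_check_at >= MIN_CHECK_GAP


trip = datetime(2025, 1, 1, 12, 0)
print(recovery_check_possible(trip + timedelta(minutes=2), trip, None, False))  # False
```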

## Rotate your signing secret

Click **Rotate secret** under **Request signing** to replace your signing secret. If your organization has no secret yet, the same button reads **Generate secret** and creates the first one. Rotation is an immediate cutover: the new secret is generated and revealed once, the old secret can no longer be retrieved, and no request is ever signed with both secrets, so there is no overlap period to rely on.

Requests signed with the previous secret can still arrive briefly after rotation; [Verify the signature](https://platform.claude.com/docs/en/manage-claude/inference-hooks-endpoint#verify-the-signature) covers how your AI security server should handle the switchover.
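
One possible approach is to accept the previous secret for a short window that you set. The sketch below shows only that switchover logic. It computes the signature from the `webhook-id` and `webhook-timestamp` header values and the body, as in "Verify the signature", and leaves out that procedure’s other checks, such as rejecting requests with missing headers. The function names, the secrets, and the grace window are hypothetical.

```python
import base64
import hashlib
import hmac
from typing import Optional


def sign(secret: str, message_id: str, timestamp: str, body: bytes) -> bytes:
    key = base64.b64decode(secret.removeprefix("whsec_"))
    payload = f"{message_id}.{timestamp}.".encode() + body
    return b"v1," + base64.b64encode(hmac.new(key, payload, hashlib.sha256).digest())


def verify(
    body: bytes,
    message_id: str,
    timestamp: str,
    signatures: str,
    now: float,
    current: str,
    previous: Optional[str] = None,
    previous_expires_at: float = 0.0,  # Hypothetical end of your grace window.
) -> bool:
    candidates = [current]
    if previous is not None and now < previous_expires_at:
        candidates.append(previous)
    # compare_digest is designed to resist timing attacks.
    return any(
        hmac.compare_digest(sign(secret, message_id, timestamp, body), signature.encode())
        for secret in candidates
        for signature in signatures.split()
    )


old = "whsec_" + base64.b64encode(b"old-secret").decode()
new = "whsec_" + base64.b64encode(b"new-secret").decode()
late = sign(old, "example-id", "100", b"{}").decode()
print(verify(b"{}", "example-id", "100", late, 100.0, new, old, 160.0))  # True
```

Keep the window short, and drop the previous secret right away if you rotated because it leaked.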

## Audit trail

Inference hooks activity is recorded in your organization’s [Activity Feed](https://platform.claude.com/docs/en/manage-claude/compliance-activity-feed): configuration changes, denials, circuit breaker trips, and requests that proceeded without inspection because no verdict could be obtained.

That last kind is recorded only while **Enforce verdicts** is on and **Mode** is **Allow the request**. Its reason is `endpoint_timeout`, `endpoint_error` for any other problem calling your AI security server, or `internal_error` for a failure on Anthropic’s side. Under **Block the request** or **Shadow mode**, failed requests aren’t recorded individually.

The circuit breaker’s automatic recovery isn’t recorded in any mode. While the circuit breaker is tripped, no per-request Inference hooks activities are recorded; the trip activity is the feed’s record of that window. Denial records carry identifiers that let you join each denial to the matching record in your own system.

File checks add the same records for denied files and for files that proceeded because no verdict could be obtained. Such a record says that it concerned a file and holds no other file data. A file refused for its size, or refused with no verdict, adds no record. Neither does a file that proceeds because Anthropic can’t read whether your organization may use Inference hooks.
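
When you reconcile the feed with your own logs, it helps to know which failed requests leave a record. This sketch covers requests that got no verdict. The three reason strings come from this section; the function and the `failure` values are hypothetical.

```python
from typing import Optional


def no_verdict_record_reason(
    enforce_verdicts: bool, mode: str, breaker_tripped: bool, failure: str
) -> Optional[str]:
    """Hypothetical model: return the recorded reason, or None if nothing is recorded."""
    if not enforce_verdicts or mode != "Allow the request":
        return None  # Only fail-open requests are recorded individually.
    if breaker_tripped:
        return None  # The trip activity is the only record of that window.
    if failure == "timeout":
        return "endpoint_timeout"
    if failure == "anthropic":
        return "internal_error"
    return "endpoint_error"  # Any other problem calling your server.


print(no_verdict_record_reason(True, "Block the request", False, "timeout"))  # None
```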

## Turn Inference hooks off

There are two levels of off:

* **Enforce verdicts** off, on the Inference hooks settings page: within about a minute, all checks stop and nothing more goes to your AI security server; requests already in flight complete under the old setting. The settings page stays available, so use this to pause enforcement while you work on your AI security server.
* **Allow for your organization** off, in **Data and privacy** settings: all checks stop, and the Inference hooks settings become unavailable until you turn it back on. Your endpoint configuration, custom headers, and signing secret are kept either way. Turning **Allow for your organization** back on forces **Enforce verdicts** off and clears a tripped circuit breaker, so turn enforcement on again when you are ready.

## Next steps

<CardGroup cols={2}>
  <Card title="File checks (beta)" href="https://platform.claude.com/docs/en/manage-claude/inference-hooks-file-checks">
    What a file check covers.
  </Card>

  <Card title="Develop an Inference hooks integration" href="https://platform.claude.com/docs/en/manage-claude/inference-hooks-endpoint">
    Build the AI security server: the request and verdict schemas, signature verification, and operational semantics.
  </Card>

  <Card title="Inference hooks overview" href="https://platform.claude.com/docs/en/manage-claude/inference-hooks">
    What Inference hooks are, how the verdict round trip works, and what gets sent to your AI security server.
  </Card>
</CardGroup>