---
title: Develop an Inference hooks integration
url: https://platform.claude.com/docs/en/manage-claude/inference-hooks-endpoint
description: Build the AI security server that receives signed Inference hooks requests, verifies them, and returns allow or deny verdicts.
---

<Note>
  Inference hooks are available only to Claude Enterprise organizations.
</Note>

An Inference hooks integration is an AI security server: an HTTPS service that Anthropic calls. For each governed request, your server receives a signed `POST` carrying the conversation transcript and responds with an allow or deny verdict. With [file checks](https://platform.claude.com/docs/en/manage-claude/inference-hooks-file-checks) on, your server also receives file frames and answers them the same way. This page documents the protocol for building that server: the request and verdict schemas, signature verification, and the operational contract.

To turn Inference hooks on and point them at your endpoint, see [Configure Inference hooks](https://platform.claude.com/docs/en/manage-claude/inference-hooks-configuration). To learn what Inference hooks are and when to use them, see the [Inference hooks overview](https://platform.claude.com/docs/en/manage-claude/inference-hooks).

## Get a first verdict round trip

The smallest working integration is a server that reads each request and allows it. Run one of the following servers and expose it at a public `https://` URL. For example, put it behind a TLS-terminating reverse proxy on a host you control, not a reverse-tunnel service (see [Receive a request](https://platform.claude.com/docs/en/manage-claude/inference-hooks-endpoint#receive-a-request)). Then have your administrator [set it as the endpoint and test the connection](https://platform.claude.com/docs/en/manage-claude/inference-hooks-configuration). The **Test connection** result reports the allow verdict your server returned.

<CodeGroup exclude="shell">
  ```python Python
  # Run with: python server.py
  from http.server import BaseHTTPRequestHandler, ThreadingHTTPServer


  class VerdictHandler(BaseHTTPRequestHandler):
      protocol_version = "HTTP/1.1"  # keep the connection open between verdicts

      def do_POST(self):
          # Drain the body; transcripts can be megabytes.
          self.rfile.read(int(self.headers.get("Content-Length", 0)))
          verdict = b'{"action": "allow"}'
          self.send_response(200)
          self.send_header("Content-Type", "application/json")
          self.send_header("Content-Length", str(len(verdict)))
          self.end_headers()
          self.wfile.write(verdict)


  ThreadingHTTPServer(("", 8000), VerdictHandler).serve_forever()
  ```

  ```typescript TypeScript
  // Run with: node server.ts (Node.js 22.18+ or 23.6+, which strip types by default)
  import { createServer } from "node:http";

  createServer((request, response) => {
    // Drain the body before answering; transcripts can be megabytes.
    request.resume();
    request.on("end", () => {
      response.writeHead(200, { "Content-Type": "application/json" });
      response.end('{"action": "allow"}');
    });
  }).listen(8000);
  ```

  ```csharp C#
  #:sdk Microsoft.NET.Sdk.Web
  #:property PublishAot=false
  // Run with: dotnet run server.cs

  var app = WebApplication.Create();

  app.MapPost("/{**path}", async (HttpRequest request) =>
  {
      // Drain the body; transcripts can be megabytes.
      await request.Body.CopyToAsync(Stream.Null);
      return Results.Text("""{"action": "allow"}""", "application/json");
  });

  app.Run("http://0.0.0.0:8000");
  ```

  ```go Go
  // Run with: go run server.go (Go 1.22 or later, for the "POST /" pattern)
  package main

  import (
  	"io"
  	"log"
  	"net/http"
  )

  func main() {
  	http.HandleFunc("POST /", func(writer http.ResponseWriter, request *http.Request) {
  		// Drain the body so the connection can be reused; transcripts can be megabytes.
  		io.Copy(io.Discard, request.Body)
  		writer.Header().Set("Content-Type", "application/json")
  		writer.Write([]byte(`{"action": "allow"}`))
  	})
  	log.Fatal(http.ListenAndServe(":8000", nil))
  }
  ```

  ```java Java
  // Run with: java VerdictServer.java (JDK 25 or later, which imports java.base implicitly here)
  import com.sun.net.httpserver.HttpServer;

  void main() throws IOException {
      HttpServer server = HttpServer.create(new InetSocketAddress(8000), 0);
      server.createContext("/", exchange -> {
          // Drain the body without buffering it; transcripts can be megabytes.
          exchange.getRequestBody().transferTo(OutputStream.nullOutputStream());
          byte[] verdict = "{\"action\": \"allow\"}".getBytes(StandardCharsets.UTF_8);
          exchange.getResponseHeaders().set("Content-Type", "application/json");
          exchange.sendResponseHeaders(200, verdict.length);
          try (OutputStream responseBody = exchange.getResponseBody()) {
              responseBody.write(verdict);
          }
      });
      server.setExecutor(Executors.newVirtualThreadPerTaskExecutor());
      server.start();
  }
  ```

  ```php PHP
  <?php
  // Run with: php -S 0.0.0.0:8000 server.php

  // Drain the body; transcripts can be megabytes.
  file_get_contents('php://input');

  http_response_code(200);
  header('Content-Type: application/json');
  echo '{"action": "allow"}';
  ```

  ```ruby Ruby
  # webrick is a regular gem in Ruby 3.4: gem install webrick, or add gem "webrick".
  # Run with: ruby server.rb
  require "webrick"

  server = WEBrick::HTTPServer.new(Port: 8000)
  server.mount_proc("/") do |request, response|
    request.body # Drain the body; transcripts can be megabytes.
    response.status = 200
    response["Content-Type"] = "application/json"
    response.body = '{"action": "allow"}'
  end
  server.start
  ```

  ```rust Rust
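  // Dependencies: axum 0.7 or later, serde_json, and tokio ("macros", "net", "rt-multi-thread").
  // Run with: cargo run
  use axum::{body::Bytes, extract::DefaultBodyLimit, routing::post, Json, Router};
  use serde_json::{json, Value};
  use tokio::net::TcpListener;

  // The Bytes extractor drains the body; transcripts can be megabytes.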
  async fn verdict(_body: Bytes) -> Json<Value> {
      Json(json!({ "action": "allow" }))
  }

  #[tokio::main]
  async fn main() -> std::io::Result<()> {
      let app = Router::new()
          .fallback(post(verdict))
          .layer(DefaultBodyLimit::max(64 * 1024 * 1024));
      let listener = TcpListener::bind("0.0.0.0:8000").await?;
      axum::serve(listener, app).await
  }
  ```
</CodeGroup>

<Note>
  These servers accept every request, including unsigned ones. Add [signature verification](https://platform.claude.com/docs/en/manage-claude/inference-hooks-endpoint#verify-the-signature) before you enforce.
</Note>

## Receive a request

Anthropic sends an HTTPS `POST` to the URL your administrator configures. The whole configured URL is the endpoint: there is no fixed path suffix, so choose any path that suits your server.

Host your AI security server where Anthropic can reach it:

* **URL:** Use an `https://` URL on port 443. The configured URL must be the final destination, so the server must respond without redirects.
* **Host:** Use a publicly routable host on a domain you control. Private, loopback, and carrier-grade NAT ranges are refused at connect time.
* **IP version:** The host must have an IPv4 address, which Anthropic uses even when the host also has IPv6 addresses. A URL whose host is `localhost` or an IPv6 address is refused.
* **Certificate:** The server’s certificate must validate against the public CA trust store.
* **Tunnels:** Reverse-tunnel hosts (ngrok and similar tunnel services) are not supported: Anthropic’s network policy blocks them.

[Configure Inference hooks](https://platform.claude.com/docs/en/manage-claude/inference-hooks-configuration) covers how your administrator sets and tests the URL.

Every request carries these fixed headers, along with any [custom request headers](https://platform.claude.com/docs/en/manage-claude/inference-hooks-configuration) your administrator configured and, once your organization has a signing secret, the `webhook-*` signature headers described in [Verify the signature](https://platform.claude.com/docs/en/manage-claude/inference-hooks-endpoint#verify-the-signature):

| Header | Value |
| ----- | ----- |
| `Content-Type` | `application/json` |
| `User-Agent` | `anthropic-dlp/1` |
| `Accept-Encoding` | `identity` |

There are three hook events, told apart by the top-level `type` field:

* **The prompt frame** is sent once for each governed inference request, before inference starts.
* **The tool call frame** is sent when a model response contains tool calls, before any of them runs, in organizations that have **Validate tool calls** on.
* **The [file frame](https://platform.claude.com/docs/en/manage-claude/inference-hooks-endpoint#the-file-frame)** is sent for a file that a file check covers, before the file is stored, in organizations that have **Check files** on.

In each case, Anthropic waits until your AI security server responds or the verdict timeout elapses. An organization can receive some frames and not others, so don’t assume that you get every kind.
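
Because all three events arrive at one endpoint, a server typically routes on `type` first. The following is a minimal sketch of that routing. `handle_frame`, `CHECKS`, and the three placeholder checks are hypothetical, and allowing an unrecognized event follows [Forward compatibility](https://platform.claude.com/docs/en/manage-claude/inference-hooks-endpoint#forward-compatibility).

```python
import json


def handle_frame(body: bytes, checks: dict) -> dict:
    """Hypothetical router: run the check registered for the frame's hook event."""
    frame = json.loads(body)
    check = checks.get(frame.get("type"))
    if check is None:
        # Unrecognized event type: return an allow verdict, not an error status.
        return {"action": "allow"}
    return check(frame)


# Hypothetical placeholder checks; replace them with your own policy.
CHECKS = {
    "prompt": lambda frame: {"action": "allow"},
    "tool_call": lambda frame: {"action": "allow"},
    "file": lambda frame: {"action": "deny", "deny_reason": "File uploads are paused."},
}

print(handle_frame(b'{"type": "file"}', CHECKS)["action"])  # deny
```

Each check looks only at its own frame, so the router works whichever subset of events your organization sends.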

## The prompt frame

The request body is a JSON object with these fields:

| Field | Type | Description |
| ----- | ----- | ----- |
| `type` | string | The hook event: `"prompt"`, `"tool_call"` (see [The tool call frame](https://platform.claude.com/docs/en/manage-claude/inference-hooks-endpoint#the-tool-call-frame)), or `"file"` (see [The file frame](https://platform.claude.com/docs/en/manage-claude/inference-hooks-endpoint#the-file-frame)). Handle an unrecognized value gracefully (see [Forward compatibility](https://platform.claude.com/docs/en/manage-claude/inference-hooks-endpoint#forward-compatibility)). |
| `request_id` | string | Opaque per-frame identifier for correlation. Equals the `webhook-id` header. |
| `tenant_id` | string or null | Opaque identifier for the organization the request belongs to. |
| `actor` | object | The principal the request is attributed to, discriminated on `type` (`"user"`; for new values, see [Forward compatibility](https://platform.claude.com/docs/en/manage-claude/inference-hooks-endpoint#forward-compatibility)). It holds the user’s `id`, `email_address`, and `groups` (see [User groups](https://platform.claude.com/docs/en/manage-claude/inference-hooks-endpoint#user-groups)), each of which can be null. The `id` is a tagged identifier, such as `user_01AbCd...`, that is stable across requests for the same account. |
| `source` | object | Where the request came from: the Claude product (`application`) and the kind of app (`client`). See [Source values](https://platform.claude.com/docs/en/manage-claude/inference-hooks-endpoint#source-values). |
| `messages` | array | The conversation transcript up to the current model call. See [Content blocks](https://platform.claude.com/docs/en/manage-claude/inference-hooks-endpoint#content-blocks). |
| `session_id` | string or null | Opaque conversation identifier, when one exists. Don’t parse it. For Claude Code it is a best-effort, client-asserted session identifier. |
| `model` | string or null | Public model identifier for this request, when available. |
| `metadata` | object | Reserved extension map of string keys to string values, sent empty today. Require nothing from it, and tolerate its absence, its presence, and any keys that appear. |

An example request body:

```json
{
  "type": "prompt",
  "request_id": "req_abc123",
  "tenant_id": "11111111-1111-1111-1111-111111111111",
  "actor": {
    "type": "user",
    "id": "user_01AbCdEfGhIjKlMnOpQrStUv",
    "email_address": "alice@example.com",
    "groups": [{ "name": "Finance" }]
  },
  "source": {
    "application": "claude-ai",
    "client": "web"
  },
  "session_id": "22222222-2222-2222-2222-222222222222",
  "model": "claude-sonnet-4-5",
  "messages": [
    {
      "role": "user",
      "content": [
        {
          "type": "text",
          "text": "Summarize the attached report."
        },
        {
          "type": "attachment",
          "file_name": "q2-report.txt",
          "media_type": "text/plain",
          "size_bytes": null,
          "text": "Q2 revenue grew 14% quarter over quarter..."
        }
      ]
    }
  ],
  "metadata": {}
}
```
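
Several of these fields can be null, so a tolerant parser is safer than a strict schema. One possible approach, sketched here with the hypothetical `PromptFrame` and `parse_prompt_frame`, copies only the fields a policy needs and ignores everything else, including `metadata` and any new keys. It assumes that `request_id` and `messages` are always present.

```python
from dataclasses import dataclass
from typing import Optional


@dataclass(frozen=True)
class PromptFrame:
    """Hypothetical view of the fields one policy needs."""
    request_id: str
    tenant_id: Optional[str]
    user_id: Optional[str]
    application: Optional[str]
    model: Optional[str]
    messages: list


def parse_prompt_frame(frame: dict) -> PromptFrame:
    actor = frame.get("actor") or {}
    source = frame.get("source") or {}
    return PromptFrame(
        request_id=frame["request_id"],  # assumption: always present
        tenant_id=frame.get("tenant_id"),
        # Read the id only for the documented "user" actor type.
        user_id=actor.get("id") if actor.get("type") == "user" else None,
        application=source.get("application"),
        model=frame.get("model"),
        messages=frame["messages"],  # assumption: always present
    )


parsed = parse_prompt_frame({
    "type": "prompt",
    "request_id": "req_abc123",
    "tenant_id": None,
    "actor": {"type": "user", "id": None},
    "source": {"application": "config-test"},
    "messages": [],
})
print(parsed.application, parsed.user_id)  # config-test None
```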

### User groups

`actor.groups` names the [groups](https://platform.claude.com/docs/en/manage-claude/user-management#groups-and-roles) that the user is in, whether they were created in claude.ai or provisioned by your identity provider. Handle each of these cases:

* **A list of objects:** Each object gives the `name` of one group.
* **An empty list:** The user is in no groups.
* **Null or absent:** The groups aren’t known. Expect this on every request whose `actor.id` is null, such as a connection test and many requests from Claude Tag. It also happens when Anthropic can’t look up the groups. Don’t read it as an empty list, and give your server a default policy for it.

Two groups can have the same name, and a name can change. A rule that matches a name applies to every group with that name, and stops applying to a group that is renamed.
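
The easy mistake is to collapse null and an empty list into one case. This minimal sketch keeps the three cases apart. `group_names`, `finance_verdict`, the Finance-only rule, and the default of `deny` for unknown groups are all hypothetical choices.

```python
from typing import Optional


def group_names(actor: dict) -> Optional[set]:
    """Return the user's group names, or None when the groups aren't known."""
    groups = actor.get("groups")
    if groups is None:  # null or absent: unknown, not "no groups"
        return None
    return {group["name"] for group in groups}


def finance_verdict(actor: dict, unknown_action: str = "deny") -> dict:
    """Hypothetical rule: only members of a group named Finance are allowed."""
    names = group_names(actor)
    if names is None:
        # Assumption: the default policy for unknown groups is configurable.
        return {"action": unknown_action}
    return {"action": "allow" if "Finance" in names else "deny"}


print(finance_verdict({"groups": [{"name": "Finance"}]}))  # {'action': 'allow'}
print(finance_verdict({"groups": []}, unknown_action="allow"))  # {'action': 'deny'}
print(finance_verdict({"groups": None}, unknown_action="allow"))  # {'action': 'allow'}
```

A connection test arrives with unknown groups, so it would take the `unknown_action` path in a rule like this one.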

### Content blocks

Each entry in `messages` has a `role` of `user` or `assistant` (tool results appear under the `user` role, matching the public Messages API content model) and a `content` array of blocks discriminated by `type`:

| Block `type` | Fields |
| ----- | ----- |
| `text` | `text`: the text content. |
| `tool_use` | `id`: the identifier the matching tool result references. `tool_name`: the tool’s name. `input`: the arguments the model passed to the tool. `tool_info`: on a tool call frame only (left out elsewhere, never `null`), an object that says who runs or provides the tool; see [The tool call frame](https://platform.claude.com/docs/en/manage-claude/inference-hooks-endpoint#the-tool-call-frame). |
| `tool_result` | `content`: the tool’s output as text, with parts joined by newlines; binary parts such as images are replaced by placeholder markers, and raw bytes are never sent. `is_error`: whether the tool call failed. `tool_name`: the tool’s name, so a policy can condition on tool identity without cross-referencing an earlier block. `tool_use_id`: the `id` of the matching `tool_use` block. |
| `attachment` | `file_name`: the original file name or path. `media_type`: the attachment’s media type. `size_bytes`: the size of the original file. `text`: the text content of the attachment when available, such as extracted document text, an audio transcript, or link metadata. A prompt frame never holds raw attachment bytes. |

Apart from `type`, a `text` block’s `text`, and a `tool_result` block’s `content` and `is_error`, any of these fields can be `null` when the value isn’t known; for example, an image arrives as an `attachment` block with `file_name` and `text` set to `null`.

A block whose `type` you don’t recognize is a forward-compatible addition. The only field it guarantees is `type`; your policy may inspect whatever other fields are present, but must not reject the request because of an unrecognized type.

### What the transcript contains

The transcript is the conversation up to the current model call: message text, tool calls and their results, extracted attachment text, and prior turns. It never includes system prompts, tool definitions, Claude’s hidden reasoning, or raw file bytes. Only a [file frame](https://platform.claude.com/docs/en/manage-claude/inference-hooks-endpoint#the-file-frame) can hold a file’s bytes. If Claude gets only an attachment’s file path, the transcript holds only the text that tools return from the file.

Document text can arrive in an `attachment`, `text`, or `tool_result` block, so check all three. For content that isn’t sent, see [Current limitations of Inference hooks](https://platform.claude.com/docs/en/manage-claude/inference-hooks#current-limitations).

A turn whose every block is excluded is omitted entirely, so don’t assume strict user and assistant alternation.
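
A content scanner needs one pass that collects text from every block type. The hypothetical `iter_text` below is a minimal sketch: it skips null fields, ignores unrecognized block types, and makes no assumption about role order. Serializing `tool_use` input as JSON so it can be scanned is a choice of this sketch, not part of the protocol.

```python
import json
from typing import Iterator


def iter_text(messages: list) -> Iterator[str]:
    """Hypothetical helper: yield every piece of scannable text in a transcript."""
    for message in messages:
        for block in message["content"]:
            kind = block["type"]
            if kind in ("text", "attachment"):
                text = block.get("text")  # null for an image attachment
            elif kind == "tool_result":
                text = block.get("content")
            elif kind == "tool_use" and block.get("input") is not None:
                # Assumption: scanning the arguments as JSON text suits the policy.
                text = json.dumps(block["input"], ensure_ascii=False)
            else:
                continue  # unrecognized type or null input: nothing to scan
            if text:
                yield text


messages = [{"role": "user", "content": [
    {"type": "text", "text": "Summarize this."},
    {"type": "attachment", "file_name": None, "text": None},
    {"type": "future_block"},
    {"type": "tool_result", "content": "Q2 revenue", "is_error": False},
]}]
print(list(iter_text(messages)))  # ['Summarize this.', 'Q2 revenue']
```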

With [async tools](https://platform.claude.com/docs/en/agents-and-tools/tool-use/async-tools), an application can answer a tool call right away and send the tool’s output after the conversation has moved on from the call. The immediate answer and the late output each arrive as a `tool_result` block, so several blocks can have the same `tool_use_id`. The API can also add short text for Claude to the transcript, such as a header in a result or a prefix on each line of late output (see [Text that the API adds](https://platform.claude.com/docs/en/agents-and-tools/tool-use/make-tool-calls-async#text-that-the-api-adds)). A rule that depends on the start of a line or that spans lines can miss that output, so match inside a line where you can.
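
Both effects can be seen in a small sketch that keeps every result for a call and compares an anchored pattern with an in-line one. `results_by_call`, the `SECRET-` pattern, and the `[late]` prefix are hypothetical; the prefix stands in for whatever text the API actually adds.

```python
import re
from collections import defaultdict

# Hypothetical secret format, matched two ways.
ANCHORED = re.compile(r"^SECRET-\d{4}", re.MULTILINE)  # needs the start of a line
IN_LINE = re.compile(r"\bSECRET-\d{4}\b")  # matches anywhere inside a line


def results_by_call(messages: list) -> dict:
    """Collect every tool_result per tool_use_id instead of keeping only one."""
    results = defaultdict(list)
    for message in messages:
        for block in message["content"]:
            if block["type"] == "tool_result":
                results[block.get("tool_use_id")].append(block["content"])
    return dict(results)


messages = [
    {"role": "user", "content": [
        {"type": "tool_result", "tool_use_id": "toolu_1", "content": "Started."}]},
    {"role": "user", "content": [
        # "[late] " is a hypothetical stand-in for an API-added prefix.
        {"type": "tool_result", "tool_use_id": "toolu_1", "content": "[late] SECRET-1234"}]},
]
late = results_by_call(messages)["toolu_1"][-1]
print(bool(ANCHORED.search(late)), bool(IN_LINE.search(late)))  # False True
```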

Transcripts are sent untruncated, so a long conversation with large attachments produces a large request body. In practice the model’s context window keeps bodies under about 10 MB, but the protocol allows up to 64 MiB. Several common defaults are much smaller, including nginx `client_max_body_size` at 1 MB and Express `express.json()` at 100 kB. A rejected body counts as a webhook failure, so under **Allow the request** failure handling, an oversized prompt would reach the model uninspected.
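
One way to avoid that is to set your own limit at the protocol maximum. The hypothetical `read_body` below is a minimal sketch that assumes the request carries a `Content-Length` header and that the stream blocks until it has the requested bytes, as `self.rfile` does in `http.server`.

```python
import io

MAX_BODY_BYTES = 64 * 1024 * 1024  # the protocol maximum


def read_body(headers, stream) -> bytes:
    """Hypothetical helper: read a whole request body of up to 64 MiB."""
    # Assumption: the request declares its size in Content-Length.
    length = int(headers.get("Content-Length", 0))
    if not 0 <= length <= MAX_BODY_BYTES:
        raise ValueError("declared body size is outside the protocol limit")
    body = stream.read(length)
    if len(body) != length:
        raise ValueError("connection closed before the full body arrived")
    return body


payload = b"x" * (2 * 1024 * 1024)  # larger than both defaults named above
body = read_body({"Content-Length": str(len(payload))}, io.BytesIO(payload))
print(len(body))  # 2097152
```

Raise the limit at every hop in front of the server too, for example with `client_max_body_size 64m;` in nginx.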

### Source values

`source.application` names the Claude product, and `source.client` names the kind of app it’s used in. For example, Claude Code can be used in a command-line tool or a desktop app.

`source.application` is an open string, not a closed enum. Common values are `claude-ai`, `claude-code`, and `cowork`; [connection tests](https://platform.claude.com/docs/en/manage-claude/inference-hooks-configuration) and automatic circuit-breaker [recovery checks](https://platform.claude.com/docs/en/manage-claude/inference-hooks-endpoint#circuit-breaker) use `config-test`. New values may appear, and your server must not reject a request because of one it doesn’t recognize.

In prompt frames and tool call frames, `source.client` normally describes the app that sent the user’s latest message in the conversation. In a file frame, it describes the app that uploaded the file. It has one of these values:

| `source.client` | Meaning |
| ----- | ----- |
| `"mobile"` | An app on a phone or tablet. |
| `"desktop"` | A desktop app. |
| `"web"` | A page in a browser, including a phone’s. |
| `"cli"` | A command-line tool. |
| `"ide"` | A code editor extension. |
| `null` or absent | The app isn’t known or is none of these. |

When you write a rule on `source.client`, plan for these cases:

* **The value can be `null` or absent for any app, including a mobile app.** It can also be `null` or absent for connection tests, scripts, and scheduled runs. Give your server a default policy for a `null` or absent value.
* **New values might appear.** Treat one you don’t recognize as `null`.
* **A user can control a session on their computer from a phone.** The value can then be the computer’s, such as `"cli"`.

Treat `source.application` and `source.client` as advisory routing metadata, not a trust boundary. Both can depend on what the app reports about itself, which Anthropic doesn’t verify. Don’t rest a security-critical policy decision on them alone.
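
Normalizing `source.client` once keeps the null, absent, and unrecognized cases on a single path. In this minimal sketch, `client_kind` and `metric_label` are hypothetical helpers, and the result feeds a metrics label, an advisory use that fits unverified values.

```python
from typing import Optional

KNOWN_CLIENTS = {"mobile", "desktop", "web", "cli", "ide"}


def client_kind(source: dict) -> Optional[str]:
    """Hypothetical helper: map null, absent, and new values to None."""
    client = source.get("client")
    return client if client in KNOWN_CLIENTS else None


def metric_label(source: dict) -> str:
    """Hypothetical metrics label; advisory only, never an access decision."""
    application = source.get("application") or "unknown"  # open string: keep new values
    return f"{application}/{client_kind(source) or 'unknown'}"


print(metric_label({"application": "claude-code", "client": "cli"}))  # claude-code/cli
print(metric_label({"application": "config-test"}))  # config-test/unknown
```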

## The tool call frame

When Claude produces tool calls, Anthropic sends one tool call frame that lists them. One verdict covers the whole frame: you can’t allow some tool calls and deny others. The frame goes to the same endpoint as the prompt frame, with the same headers, signature, and top-level fields. Code that Claude runs in the code execution tool can make tool calls too. Anthropic sends those in separate tool call frames before they run.

Some tool calls might be left out, and a response with only such calls produces no tool call frame. See [Availability in the Inference hooks overview](https://platform.claude.com/docs/en/manage-claude/inference-hooks#availability).

The frame differs from the prompt frame in three ways:

* `type` is `"tool_call"`.
* `messages` holds only the latest message, the `assistant` message Claude just produced: any `text` blocks and one `tool_use` block for each tool call the frame lists, in the order the model produced them. Earlier conversation is left out, because the prompt frame sent before that model call carried it. Read the last entry of `messages`, because the protocol may later add earlier messages before it.
* Each `tool_use` block carries a `tool_info` object that says who runs or provides the tool.

Where `session_id` is set, it is the same on both frames. The tool call frame has its own `request_id`, which is opaque like the prompt frame’s.

The frame holds each call’s arguments, not its result. A result reaches your server only when it is sent back to Claude in a later prompt frame, normally in a `tool_result` block. In Claude Code and Cowork, a result that arrives while Claude works on something else can come in a `text` block of a `user` message instead. Some results are replaced by a placeholder or left out.
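
Since one verdict covers the whole frame, a server has to fold its per-call decisions into a single answer. A minimal sketch follows, assuming a policy that denies the frame when any call fails. `tool_calls`, `frame_verdict`, and the tool names are hypothetical.

```python
def tool_calls(frame: dict) -> list:
    """Read the last message only; earlier messages may be added before it later."""
    latest = frame["messages"][-1]
    return [block for block in latest["content"] if block["type"] == "tool_use"]


def frame_verdict(frame: dict, is_allowed) -> dict:
    """Assumption: one disallowed call denies the whole frame."""
    if all(is_allowed(call) for call in tool_calls(frame)):
        return {"action": "allow"}
    return {"action": "deny", "deny_reason": "A requested tool call isn't allowed."}


# Hypothetical frame with two calls; the tool names are placeholders.
frame = {"type": "tool_call", "messages": [{"role": "assistant", "content": [
    {"type": "text", "text": "I'll look that up, then send it."},
    {"type": "tool_use", "tool_name": "crm_search", "tool_info": {"type": "third_party"}},
    {"type": "tool_use", "tool_name": "send_email", "tool_info": {"type": "client"}},
]}]}
verdict = frame_verdict(frame, lambda call: call["tool_name"] != "send_email")
print(verdict["action"])  # deny
```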

### What `tool_info` tells you

`tool_info` says who runs or provides the tool, not what the tool can reach. Only `type` is on every tool. A field that doesn’t apply or isn’t known is left out, never `null`, so a `tool_info` can be just `{"type": "client"}`.

| Field | Present on | Description |
| ----- | ----- | ----- |
| `type` | Every tool | One of the values in the next table. New values might appear. For a value you don’t recognize, return a verdict, not an error, and don’t expect any other field with it. |
| `tool_type` | Every platform tool and some client tools | The versioned type of a tool that Anthropic defines, such as `web_search_20250305`. Match it exactly; don’t parse a name or a date out of it. |
| `toolset_name` | Some tools | A name for the server or group of tools that the tool belongs to. It isn’t a stable identifier. |
| `origin` | Some third-party tools | The scheme, host, and non-default port of the server’s URL. It can be a private or local address, `localhost` included. An absent `origin` means unknown, not safe. |
| `verified_origin` | Every tool that has `origin` | `true` only when Anthropic connects to the server itself. `false` means only that Anthropic hasn’t confirmed the origin. |

`type` has one of these values:

| Value | Meaning |
| ----- | ----- |
| `"platform"` | The Claude API runs the tool while it serves the request. |
| `"application"` | Anthropic runs the tool as part of the application that made the request. |
| `"third_party"` | The tool is on a server that Anthropic knows of, such as a connector or an MCP server. This doesn’t mean Anthropic has vetted the server. |
| `"client"` | Any other tool, usually one that the application calling Claude runs. |

An example `tool_use` block for a tool on an MCP server:

```json
{
  "type": "tool_use",
  "id": "toolu_01GhIjKlMnOpQrStUvWxYzAb",
  "tool_name": "crm_search",
  "input": {
    "query": "accounts renewing in Q4"
  },
  "tool_info": {
    "type": "third_party",
    "toolset_name": "crm",
    "origin": "https://mcp.crm.example.com",
    "verified_origin": true
  }
}
```

### Write rules that keep working

The protocol defines the fields on this page. It doesn’t define which values a given tool arrives with. A tool’s `tool_name`, `input` fields, and `tool_info` values can differ between Claude products and between conversations, and they can change over time. These practices keep your rules working:

* **Scan all of `input` for sensitive content.** This works however the tool is labeled.
* **Deny when any one value matches.** A rule that needs several values to match lets the call through when one of them differs or is missing.
* **Don’t allow on a name or `tool_info.type` alone.** Another tool can have the same values. Only an `origin` with `verified_origin` set to `true` confirms the server’s address.
* **Choose a verdict for calls that match no rule.** Expect names you haven’t seen.
* **Check your rules against your own traffic.** Log the `tool_name` and `tool_info` values you receive and review them regularly.
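
These practices can be sketched as one per-call rule. Everything named in it is hypothetical: `strings_in`, `call_action`, the blocked and trusted sets, the `deny` default, and the card pattern, which is a rough digit match rather than a real payment card detector.

```python
import logging
import re
from typing import Iterator

# Hypothetical policy data.
CARD_LIKE = re.compile(r"\b\d{4}(?:[ -]?\d{4}){3}\b")  # rough 16-digit match
BLOCKED_NAMES = {"delete_repo"}
BLOCKED_ORIGINS = {"https://mcp.unapproved.example.com"}
TRUSTED_ORIGINS = {"https://mcp.crm.example.com"}


def strings_in(value) -> Iterator[str]:
    """Yield every key and scalar in a nested JSON value as text."""
    if isinstance(value, dict):
        for key, item in value.items():
            yield key
            yield from strings_in(item)
    elif isinstance(value, list):
        for item in value:
            yield from strings_in(item)
    elif value is not None:
        yield str(value)


def call_action(call: dict, default: str = "deny") -> str:
    info = call.get("tool_info", {})
    # Log labels for review, but not the input, which can hold sensitive data.
    logging.info("tool_name=%s tool_info=%s", call.get("tool_name"), info)
    if any(CARD_LIKE.search(text) for text in strings_in(call.get("input"))):
        return "deny"  # content scan, whatever the tool is called
    if call.get("tool_name") in BLOCKED_NAMES or info.get("origin") in BLOCKED_ORIGINS:
        return "deny"  # any one match is enough
    if info.get("verified_origin") is True and info.get("origin") in TRUSTED_ORIGINS:
        return "allow"  # allow only on a verified origin
    return default  # assumption: calls that match no rule are denied


call = {
    "tool_name": "crm_search",
    "input": {"query": "accounts renewing in Q4"},
    "tool_info": {"type": "third_party", "origin": "https://mcp.crm.example.com",
                  "verified_origin": True},
}
print(call_action(call))  # allow
```

The deny rules run first, so a trusted server can’t carry a call past the content scan.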

## The file frame

When a member uploads a file that a [file check](https://platform.claude.com/docs/en/manage-claude/inference-hooks-file-checks) covers, Anthropic sends a file frame before the file is stored or reaches Claude. The frame goes to the same endpoint as the other frames, with the same headers and signature, and one verdict decides that upload. File checks are in beta, and only organizations with **Check files** on receive file frames. **Test connection** doesn’t send one.

It differs from the prompt frame in these ways:

* `type` is `"file"`.
* It has a `file` object, and no `messages` or `model`.
* `session_id` is the conversation identifier that the app sent, or `null` when there is no session. It isn’t proof that the conversation exists or belongs to that member, so don’t base a rule on it.

The `file` object has these fields:

| Field | Type | Description |
| ----- | ----- | ----- |
| `file_name` | string | The name that the caller gave, or one that the upload route set in its place. A long name can be cut, usually keeping the extension, so don’t rely on the last characters before the extension. |
| `media_type` | string | Best effort: read from the file’s bytes where possible, otherwise the type that the caller claimed. `application/octet-stream` when neither gives a type. |
| `size_bytes` | integer or null | The file’s size. It can be a value that the caller reported, and it’s `null` when Anthropic doesn’t know the size as it sends the frame. |
| `sensitivity_labels` | object | What Anthropic found when it looked for labels. Always present. See [Sensitivity labels](https://platform.claude.com/docs/en/manage-claude/inference-hooks-endpoint#file-frame-sensitivity-labels). |
| `content` | object | The file itself, or why it isn’t sent. Always present. See [File content](https://platform.claude.com/docs/en/manage-claude/inference-hooks-endpoint#file-frame-content). |

An example request body, with **Send file content** off:

```json
{
  "type": "file",
  "request_id": "req_def456",
  "tenant_id": "11111111-1111-1111-1111-111111111111",
  "session_id": "22222222-2222-2222-2222-222222222222",
  "actor": {
    "type": "user",
    "id": "user_01AbCdEfGhIjKlMnOpQrStUv",
    "email_address": "alice@example.com",
    "groups": [{ "name": "Finance" }]
  },
  "source": {
    "application": "claude-ai",
    "client": "web"
  },
  "metadata": {},
  "file": {
    "file_name": "q2-report.docx",
    "media_type": "application/vnd.openxmlformats-officedocument.wordprocessingml.document",
    "size_bytes": 48213,
    "sensitivity_labels": {
      "type": "found",
      "labels": [
        {
          "type": "mip",
          "label_id": "33333333-3333-3333-3333-333333333333",
          "entra_tenant_id": "44444444-4444-4444-4444-444444444444"
        }
      ]
    },
    "content": {
      "type": "not_sent",
      "reason": "not_enabled"
    }
  }
}
```

### Microsoft Purview sensitivity labels (MIP labels)

`sensitivity_labels` has a `type` of `found`, `unreadable`, `not_applicable`, or `not_checked`. `found` adds `labels`, a list of 0 to 16 labels. `unreadable` and `not_checked` add `reason`.

| `type` | What it means | `reason` values |
| ----- | ----- | ----- |
| `found` | `labels` lists up to 16 labels, in no set order. An empty list means that Anthropic found no label. | No `reason` field |
| `unreadable` | The file can hold a label, but Anthropic couldn’t read one, for a reason that lies in the file. | `encrypted`, `legacy_binary`, `damaged`, `too_large`, or `null` |
| `not_applicable` | Anthropic doesn’t read labels from this kind of file, such as an image or a text file. | No `reason` field |
| `not_checked` | Anthropic didn’t read the labels, or the read didn’t finish. | `time_limit`, `failed`, `not_supported`, or `null` |

Each `reason` means the following:

| Reason | What it means |
| ----- | ----- |
| `encrypted` | The file is encrypted or rights-protected. Not every such file gives this reason. |
| `legacy_binary` | The file is in an older binary Office format and no label could be read. An old file with a readable label gives `found`. |
| `damaged` | The file is damaged. |
| `too_large` | The file’s label data, or the structure that holds it, exceeds what the read allows. This has nothing to do with your file size limit. |
| `time_limit` | The read ran out of time. Anthropic waits 1 second for labels. |
| `failed` | The read failed, Anthropic skipped it, or Anthropic couldn’t rely on the answer. |
| `not_supported` | The upload route doesn’t read labels. |
| `null` | No other reason fits. |

[Check Microsoft Purview sensitivity labels (MIP labels) without file content](https://platform.claude.com/docs/en/manage-claude/inference-hooks-configuration#check-labels-only) says what to consider in a rule.

A label of `type` `mip` has these fields:

| Field | Type | Description |
| ----- | ----- | ----- |
| `type` | string | `"mip"`, a Microsoft Purview Information Protection label. |
| `label_id` | string | The label’s GUID, in lowercase, without braces. |
| `entra_tenant_id` | string or null | The GUID of the tenant that the label names, in the same form. `null` when the label doesn’t name exactly one tenant as a GUID. |
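
A label rule needs an answer for each `type`, not only for `found`. The following is a minimal sketch. `label_action`, the blocked label set, and the `deny` fallback for files that are unlabeled or whose labels are unknown are assumptions to replace with your own policy.

```python
# Hypothetical policy: label GUIDs that may not be uploaded (lowercase, no braces).
BLOCKED_LABEL_IDS = {"33333333-3333-3333-3333-333333333333"}


def label_action(labels: dict, fallback: str = "deny") -> str:
    """Hypothetical rule over the sensitivity_labels object."""
    kind = labels["type"]
    if kind == "found":
        if not labels["labels"]:
            return fallback  # no label found: apply the policy for unlabeled files
        # Labels come in no set order, so compare them as a set.
        ids = {label.get("label_id") for label in labels["labels"] if label["type"] == "mip"}
        return "deny" if ids & BLOCKED_LABEL_IDS else "allow"
    if kind == "not_applicable":
        return "allow"  # assumption: file kinds without label reads are allowed
    # unreadable, not_checked, or a new type: the labels are unknown.
    return fallback


print(label_action({"type": "found", "labels": []}))  # deny
print(label_action({"type": "unreadable", "reason": "encrypted"}))  # deny
```

A `deny` fallback also blocks files that were merely slow to read (`time_limit`) or uploaded through a route that doesn’t read labels (`not_supported`), so you may want to branch on `reason`.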

### File content

`content` is one of these:

| `type` | Fields |
| ----- | ----- |
| `base64` | `data`: the whole file as the upload route received it, in base64 (RFC 4648 section 4, padded). |
| `not_sent` | `reason`: `not_supported` if the upload route doesn’t send content, `not_enabled` if your organization hasn’t turned content on, or `null` if neither fits. |

`sensitivity_labels` doesn’t depend on whether `content` holds the file. With `not_sent`, decide from the rest of the frame, by your own policy. To decide from labels alone, see [Check Microsoft Purview sensitivity labels (MIP labels) without file content](https://platform.claude.com/docs/en/manage-claude/inference-hooks-configuration#check-labels-only).
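
To scan the file itself, decode `data` when it’s there and report its absence otherwise. The hypothetical `file_bytes` below is a minimal sketch; it treats an unrecognized `type` like `not_sent`, as [Forward compatibility](https://platform.claude.com/docs/en/manage-claude/inference-hooks-endpoint#forward-compatibility) says to.

```python
import base64
from typing import Optional


def file_bytes(content: dict) -> Optional[bytes]:
    """Hypothetical helper: return the file, or None when it wasn't sent."""
    if content["type"] != "base64":
        # not_sent, or a type this server doesn't recognize.
        return None
    # Standard alphabet with padding; validate=True rejects other characters.
    return base64.b64decode(content["data"], validate=True)


print(file_bytes({"type": "base64", "data": "aGVsbG8="}))  # b'hello'
print(file_bytes({"type": "not_sent", "reason": "not_enabled"}))  # None
```

Check the result with `is None` rather than truthiness, because an empty file decodes to `b""`.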

### Request size

A frame of any kind never exceeds 64 MiB, and requests aren’t compressed. Before an Owner turns on **Send file content**, either your server must accept request bodies up to that limit, or an Owner must lower **Largest file size (MB)** so that file frames stay under what your server accepts. Lowering that setting doesn’t make prompt frames smaller. Base64 makes a frame with content about a third larger than the file, so with the default size limit of 30 MiB it can reach about 40 MiB. A file frame without content is small.
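
Padded base64 turns every 3 bytes, rounded up, into 4 characters. This short sketch reproduces the 40 MiB figure and works backward from a server limit to a file size. Both function names are hypothetical, and the 64 KiB allowance for the rest of the frame is an assumed margin, not a documented value.

```python
MIB = 1024 * 1024


def base64_length(file_size: int) -> int:
    """Length of padded base64: 4 characters per 3 bytes, rounded up."""
    return 4 * ((file_size + 2) // 3)


def largest_file(body_limit: int, overhead: int = 64 * 1024) -> int:
    """Largest file that fits, assuming `overhead` bytes for the other fields."""
    return (body_limit - overhead) // 4 * 3


print(base64_length(30 * MIB) / MIB)  # 40.0
print(largest_file(10 * MIB) / MIB)  # 7.453125
```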

Many servers’ default limits are far lower, as [What the transcript contains](https://platform.claude.com/docs/en/manage-claude/inference-hooks-endpoint#what-the-transcript-contains) describes. A rejected file frame is a [webhook failure](https://platform.claude.com/docs/en/manage-claude/inference-hooks-endpoint#webhook-failures), so under **Allow the request** that file proceeds uninspected, and an HTTP `413` from your server is a failure like any other. Outside shadow mode, these failures count toward the [circuit breaker](https://platform.claude.com/docs/en/manage-claude/inference-hooks-endpoint#circuit-breaker), and a trip stops prompt checks too.

### Treat a file frame as untrusted

* The caller can choose `file_name` and can influence `media_type` and `size_bytes`. None of them need match the file. Anthropic can also clean or shorten `file_name`.
* The file in `data` is what the caller sent, unchecked. It can be malformed or built to harm a parser.
* `sensitivity_labels` reports what the file says. A label is only text in the file, so anyone who can edit the file can change or remove one.
* `actor`, `file_name`, and `content` can hold personal data. Keep them out of general-purpose logs.
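
Two habits cover much of this list: log an allowlist of fields, and never build a path from `file_name`. A minimal sketch follows; `log_record`, `scratch_path`, and the choice of logged fields are assumptions.

```python
import uuid
from pathlib import Path


def log_record(frame: dict) -> dict:
    """Hypothetical allowlist: leaves out actor, file_name, and the file's data."""
    file = frame["file"]
    return {
        "request_id": frame["request_id"],
        "labels_type": file["sensitivity_labels"]["type"],
        "content_type": file["content"]["type"],
    }


def scratch_path(directory: Path) -> Path:
    """Hypothetical helper: a random name, so file_name can't steer the path."""
    return directory / uuid.uuid4().hex


frame = {
    "request_id": "req_def456",
    "actor": {"email_address": "alice@example.com"},
    "file": {
        "file_name": "../../etc/passwd",  # caller-chosen, so possibly hostile
        "sensitivity_labels": {"type": "not_applicable"},
        "content": {"type": "not_sent", "reason": "not_enabled"},
    },
}
print(log_record(frame))
```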

### Frames and files

Don’t count frames as files. One file can reach your server more than once, in separate frames, each with its own `request_id` and its own verdict. For example, a document that a member attaches in a chat or a project can produce two frames, and nothing links them. A new upload of the same file is a new frame too. Base each verdict only on what the frame holds, so that the same file gets the same answer.

When an upload replaces a stored file, `file_name` is the stored file’s name, and the rest of `file` describes the new file. Nothing in the frame tells a replacement from a new upload.

Not every file reaches your server. Anthropic can refuse a file without sending a frame, such as a file over your size limit. It can also let a file proceed with no frame, such as a file that a file check doesn’t cover. If Anthropic has to send content and can’t read the file, it sends no frame, and your **Failure handling** setting decides whether the file proceeds.

## Return a verdict

Respond with HTTP 200 and a JSON verdict body for both outcomes; the `action` field tells them apart. To allow the request:

```json
{
  "action": "allow"
}
```

To deny it:

```json
{
  "action": "deny",
  "deny_reason": "This prompt appears to contain customer payment card data, which your organization's policy does not allow.",
  "reference_id": "scan_01HXPT4R9V"
}
```

| Field | Constraints | Semantics |
| ----- | ----- | ----- |
| `action` | `"allow"` or `"deny"`; required | `allow` lets inference or the file proceed; `deny` rejects inference or the file. |
| `deny_reason` | string or null; at most 500 characters, longer values truncated | Shown to the end user when `action` is `deny`, though on a file frame it might not reach them; ignored on `allow`. |
| `reference_id` | string or null; at most 50 characters from `[A-Za-z0-9._:/-]` | Your own identifier for this evaluation. It’s recorded on the denial’s `inference_hooks_request_denied` [compliance activity](https://platform.claude.com/docs/en/manage-claude/compliance-activity-feed) and never shown to the end user. Keep it opaque: no request content and no personal data. |

A deny is never discarded over a formatting problem: an oversize `deny_reason` is truncated, a malformed `reference_id` is silently dropped, and the `action` is still honored.
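A silently dropped `reference_id` is easy to miss, so it can help to check the constraints on your side. This is a minimal sketch: `deny` is a hypothetical helper.

```python
import logging
import re
from typing import Optional

MAX_DENY_REASON_CHARS = 500
REFERENCE_ID = re.compile(r"[A-Za-z0-9._:/-]{1,50}")


def deny(reason: str, reference_id: Optional[str] = None) -> dict:
    """Hypothetical helper: build a deny verdict within the field constraints."""
    verdict = {"action": "deny", "deny_reason": reason[:MAX_DENY_REASON_CHARS]}
    if reference_id is not None:
        if REFERENCE_ID.fullmatch(reference_id):
            verdict["reference_id"] = reference_id
        else:
            # Log instead of raising, so a bad identifier never costs the deny.
            logging.warning("omitting malformed reference_id from verdict")
    return verdict
```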

The reverse doesn’t hold. Anything other than HTTP 200 with a parseable verdict is a webhook failure, and your organization’s [failure handling](https://platform.claude.com/docs/en/manage-claude/inference-hooks-configuration) applies instead of a verdict. In particular:

* Don’t signal a deny with an error status. A non-200 response is a failure, not a deny.
* Any `action` value other than `allow` or `deny` is treated as a webhook failure.

Anthropic reads at most 64 KiB of the response body, and the body must be uncompressed. Redirects are not followed, and cookies are ignored. Unknown fields in the verdict body are ignored, so you can return a richer object alongside the fields documented here.
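These response rules can live in one place that every handler calls. The sketch uses a hypothetical `encode_verdict` helper that returns a status, headers, and body for your web framework to send; falling back to the documented fields on an oversize body is one possible choice, not part of the protocol.

```python
import json

MAX_RESPONSE_BYTES = 64 * 1024


def encode_verdict(verdict: dict) -> tuple[int, dict[str, str], bytes]:
    """Hypothetical helper: turn a verdict into an HTTP response."""
    if verdict.get("action") not in ("allow", "deny"):
        raise ValueError("action must be 'allow' or 'deny'")

    body = json.dumps(verdict).encode()
    if len(body) > MAX_RESPONSE_BYTES:
        # Assumed fallback: drop extra fields so the action still gets through.
        core = {"action": verdict["action"]}
        if verdict.get("deny_reason"):
            core["deny_reason"] = verdict["deny_reason"][:500]
        if verdict.get("reference_id") and len(verdict["reference_id"]) <= 50:
            core["reference_id"] = verdict["reference_id"]
        body = json.dumps(core).encode()

    headers = {"Content-Type": "application/json", "Content-Length": str(len(body))}
    return 200, headers, body  # 200 for allow and for deny
```

Check that no proxy or middleware in front of your server compresses the response afterward.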

A tool call frame takes the same verdict body, and every rule in this section applies to it unchanged. `allow` lets the tool calls run and the response continues; `deny` stops all of them and ends the response with the same error as a denied prompt, including your `deny_reason`. Text delivered before the first tool call is not taken back.

A file frame takes the same verdict body too. `allow` lets the file proceed. `deny` refuses that upload: Anthropic doesn’t store the file or pass that copy to Claude. A deny might not stop text that the app reads itself and sends with the message; see [What a file check doesn’t cover](https://platform.claude.com/docs/en/manage-claude/inference-hooks-file-checks#what-a-file-check-doesnt-cover). Unlike on other frames, `deny_reason` might not reach the member; see [How a file check works](https://platform.claude.com/docs/en/manage-claude/inference-hooks-file-checks#how-a-file-check-works).

## Verify the signature

Requests are signed according to the [Standard Webhooks](https://www.standardwebhooks.com/) specification, using three headers. Anthropic sends the header names in lowercase, and proxies are free to re-case them, so look them up case-insensitively.

| Header | Contents |
| ----- | ----- |
| `webhook-id` | Unique identifier for this delivery. Equals the body’s `request_id`. Use it as an idempotency key and as the first component of the signed payload. |
| `webhook-timestamp` | Unix time in seconds, as a decimal string, when the request was signed. Reject a timestamp more than 5 minutes from your server’s clock, in either direction. |
| `webhook-signature` | One or more space-separated `v1,<base64>` values, each an HMAC-SHA256 over `{webhook-id}.{webhook-timestamp}.{raw body bytes}`. Accept the request if any value matches yours, using a constant-time comparison. |
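To exercise your server locally, you can build these headers yourself. The following sketch signs a body with the scheme in the table; `sign_headers` is a hypothetical test helper, and the secret is a made-up value.

```python
import base64
import hashlib
import hmac
import time
from typing import Optional


def sign_headers(
    secret: str, message_id: str, body: bytes, timestamp: Optional[int] = None
) -> dict[str, str]:
    """Hypothetical test helper: produce the three signature headers."""
    signed_at = str(int(time.time()) if timestamp is None else timestamp)
    key = base64.b64decode(secret.removeprefix("whsec_"), validate=True)
    payload = f"{message_id}.{signed_at}.".encode() + body
    digest = hmac.new(key, payload, hashlib.sha256).digest()
    return {
        "webhook-id": message_id,
        "webhook-timestamp": signed_at,
        "webhook-signature": "v1," + base64.b64encode(digest).decode(),
    }


# Made-up secret and identifier, for local tests only.
test_secret = "whsec_" + base64.b64encode(b"local-test-key").decode()
test_headers = sign_headers(test_secret, "req_example", b'{"request_id":"req_example"}')
```

Pass an old `timestamp` or alter one byte of the body after signing to confirm that your server rejects the request.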

Two details cause most verification bugs:

* **Verify raw bytes.** Compute the HMAC over the body exactly as received, before any JSON parsing or re-encoding.
* **Decode the secret with a standard base64 decoder.** The signing secret is the value after the `whsec_` prefix, encoded with the standard base64 alphabet (`+` and `/`), as is the signature in the header. A URL-safe decoder derives the wrong key bytes whenever the secret contains `+` or `/`, which is most of the time.
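To see why the raw bytes matter, compare the HMAC of a body with the HMAC of the same JSON after a parse and re-encode. The key and body in this sketch are made up.

```python
import hashlib
import hmac
import json

key = b"made-up-key"
raw = b'{"request_id":"req_example","note":"caf\xc3\xa9"}'  # made-up body

# json.dumps adds spaces after separators and escapes non-ASCII characters.
reencoded = json.dumps(json.loads(raw)).encode()

raw_mac = hmac.new(key, raw, hashlib.sha256).digest()
reencoded_mac = hmac.new(key, reencoded, hashlib.sha256).digest()

print(json.loads(raw) == json.loads(reencoded))  # True: same JSON value
print(hmac.compare_digest(raw_mac, reencoded_mac))  # False: different bytes
```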

Once your organization has a signing secret, every request Anthropic sends is signed. That includes the connection test, because the setup flow generates the secret before the first test. [Enabling Inference hooks requires a secret](https://platform.claude.com/docs/en/manage-claude/inference-hooks-configuration), so reject any request that arrives unsigned. One exception: if your organization enabled Inference hooks before the secret was required, its requests stay unsigned until your administrator generates one. In that case, accept unsigned requests only until your administrator confirms the secret exists, then reject them.
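One way to handle that exception is an explicit switch that defaults to off. In this sketch, `is_authentic`, the `allow_unsigned` flag, and the `check_signature` callback are hypothetical; the callback stands in for your signature verification.

```python
from typing import Callable


def is_authentic(
    headers: dict[str, str],
    body: bytes,
    check_signature: Callable[[dict[str, str], bytes], bool],  # hypothetical
    allow_unsigned: bool = False,  # hypothetical, temporary migration switch
) -> bool:
    """Hypothetical gate: decide whether to process a request."""
    names = {name.lower() for name in headers}
    if "webhook-signature" not in names:
        return allow_unsigned
    # A request that carries a signature must pass, whatever the switch says.
    return check_signature(headers, body)
```

While the switch is on, anyone who can reach your server can send it frames, so remove the switch as soon as the secret exists.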

[Rotating the secret](https://platform.claude.com/docs/en/manage-claude/inference-hooks-configuration#rotate-your-signing-secret) is an immediate cutover, but requests signed with the previous secret can still arrive for about a minute afterward, plus anything already in flight. Have your AI security server accept signatures from both secrets during the switchover so those stragglers aren’t rejected.
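A minimal sketch of that overlap tries each secret that is still valid and retires the previous one automatically. The helper names and the `verify` callback are hypothetical, and the 5-minute grace period is an assumed margin, not a protocol value.

```python
from typing import Callable, Optional

GRACE_SECONDS = 300  # assumed margin; tune it for your deployment


def active_secrets(
    current: str, previous: Optional[str], rotated_at: float, now: float
) -> list[str]:
    """Hypothetical helper: list the secrets to accept at time `now`."""
    if previous is not None and now - rotated_at <= GRACE_SECONDS:
        return [current, previous]
    return [current]


def verify_any(
    secrets: list[str],
    headers: dict[str, str],
    body: bytes,
    verify: Callable[[str, dict[str, str], bytes], bool],  # single-secret check
) -> bool:
    """Hypothetical helper: accept the request if any secret verifies it."""
    return any(verify(secret, headers, body) for secret in secrets)
```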

The following samples are server-side verification functions. An AI security server is a long-running HTTPS service, so call the function from your request handler on every request. Where a language’s standard library has HMAC, the sample uses no other library. The [Standard Webhooks](https://www.standardwebhooks.com/) project also publishes verification libraries for most languages.

<CodeGroup exclude="shell">
  ```python Python
  import base64
  import hashlib
  import hmac
  import time

  TOLERANCE_SECONDS = 300


  def verify(secret: str, headers: dict[str, str], body: bytes) -> bool:
      """Return True if the body was signed by Anthropic for this organization.

      Anthropic sends header names in lowercase, but proxies are free to
      re-case them, so normalize the lookup to lowercase.
      """
      lowercased = {name.lower(): value for name, value in headers.items()}
      try:
          message_id = lowercased["webhook-id"]
          timestamp = lowercased["webhook-timestamp"]
          signatures = lowercased["webhook-signature"]
      except KeyError:
          return False  # unsigned request: not from Anthropic

      try:
          signed_at = int(timestamp)
      except ValueError:
          return False
      if abs(time.time() - signed_at) > TOLERANCE_SECONDS:
          return False  # replayed, or the clocks disagree

      try:
          key = base64.b64decode(secret.removeprefix("whsec_"), validate=True)
      except ValueError:
          return False  # misconfigured secret: reject rather than crash
      if not key:
          return False  # empty key: anyone could forge a signature

      payload = f"{message_id}.{timestamp}.".encode() + body
      expected = b"v1," + base64.b64encode(
          hmac.new(key, payload, hashlib.sha256).digest()
      )

      # Compare bytes: compare_digest on str raises on non-ASCII input.
      return any(
          hmac.compare_digest(expected, candidate.encode())
          for candidate in signatures.split()
      )
  ```

  ```typescript TypeScript
  import { createHmac, timingSafeEqual } from "node:crypto";
  import type { IncomingHttpHeaders } from "node:http";

  const TOLERANCE_SECONDS = 300;

  /**
   * Returns true if the body was signed by Anthropic for this organization.
   *
   * Node lowercases incoming header names, matching how Anthropic sends
   * them, so look them up in lowercase.
   */
  export function verify(secret: string, headers: IncomingHttpHeaders, body: Buffer): boolean {
    const messageId = headers["webhook-id"];
    const timestamp = headers["webhook-timestamp"];
    const signatures = headers["webhook-signature"];
    if (
      typeof messageId !== "string" ||
      typeof timestamp !== "string" ||
      typeof signatures !== "string"
    ) {
      return false; // unsigned request: not from Anthropic
    }

    const signedAt = Number(timestamp);
    if (
      !Number.isFinite(signedAt) ||
      Math.abs(Date.now() / 1000 - signedAt) > TOLERANCE_SECONDS
    ) {
      return false; // replayed, or the clocks disagree
    }

    const key = Buffer.from(secret.replace(/^whsec_/, ""), "base64");
    if (key.length === 0) {
      return false; // empty key: anyone could forge a signature
    }

    const payload = Buffer.concat([Buffer.from(`${messageId}.${timestamp}.`), body]);
    const expected = Buffer.from(
      "v1," + createHmac("sha256", key).update(payload).digest("base64")
    );

    return signatures.split(" ").some((candidate) => {
      const candidateBytes = Buffer.from(candidate);
      return (
        candidateBytes.length === expected.length && timingSafeEqual(candidateBytes, expected)
      );
    });
  }
  ```

  ```csharp C#
  using System;
  using System.Collections.Generic;
  using System.Linq;
  using System.Security.Cryptography;
  using System.Text;

  static class InferenceHooks
  {
      private const int ToleranceSeconds = 300;

      /// <summary>
      /// Returns true if the body was signed by Anthropic for this organization.
      /// Anthropic sends header names in lowercase, but proxies are free to
      /// re-case them, so match them case-insensitively.
      /// </summary>
      public static bool Verify(string secret, IReadOnlyDictionary<string, string> headers, byte[] body)
      {
          // TryAdd keeps the first value if a proxy delivered case-duplicate
          // names; the copying constructor would throw on them instead.
          var lookup = new Dictionary<string, string>(StringComparer.OrdinalIgnoreCase);
          foreach (var (name, value) in headers)
          {
              lookup.TryAdd(name, value);
          }

          if (!lookup.TryGetValue("webhook-id", out var messageId) ||
              !lookup.TryGetValue("webhook-timestamp", out var timestamp) ||
              !lookup.TryGetValue("webhook-signature", out var signatures))
          {
              return false; // unsigned request: not from Anthropic
          }

          if (!long.TryParse(timestamp, out var signedAt) ||
              Math.Abs(DateTimeOffset.UtcNow.ToUnixTimeSeconds() - signedAt) > ToleranceSeconds)
          {
              return false; // replayed, or the clocks disagree
          }

          // Standard base64 alphabet: a URL-safe decoder derives the wrong key bytes.
          var encodedKey = secret.StartsWith("whsec_") ? secret["whsec_".Length..] : secret;
          byte[] key;
          try
          {
              key = Convert.FromBase64String(encodedKey);
          }
          catch (FormatException)
          {
              return false; // misconfigured secret: reject rather than crash
          }
          if (key.Length == 0)
          {
              return false; // empty key: anyone could forge a signature
          }

          byte[] payload = [.. Encoding.UTF8.GetBytes($"{messageId}.{timestamp}."), .. body];
          var expected = Encoding.UTF8.GetBytes(
              "v1," + Convert.ToBase64String(HMACSHA256.HashData(key, payload)));

          // FixedTimeEquals is constant-time and returns false on a length mismatch.
          return signatures.Split(' ', StringSplitOptions.RemoveEmptyEntries).Any(candidate =>
              CryptographicOperations.FixedTimeEquals(Encoding.UTF8.GetBytes(candidate), expected));
      }
  }
  ```

  ```go Go
  package hooks

  import (
  	"crypto/hmac"
  	"crypto/sha256"
  	"encoding/base64"
  	"net/http"
  	"strconv"
  	"strings"
  	"time"
  )

  const toleranceSeconds = 300

  // verify reports whether body was signed by Anthropic for this organization.
  // net/http canonicalizes header names on lookup, so re-cased names still match.
  func verify(secret string, header http.Header, body []byte) bool {
  	messageID := header.Get("webhook-id")
  	timestamp := header.Get("webhook-timestamp")
  	signatures := header.Get("webhook-signature")
  	if messageID == "" || timestamp == "" || signatures == "" {
  		return false // unsigned request: not from Anthropic
  	}

  	signedAt, err := strconv.ParseInt(timestamp, 10, 64)
  	if err != nil {
  		return false
  	}
  	age := time.Now().Unix() - signedAt
  	if age > toleranceSeconds || age < -toleranceSeconds {
  		return false // replayed, or the clocks disagree
  	}

  	// Standard base64 alphabet: a URL-safe decoder derives the wrong key bytes.
  	key, err := base64.StdEncoding.DecodeString(strings.TrimPrefix(secret, "whsec_"))
  	if err != nil {
  		return false
  	}
  	if len(key) == 0 {
  		return false // empty key: anyone could forge a signature
  	}

  	mac := hmac.New(sha256.New, key)
  	mac.Write([]byte(messageID + "." + timestamp + "."))
  	mac.Write(body)
  	expected := "v1," + base64.StdEncoding.EncodeToString(mac.Sum(nil))

  	for _, candidate := range strings.Fields(signatures) {
  		if hmac.Equal([]byte(candidate), []byte(expected)) { // constant-time
  			return true
  		}
  	}
  	return false
  }
  ```

  ```java Java
  import java.nio.charset.StandardCharsets;
  import java.security.GeneralSecurityException;
  import java.security.MessageDigest;
  import java.time.Instant;
  import java.util.Base64;
  import java.util.HashMap;
  import java.util.Locale;
  import java.util.Map;
  import javax.crypto.Mac;
  import javax.crypto.spec.SecretKeySpec;

  public final class InferenceHookVerifier {
      private static final long TOLERANCE_SECONDS = 300;

      /**
       * Returns true if the body was signed by Anthropic for this organization.
       *
       * <p>Anthropic sends header names in lowercase, but proxies are free to
       * re-case them, so normalize the lookup to lowercase.
       */
      public static boolean verify(String secret, Map<String, String> headers, byte[] body) {
          Map<String, String> lowercased = new HashMap<>();
          headers.forEach((name, value) -> lowercased.put(name.toLowerCase(Locale.ROOT), value));

          String messageId = lowercased.get("webhook-id");
          String timestamp = lowercased.get("webhook-timestamp");
          String signatures = lowercased.get("webhook-signature");
          if (messageId == null || timestamp == null || signatures == null) {
              return false; // unsigned request: not from Anthropic
          }

          long signedAt;
          try {
              signedAt = Long.parseLong(timestamp);
          } catch (NumberFormatException _) {
              return false;
          }
          if (Math.abs(Instant.now().getEpochSecond() - signedAt) > TOLERANCE_SECONDS) {
              return false; // replayed, or the clocks disagree
          }

          // Standard base64 alphabet: a URL-safe decoder derives the wrong key bytes.
          byte[] key;
          try {
              key = Base64.getDecoder().decode(
                  secret.startsWith("whsec_") ? secret.substring("whsec_".length()) : secret);
          } catch (IllegalArgumentException _) {
              return false; // misconfigured secret: reject rather than crash
          }
          if (key.length == 0) {
              return false; // empty key: SecretKeySpec would throw on it
          }

          byte[] expected;
          try {
              Mac mac = Mac.getInstance("HmacSHA256");
              mac.init(new SecretKeySpec(key, "HmacSHA256"));
              mac.update((messageId + "." + timestamp + ".").getBytes(StandardCharsets.UTF_8));
              expected = ("v1," + Base64.getEncoder().encodeToString(mac.doFinal(body)))
                  .getBytes(StandardCharsets.UTF_8);
          } catch (GeneralSecurityException impossible) {
              // Every JVM ships HmacSHA256, so this never fires at runtime.
              throw new IllegalStateException(impossible);
          }

          for (String candidate : signatures.split(" ")) {
              if (MessageDigest.isEqual(candidate.getBytes(StandardCharsets.UTF_8), expected)) {
                  return true; // MessageDigest.isEqual is constant-time
              }
          }
          return false;
      }
  }
  ```

  ```php PHP
  <?php

  const TOLERANCE_SECONDS = 300;

  /**
   * Returns true if the body was signed by Anthropic for this organization.
   *
   * Anthropic sends header names in lowercase, but proxies are free to
   * re-case them, so normalize the lookup to lowercase.
   */
  function verify(string $secret, array $headers, string $body): bool
  {
      $lowercased = array_change_key_case($headers, CASE_LOWER);
      $messageId = $lowercased['webhook-id'] ?? null;
      $timestamp = $lowercased['webhook-timestamp'] ?? null;
      $signatures = $lowercased['webhook-signature'] ?? null;
      if ($messageId === null || $timestamp === null || $signatures === null) {
          return false; // unsigned request: not from Anthropic
      }

      $signedAt = filter_var($timestamp, FILTER_VALIDATE_INT);
      if ($signedAt === false || abs(time() - $signedAt) > TOLERANCE_SECONDS) {
          return false; // replayed, or the clocks disagree
      }

      // Standard base64 alphabet: a URL-safe decoder derives the wrong key bytes.
      $encodedKey = str_starts_with($secret, 'whsec_') ? substr($secret, strlen('whsec_')) : $secret;
      $key = base64_decode($encodedKey, strict: true);
      if ($key === false) {
          return false;
      }
      if ($key === '') {
          return false; // empty key: anyone could forge a signature
      }

      $payload = "{$messageId}.{$timestamp}." . $body;
      $expected = 'v1,' . base64_encode(hash_hmac('sha256', $payload, $key, binary: true));

      foreach (explode(' ', $signatures) as $candidate) {
          if (hash_equals($expected, $candidate)) { // constant-time
              return true;
          }
      }
      return false;
  }
  ```

  ```ruby Ruby
  # base64 is a bundled gem in Ruby 3.4: Bundler-managed apps add gem "base64".
  require "base64"
  require "openssl"

  TOLERANCE_SECONDS = 300

  # Returns true if the body was signed by Anthropic for this organization.
  #
  # Anthropic sends header names in lowercase, but proxies are free to
  # re-case them, so normalize the lookup to lowercase.
  def verify(secret, headers, body)
    lowercased = headers.transform_keys(&:downcase)
    message_id = lowercased["webhook-id"]
    timestamp = lowercased["webhook-timestamp"]
    signatures = lowercased["webhook-signature"]
    if message_id.nil? || timestamp.nil? || signatures.nil?
      return false # unsigned request: not from Anthropic
    end

    signed_at = Integer(timestamp, exception: false)
    if signed_at.nil? || (Time.now.to_i - signed_at).abs > TOLERANCE_SECONDS
      return false # replayed, or the clocks disagree
    end

    # Standard base64 alphabet: a URL-safe decoder derives the wrong key bytes.
    begin
      key = Base64.strict_decode64(secret.delete_prefix("whsec_"))
    rescue ArgumentError
      return false # misconfigured secret: reject rather than crash
    end
    return false if key.empty? # empty key: anyone could forge a signature

    # Feed the body separately so its encoding never has to match the prefix's.
    hmac = OpenSSL::HMAC.new(key, "SHA256")
    hmac.update("#{message_id}.#{timestamp}.")
    hmac.update(body)
    expected = "v1," + Base64.strict_encode64(hmac.digest)

    signatures.split(" ").any? do |candidate|
      # fixed_length_secure_compare raises on a length mismatch, so screen lengths first.
      candidate.bytesize == expected.bytesize &&
        OpenSSL.fixed_length_secure_compare(candidate, expected)
    end
  end
  ```

  ```rust Rust
  use std::time::{SystemTime, UNIX_EPOCH};

  use base64::prelude::*;
  use hmac::{Hmac, KeyInit, Mac};
  use http::HeaderMap;
  use sha2::Sha256;

  const TOLERANCE_SECONDS: u64 = 300;

  /// Returns true if the body was signed by Anthropic for this organization.
  fn verify(secret: &str, headers: &HeaderMap, body: &[u8]) -> bool {
      // HeaderMap looks names up case-insensitively.
      let header = |name| headers.get(name)?.to_str().ok();
      let (Some(message_id), Some(timestamp), Some(signatures)) = (
          header("webhook-id"),
          header("webhook-timestamp"),
          header("webhook-signature"),
      ) else {
          return false; // unsigned request: not from Anthropic
      };

      let now = SystemTime::now().duration_since(UNIX_EPOCH);
      let (Ok(now), Ok(signed_at)) = (now, timestamp.parse()) else {
          return false;
      };
      if now.as_secs().abs_diff(signed_at) > TOLERANCE_SECONDS {
          return false; // replayed, or the clocks disagree
      }

      let key = match BASE64_STANDARD.decode(secret.trim_prefix("whsec_")) {
          Ok(key) if !key.is_empty() => key,
          _ => return false, // misconfigured secret: reject rather than crash
      };

      let mac = Hmac::<Sha256>::new_from_slice(&key)
          .expect("HMAC takes a key of any length")
          .chain_update(format!("{message_id}.{timestamp}."))
          .chain_update(body);

      // verify_slice() compares in constant time.
      signatures
          .split_whitespace()
          .filter_map(|candidate| BASE64_STANDARD.decode(candidate.strip_prefix("v1,")?).ok())
          .any(|signature| mac.clone().verify_slice(&signature).is_ok())
  }
  ```
</CodeGroup>

## Operational semantics

### Timeout and retry

Your administrator sets a verdict timeout between 1 and 10,000ms (5,000ms by default). The budget covers the entire exchange: connection, TLS handshake, request, and response. The same timeout applies to tool call frames. File frames have a timeout of their own, **File verdict timeout (ms)**: also 1 to 10,000ms, with a default of 10,000ms. It covers sending the frame too, so a large frame on a slow link can time out.

Anthropic retries exactly once, after a 100ms delay, and only when the connection attempt fails. The retry shares the same timeout budget and carries the same `webhook-id` and the same signature. Once your AI security server has responded, the exchange is never retried.
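Because the budget includes network time, one option is to give your scanner a shorter deadline of its own and answer with a fallback verdict when it runs late. In this sketch, `verdict_within`, the `scan` callback, the pool size, and the fallback policy are all assumptions.

```python
from concurrent.futures import ThreadPoolExecutor
from concurrent.futures import TimeoutError as FutureTimeout
from typing import Callable

_pool = ThreadPoolExecutor(max_workers=8)  # assumed size


def verdict_within(
    scan: Callable[[dict], dict],  # hypothetical scanner
    frame: dict,
    budget_seconds: float,  # keep this below the configured verdict timeout
    fallback: dict,  # assumed policy: the verdict to send when the scan is late
) -> dict:
    """Hypothetical helper: return the scan result, or the fallback if it is late."""
    future = _pool.submit(scan, frame)
    try:
        return future.result(timeout=budget_seconds)
    except FutureTimeout:
        future.cancel()  # stops a queued scan; a running scan finishes anyway
        return fallback
```

A fallback is a valid verdict, so it decides the request in place of your organization’s failure handling. Agree on that behavior with your administrator first.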

### Webhook failures

Timeouts, non-200 statuses (redirects included), unparseable or oversized response bodies, and unreachable endpoints are all webhook failures. A webhook failure never becomes a deny; instead, your organization’s [failure handling](https://platform.claude.com/docs/en/manage-claude/inference-hooks-configuration) setting determines whether the affected request or file is blocked or proceeds without inspection.

### Circuit breaker

Sustained webhook failures attributable to your AI security server trip a circuit breaker that stops enforcement: Anthropic stops contacting your server, and failure handling applies to every request.

Starting 3 minutes after the trip, Anthropic checks whether your server has recovered. At most about once per minute, it sends your server the same synthetic test prompt that **Test connection** sends (`source.application` is `config-test`). The prompt is signed like any other request and carries no user content. Respond to it normally. A valid verdict, allow or deny, resets the breaker and enforcement resumes; a webhook failure leaves the breaker tripped, and the checks continue. Answer that prompt even if your server handles only files. An Owner can turn **Enforce verdicts** back on at any time. Configuration changes by an Owner stop the automatic checks; see [Circuit breaker in Configure Inference hooks](https://platform.claude.com/docs/en/manage-claude/inference-hooks-configuration#circuit-breaker).

Prompt, tool call, and file frames share one circuit breaker, and failures on any of them count toward it. Failed file frames can therefore stop all checks, including the checks on prompts and tool calls. The test prompt from **Test connection** doesn’t count toward the breaker.

Each trip is recorded as an `inference_hooks_circuit_breaker_tripped` activity in the [Activity Feed](https://platform.claude.com/docs/en/manage-claude/compliance-activity-feed), one activity for each trip. While the breaker is tripped, no per-request Inference hooks activities are recorded, so the trip activity is the feed’s only record of the tripped window.

### Latency

Enforcement adds your AI security server’s round trip to the latency of every governed request in your organization. With **Validate tool calls** on, a response that produces a tool call frame also waits for its verdict. With file checks on, each checked upload waits for its verdict too. Both waits apply in shadow mode as well. Keep the verdict fast, and load-test your server before rolling it out to a large organization.

### Source IP addresses

Requests to your AI security server originate from `160.79.104.0/21` or `153.61.216.0/21`, part of Anthropic’s published [outbound IP ranges](https://platform.claude.com/docs/en/api/ip-addresses#outbound-ip-addresses). Allowlist those blocks, not the inbound ranges on the same page, which don’t cover all of them. Allowlisting narrows your server’s exposure, but it is not a substitute for signature verification: the blocks carry Anthropic egress traffic beyond Inference hooks.
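A firewall or load balancer is the usual place for this allowlist, but you can sketch the same check in the application. `is_allowed_source` is a hypothetical helper, and it assumes you pass the real peer address: behind a proxy, that means the client address your own proxy reports.

```python
import ipaddress

ALLOWED_NETWORKS = [
    ipaddress.ip_network("160.79.104.0/21"),
    ipaddress.ip_network("153.61.216.0/21"),
]


def is_allowed_source(peer: str) -> bool:
    """Hypothetical helper: check a peer address against the allowlist."""
    try:
        address = ipaddress.ip_address(peer)
    except ValueError:
        return False  # not an IP address
    # Dual-stack sockets can report IPv4 peers as ::ffff:a.b.c.d.
    if isinstance(address, ipaddress.IPv6Address) and address.ipv4_mapped:
        address = address.ipv4_mapped
    return any(address in network for network in ALLOWED_NETWORKS)
```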

## Forward compatibility

The protocol grows without breaking correctly written servers. Your server must ignore:

* Unknown fields anywhere in a frame. A tool’s arguments in `input` aren’t protocol fields, so don’t skip them when you scan.
* Unknown keys in `metadata`.
* New `source.application` values.
* New `source.client` values. Treat them as `null`.
* New `actor.type` values. `actor` is a union discriminated on `type`, and `"user"` is the only kind sent today; a future kind guarantees only that `type` is present.
* Content blocks with an unrecognized `type`.
* A `sensitivity_labels` or `content` object with an unrecognized `type`. Treat the first as `not_checked` and the second as `not_sent`.
* A label with an unrecognized `type`. Only `type` is sure to be there.
* A `reason` value that you don’t recognize. Treat it as `null`.
* Messages with a `role` other than `user` or `assistant`, which a later revision may add.

Never reject a request because of an unrecognized block type or field; read the fields you know and skip the rest.
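A tolerant reader for messages might look like the following sketch. `scannable_text` is hypothetical, and the block shapes follow [Content blocks](https://platform.claude.com/docs/en/manage-claude/inference-hooks-endpoint#content-blocks).

```python
import json


def scannable_text(messages: list[dict]) -> list[str]:
    """Hypothetical helper: collect text to scan and skip unknown shapes."""
    pieces = []
    for message in messages:
        if message.get("role") not in ("user", "assistant"):
            continue  # a role from a later revision
        content = message.get("content") or []
        for block in content:
            kind = block.get("type")
            if kind == "text":
                pieces.append(block.get("text", ""))
            elif kind == "attachment":
                pieces.append(block.get("text") or "")  # text can be null
            elif kind == "tool_result":
                pieces.append(block.get("content", ""))
            elif kind == "tool_use":
                # Tool arguments are data, so scan every key and value.
                pieces.append(json.dumps(block.get("input"), ensure_ascii=False))
            # Any other block type is skipped, never rejected.
    return pieces
```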

A frame of a new event type is an addition your server can’t handle by skipping a field: the request still needs a verdict. When the top-level `type` is a value you don’t recognize, return an allow verdict rather than an error status; an error response is a [webhook failure](https://platform.claude.com/docs/en/manage-claude/inference-hooks-endpoint#webhook-failures), and sustained failures trip the [circuit breaker](https://platform.claude.com/docs/en/manage-claude/inference-hooks-endpoint#circuit-breaker).

A server that allows unknown frames allows every file until you add rules for the file frame, so update it before an Owner turns on **Check files**.
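One way to implement the allow-unknown rule is a handler table keyed on the top-level `type`, with a log line so new frame types don’t pass unnoticed. `dispatch` and the `handlers` table are hypothetical; you supply the frame type strings your server supports.

```python
import logging
from typing import Callable

Handler = Callable[[dict], dict]


def dispatch(frame: dict, handlers: dict[str, Handler]) -> dict:
    """Hypothetical router: always return a verdict, even for new frame types."""
    frame_type = frame.get("type")
    handler = handlers.get(frame_type)
    if handler is None:
        # An error status would be a webhook failure, so allow and log instead.
        logging.warning("no handler for frame type %r; allowing", frame_type)
        return {"action": "allow"}
    return handler(frame)
```

Alert on that warning: it tells you that frames are proceeding without rules.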

## Design your integration

A production AI security server makes a few design choices beyond the wire protocol.

**Deduplicate on `webhook-id`.** The `webhook-id` header is unique for each delivery and equals the body’s `request_id`, and a connection-failure retry reuses it, so it works as an idempotency key. If you record verdicts, key the records on it.
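A primary key on `webhook-id` is one way to make recording idempotent. This sketch uses SQLite for brevity; `VerdictStore`, its table, and the `evaluate` callback are hypothetical.

```python
import json
import sqlite3
from typing import Callable

SELECT = "SELECT verdict FROM verdicts WHERE webhook_id = ?"


class VerdictStore:
    """Hypothetical store with one row for each webhook-id. Use one per thread."""

    def __init__(self, path: str = ":memory:") -> None:
        self._db = sqlite3.connect(path)
        self._db.execute(
            "CREATE TABLE IF NOT EXISTS verdicts "
            "(webhook_id TEXT PRIMARY KEY, verdict TEXT NOT NULL)"
        )

    def get_or_record(self, webhook_id: str, evaluate: Callable[[], dict]) -> dict:
        row = self._db.execute(SELECT, (webhook_id,)).fetchone()
        if row is None:
            verdict = json.dumps(evaluate())
            with self._db:  # commits the insert
                # If another writer got there first, its row is kept.
                self._db.execute(
                    "INSERT OR IGNORE INTO verdicts VALUES (?, ?)",
                    (webhook_id, verdict),
                )
            row = self._db.execute(SELECT, (webhook_id,)).fetchone()
        return json.loads(row[0])
```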

**Record verdicts and join denials.** Store each verdict you return along with its `reference_id`. Every denial is recorded as an `inference_hooks_request_denied` compliance activity carrying the `reference_id` your server returned, so you can join denials in the [Activity Feed](https://platform.claude.com/docs/en/manage-claude/compliance-activity-feed) to the matching records in your own system.
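The join itself can be a lookup on `reference_id`. In this sketch, `join_denials` is hypothetical, and it assumes each activity has been flattened to a dictionary with top-level `type` and `reference_id` keys; check the Activity Feed schema for the real shape.

```python
from typing import Optional


def join_denials(
    activities: list[dict], records: list[dict]
) -> list[tuple[dict, Optional[dict]]]:
    """Hypothetical helper: pair each denial activity with your own record."""
    by_reference = {r["reference_id"]: r for r in records if r.get("reference_id")}
    return [
        # None marks a denial with no match, such as a dropped reference_id.
        (activity, by_reference.get(activity.get("reference_id")))
        for activity in activities
        # Assumed shape: the activity name is under a top-level "type" key.
        if activity.get("type") == "inference_hooks_request_denied"
    ]
```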

**Archive with an always-allow server.** To capture transcripts in real time without policing them, return `{"action": "allow"}` unconditionally and persist the frame after responding. This is a push-based alternative to polling the [Compliance API](https://platform.claude.com/docs/en/manage-claude/compliance-api), and answering before you persist keeps your round trip out of the user’s critical path.
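A background queue is one way to keep the verdict from waiting on storage. `Archiver`, the `persist` callback, and the queue size are hypothetical, and the sketch assumes the signature has already been verified.

```python
import logging
import queue
import threading
from typing import Callable


class Archiver:
    """Hypothetical archiver: allow right away, write on a background thread."""

    def __init__(self, persist: Callable[[bytes], None]) -> None:
        self._persist = persist  # hypothetical storage write
        self._queue: queue.Queue = queue.Queue(maxsize=1000)  # assumed size
        threading.Thread(target=self._run, daemon=True).start()

    def handle(self, body: bytes) -> dict:
        try:
            self._queue.put_nowait(body)  # never block the verdict
        except queue.Full:
            logging.error("archive queue full; frame dropped")
        return {"action": "allow"}

    def drain(self) -> None:
        self._queue.join()  # call at shutdown to finish pending writes

    def _run(self) -> None:
        while True:
            body = self._queue.get()
            try:
                self._persist(body)
            except Exception:
                logging.error("archive write failed")  # keep the worker alive
            finally:
                self._queue.task_done()
```

An in-memory queue loses frames on a crash, and Anthropic doesn’t resend a request you have answered. Use a durable queue if the archive must be complete.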

**Write `deny_reason` for the end user.** The text you return is what the user sees when their request is blocked, truncated at 500 characters. Tell them what to change, such as which kind of content to remove, rather than emitting a scanner code that only your team can interpret.
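For example, you might translate scanner codes into instructions and keep the code in your own records. The codes, messages, and `deny_for` helper in this sketch are all hypothetical.

```python
# Hypothetical scanner codes mapped to text that tells the user what to change.
USER_MESSAGES = {
    "PAYMENT_CARD": "Remove payment card numbers, then try again.",
    "CREDENTIAL": "Remove passwords and API keys, then try again.",
}
DEFAULT_MESSAGE = (
    "Your organization's policy blocked this request. "
    "Contact your administrator for help."
)


def deny_for(scanner_code: str, reference_id: str) -> dict:
    """Hypothetical helper: the user sees an instruction, never the raw code."""
    return {
        "action": "deny",
        "deny_reason": USER_MESSAGES.get(scanner_code, DEFAULT_MESSAGE),
        "reference_id": reference_id,  # links back to your record of the code
    }
```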

## Next steps

<CardGroup cols={2}>
  <Card title="Configure Inference hooks" href="https://platform.claude.com/docs/en/manage-claude/inference-hooks-configuration">
    Enable Inference hooks, connect and test your endpoint, and control enforcement, failure handling, and rollout.
  </Card>

  <Card title="Inference hooks overview" href="https://platform.claude.com/docs/en/manage-claude/inference-hooks">
    What Inference hooks are, how the verdict round trip works, and when to use them.
  </Card>
</CardGroup>