---
title: File checks (beta)
url: https://platform.claude.com/docs/en/manage-claude/inference-hooks-file-checks
description: Check files that members upload on claude.ai with your AI security server before they're stored.
---

A file check sends the details of a file that a member uploads on claude.ai to your AI security server. Your server can allow or deny the upload before the file is stored or reaches Claude. The request, called a file frame, holds the following:

* The file’s metadata and sensitivity labels, and its content only if **Send file content** is on
* The member’s ID, email address, and [group names](https://platform.claude.com/docs/en/manage-claude/inference-hooks-endpoint#user-groups), each when available
* The app that the member used, and the conversation ID if the app sends one
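
Several of these items are conditional, so your server needs to handle their absence. The following is a minimal sketch of one way to model that. The class and function names are this example’s own, and the field names come from the [file frame](https://platform.claude.com/docs/en/manage-claude/inference-hooks-endpoint#the-file-frame).

```python
from dataclasses import dataclass
from typing import Any, Optional


@dataclass
class Actor:
    id: Optional[str] = None  # When available
    email_address: Optional[str] = None  # When available
    groups: Optional[list[dict[str, Any]]] = None  # When available


@dataclass
class FileFrame:
    """Models some of the file frame's fields."""

    actor: Actor
    source: dict[str, Any]  # application and client
    file: dict[str, Any]  # sensitivity_labels and content are always present
    session_id: Optional[str] = None  # Only if the app sends one


def in_group(frame: FileFrame, group: str) -> bool:
    # Missing group names never count as membership.
    groups = frame.actor.groups
    return groups is not None and any(g.get("name") == group for g in groups)


frame = FileFrame(
    actor=Actor(),
    source={"application": "claude-ai", "client": "web"},
    file={
        "file_name": "report.pdf",
        "media_type": "application/pdf",
        "size_bytes": 48213,
        "sensitivity_labels": {"type": "found", "labels": []},
        "content": {"type": "not_sent", "reason": "not_enabled"},
    },
)
print(in_group(frame, "Finance"))  # False
```

Treating missing group names as no membership keeps a group-based exception from applying to a member whose groups your server didn’t receive.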

File checks are in beta for Claude Enterprise organizations, and some organizations, such as those on a HIPAA-ready Enterprise plan, can’t use them; see [Choose what to check](https://platform.claude.com/docs/en/manage-claude/inference-hooks-configuration#choose-what-to-check).

Security teams can check a file’s Microsoft Purview sensitivity labels (MIP labels) without inspecting its content. See [Check Microsoft Purview sensitivity labels (MIP labels) without file content](https://platform.claude.com/docs/en/manage-claude/inference-hooks-configuration#check-labels-only).
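
A label-only policy might look like the following sketch. It assumes that your server has already extracted each label’s `label_id` as a string. The function returns the verdict body, with its `action` and `deny_reason` fields; the label GUIDs are placeholders, and the `deny_unlabeled` option is this sketch’s own.

```python
# Placeholder GUID: replace with the GUIDs of your organization's labels.
BLOCKED_LABELS = {"00000000-0000-0000-0000-000000000001"}


def label_verdict(labels: list[str], deny_unlabeled: bool = False) -> dict[str, str]:
    """Decide from label IDs alone and return the verdict body."""
    blocked = sorted(BLOCKED_LABELS.intersection(labels))
    if blocked:
        reason = "Files with this sensitivity label can't be uploaded."
        return {"action": "deny", "deny_reason": reason}
    if not labels and deny_unlabeled:
        # Optional stricter policy for files that carry no label at all.
        return {"action": "deny", "deny_reason": "Add a sensitivity label first."}
    return {"action": "allow"}


print(label_verdict(["00000000-0000-0000-0000-000000000002"]))  # {'action': 'allow'}
```

A policy based only on labels has nothing to match when a file has no label, so decide explicitly whether to allow or deny those files.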

## How a file check works

A covered upload goes through these steps when **Check files** and **Enforce verdicts** are on, shadow mode is off, and the upload falls inside the rollout percentage:

1. A member attaches a file on claude.ai.
2. If the file is over your organization’s [size limit](https://platform.claude.com/docs/en/manage-claude/inference-hooks-configuration#choose-what-to-check), Anthropic refuses it by default. No file frame is sent.
3. Anthropic reads the file’s [sensitivity labels](https://platform.claude.com/docs/en/manage-claude/inference-hooks-configuration#check-labels-only).
4. Anthropic sends a [file frame](https://platform.claude.com/docs/en/manage-claude/inference-hooks-endpoint#the-file-frame) to your AI security server. The frame holds the whole file only if **Send file content** is on. The upload waits.
5. Your server returns a verdict within the **File verdict timeout (ms)** that you set.
6. On `allow`, the upload proceeds as usual. On `deny`, the upload is refused: Anthropic doesn’t store the file or pass that upload to Claude.

```mermaid
---
config:
  flowchart:
    nodeSpacing: 20
    rankSpacing: 22
    wrappingWidth: 100
    padding: 10
---
flowchart LR
  accTitle: How a file check works
  accDescr: A member attaches a file. A file over the size limit gets no check and is refused by default. Otherwise, Anthropic reads its labels and sends a file frame to your server, which returns a verdict that allows or denies the upload.
  s1["1. A member attaches a file"] --> s2["2. Anthropic checks the size limit"]
  s2 --> s3["3. Anthropic reads the labels"]
  s3 --> s4["4. Anthropic sends a file frame, with content only if configured"]
  s4 --> s5["5. Your server returns a verdict"]
  s5 --> s6["6. Allow: proceeds. Deny: refused"]
  s2 --> refused["Over the limit: refused by default, no file frame sent"]
```
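
The same sequence can be sketched in code to show what your server does and doesn’t receive. This is an illustrative model, not Anthropic’s implementation. It assumes the default handling for large files and a server that answers in time. All function names are hypothetical, and the sketch shows only some of the frame’s fields.

```python
from typing import Callable


def process_upload(
    data: bytes,
    size_limit: int,
    read_labels: Callable[[bytes], dict],  # Hypothetical label reader
    ask_server: Callable[[dict], dict],  # Hypothetical call to your server
) -> str:
    """Model steps 2 to 6 for one attached file."""
    # Step 2: refused by default, and no file frame is sent.
    if len(data) > size_limit:
        return "refused: over size limit"

    # Step 3: read the sensitivity labels.
    labels = read_labels(data)

    # Step 4: build the frame. The `file` object also has `file_name`,
    # `media_type`, and `content` (the file itself, or why it isn't sent).
    frame = {
        "type": "file",
        "file": {"size_bytes": len(data), "sensitivity_labels": labels},
    }

    # Steps 5 and 6: wait for the verdict, then act on it.
    verdict = ask_server(frame)
    return "proceeds" if verdict["action"] == "allow" else "refused: denied"


received = []


def fake_server(frame: dict) -> dict:
    received.append(frame)  # Record what the server was sent
    return {"action": "allow"}


print(process_upload(b"abc", 10, lambda _: {"type": "not_applicable"}, fake_server))  # proceeds
print(received[0]["file"]["size_bytes"])  # 3
```

Because the size check comes before the file frame, a file over the limit never reaches your server through this path.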

These steps assume that your server answers. If it doesn’t, **Failure handling** determines the outcome; see [Set up Inference hooks](https://platform.claude.com/docs/en/manage-claude/inference-hooks-configuration#set-up-inference-hooks). File checks use the same endpoint, signing secret, and **Failure handling** setting as prompt checks. [Shadow mode](https://platform.claude.com/docs/en/manage-claude/inference-hooks-configuration#shadow-mode), the rollout percentage, and **Limit by role** also apply to file checks.
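
If your scan can run long, one option is to give it a smaller time budget than the **File verdict timeout (ms)**, so that your server still answers with a verdict of its own. The following is a minimal sketch using `asyncio`. The function name, the 500 ms margin, and the `deny` fallback are assumptions to adjust for your network and policy.

```python
import asyncio
from typing import Awaitable, Callable


async def verdict_within_budget(
    scan: Callable[[], Awaitable[str]],  # Hypothetical scan returning a verdict
    timeout_ms: int,  # Your File verdict timeout (ms) value
    margin_ms: int = 500,  # Assumed allowance for network and parsing time
    fallback: str = "deny",  # Assumed policy when the scan doesn't finish
) -> str:
    budget_s = max(timeout_ms - margin_ms, 0) / 1000
    try:
        # wait_for cancels the scan when the budget runs out.
        return await asyncio.wait_for(scan(), timeout=budget_s)
    except asyncio.TimeoutError:
        return fallback


async def slow_scan() -> str:
    await asyncio.sleep(5)  # Stands in for a scan that takes too long
    return "allow"


print(asyncio.run(verdict_within_budget(slow_scan, timeout_ms=600)))  # deny
```

Cancellation only takes effect at an `await`, so a scan that blocks the event loop can still overrun the budget.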

When a file is refused, the member usually sees a message, and the file isn’t sent. They might need to remove it before they can send what they typed. After a deny, the message is usually your server’s `deny_reason` followed by your [custom blocked prompt message](https://platform.claude.com/docs/en/manage-claude/inference-hooks-configuration#custom-blocked-prompt-message). Some screens and older versions of the apps can show a general error or no text instead.
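
To check that the two parts read well together, you can approximate the message that a member usually sees after a deny. A blank line separates the parts. The function name and sample text are hypothetical.

```python
def preview_deny_message(deny_reason: str, custom_message: str) -> str:
    """Approximate the usual order: deny_reason, then the custom message."""
    parts = (deny_reason.strip(), custom_message.strip())
    # A blank line separates the parts. Empty parts are skipped.
    return "\n\n".join(part for part in parts if part)


print(preview_deny_message("This file is confidential.", "Contact IT for help."))
# This file is confidential.
#
# Contact IT for help.
```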

Tell your members that a file’s details go to your server when they attach it, not when they send the message.

## What a file check covers

A file check covers the following uploads, including those made in Claude Desktop and the mobile apps, except for the cases listed under [What a file check doesn’t cover](https://platform.claude.com/docs/en/manage-claude/inference-hooks-file-checks#what-a-file-check-doesnt-cover):

* Files that a member attaches in a chat, including a chat in the [unified Claude experience](https://support.claude.com/en/articles/17444462-set-up-and-manage-the-new-unified-claude-experience-for-your-enterprise-organization), or in a project. A plain text or code file that the app reads itself is an exception. For the new version of projects, see the next section.
* Files that a member attaches from a connector and that are stored as files, such as images.
* Project documents that a member saves, or that Claude Code or Cowork on a member’s computer writes while it’s signed in with the member’s account.
* Files, such as a spreadsheet, that Claude saves to a project from the environment where it runs code. This doesn’t include project documents that Claude writes there.

An upload that this page doesn’t list might not be checked. Zero data retention and customer-managed keys don’t change how file checks work.
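
When you map your organization’s upload paths to these rules, it can help to treat the list as an allowlist: anything not on it counts as possibly unchecked. The following sketch uses hypothetical category names and models only the exception for text that the app reads itself, not the other exceptions in the next section.

```python
# Hypothetical names for the upload types listed above.
ATTACHMENTS = {"chat_attachment", "project_attachment"}
LISTED = ATTACHMENTS | {
    "connector_attachment_stored_as_file",
    "project_document_saved",
    "file_saved_from_code_environment",
}


def listed_as_covered(kind: str, app_reads_as_text: bool = False) -> bool:
    """Return True only for listed uploads. False means "might not be checked"."""
    if kind in ATTACHMENTS and app_reads_as_text:
        return False  # Plain text or code file that the app reads itself
    return kind in LISTED


print(listed_as_covered("chat_attachment"))  # True
print(listed_as_covered("chat_attachment", app_reads_as_text=True))  # False
```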

## What a file check doesn’t cover

A file check covers only some uploads on claude.ai and isn’t a hard boundary. It doesn’t cover every Claude product or every way that content reaches Claude. The following aren’t checked, or aren’t always checked:

* **Products and screens other than chats and projects.** Claude Code, Cowork, cloud sessions (including a chat that continues as one), [the new version of projects](https://support.claude.com/en/articles/9517075), the Files API, Claude Tag, and Claude in Chrome.
* **Large files.** A covered file over your size limit gets no file frame. Anthropic refuses it by default, but doesn’t refuse it in shadow mode, outside the rollout percentage, or under [**Allow with no check**](https://platform.claude.com/docs/en/manage-claude/inference-hooks-configuration#choose-what-to-check).
* **Content that a member doesn’t upload on claude.ai.** Files that Claude fetches or sends through a connector, or moves from a linked computer. Text that syncs from a connected source, such as Google Drive. Files from Slack, Microsoft Teams, Discord, or email, and meeting content.
* **Files that the app sends as text.** The app can read a plain text or code file itself and send its text with the message, as it usually does in the unified Claude experience. Pasted text and voice text are sent the same way. This text gets no file check, and it can be stored before your server answers. Only a prompt check can see this text, so keep **Check prompts and tool calls** on. Even then, the prompt check might see only part of a long text, or none of it. If the app also uploads a copy of the file, denying the copy might not stop the text.

A member who sets out to get around the check can do so.
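
The rule for large files depends on three conditions, and the following sketch lists their combinations. It assumes that **Check files** and **Enforce verdicts** are on and that the file is covered and over the size limit. The function and parameter names are hypothetical.

```python
from itertools import product


def oversize_is_refused(
    shadow_mode: bool, in_rollout: bool, allow_with_no_check: bool
) -> bool:
    """Hypothetical model. No file frame is sent in any of these cases."""
    # Any one of these conditions means the large file isn't refused.
    not_refused = shadow_mode or not in_rollout or allow_with_no_check
    return not not_refused


# Keep only the combinations that lead to a refusal.
refusing = [
    combo
    for combo in product((False, True), repeat=3)
    if oversize_is_refused(*combo)
]
print(refusing)  # [(False, True, False)]
```

In this model, only one of the eight combinations refuses the file: shadow mode off, inside the rollout percentage, and **Allow with no check** not selected.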