---
title: Inference hooks
url: https://platform.claude.com/docs/en/manage-claude/inference-hooks
description: Send governed prompts and tool calls, and, in beta, details of some uploaded files, to your organization's AI security server for an allow or deny verdict before Claude acts on them.
---

<Note>
  Inference hooks are available only to Claude Enterprise organizations. Configuring them requires the `organization:manage` permission in claude.ai, which only the Owner and Primary owner roles hold; see [Configure Inference hooks](https://platform.claude.com/docs/en/manage-claude/inference-hooks-configuration).
</Note>

Inference hooks let a Claude Enterprise organization route governed prompts through an AI security server before inference runs. The server is an HTTPS service that the organization or its security vendor operates. When a user submits a prompt, Anthropic sends the conversation transcript to your AI security server and waits for an allow or deny verdict; a denied request never reaches the model. In beta, the server can also check some uploaded files: their details and, if an Owner turns on **Send file content**, the whole file. Security and compliance teams use Inference hooks to enforce data policies inline, and developers build the AI security server that evaluates each request.

Because the hook runs on Anthropic’s servers, after the request leaves the client and before the model runs, it applies to every governed request uniformly, across all Claude products in your organization, with nothing to install or deploy on user devices. [File checks](https://platform.claude.com/docs/en/manage-claude/inference-hooks-file-checks), which are in beta, run on Anthropic’s servers too, but they cover only some uploads on claude.ai.

There are three hook events:

* `prompt` fires once for each governed inference request, before inference starts.
* `tool_call` fires when Claude’s response contains tool calls, before any of them runs, in organizations that have **Validate tool calls** on.
* `file` fires for a file that a file check covers, before the file is stored, in organizations that have **Check files** on.

Both `prompt` and `tool_call` need **Check prompts and tool calls**, which is on by default; see [Choose what to check](https://platform.claude.com/docs/en/manage-claude/inference-hooks-configuration#choose-what-to-check).
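
The following minimal sketch shows how these settings combine to decide which events your server can receive. `HookSettings`, its field names, and `enabled_events` are hypothetical names, not part of any Anthropic API.

```python
from dataclasses import dataclass


@dataclass(frozen=True)
class HookSettings:
    """Hypothetical mirror of the admin settings."""

    validate_tool_calls: bool
    check_files: bool
    check_prompts_and_tool_calls: bool = True  # on by default


def enabled_events(settings: HookSettings) -> set[str]:
    """Return the hook events that can fire under the given settings."""
    events: set[str] = set()
    if settings.check_prompts_and_tool_calls:
        events.add("prompt")
        # tool_call needs its own setting in addition to the prompt check.
        if settings.validate_tool_calls:
            events.add("tool_call")
    # file fires in organizations that have Check files on.
    if settings.check_files:
        events.add("file")
    return events
```

In this model, turning on **Validate tool calls** has no effect while **Check prompts and tool calls** is off.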

***

## How Inference hooks work

1. A user submits a prompt on a governed surface.
2. Anthropic sends an HTTPS `POST` to your organization’s configured AI security server endpoint. The request body carries the conversation transcript. After your organization generates its signing secret, each request is signed according to the [Standard Webhooks](https://www.standardwebhooks.com/) specification, so your server can verify that it came from Anthropic.
3. Your AI security server evaluates the content and responds with a verdict within the verdict timeout your organization configures (5 seconds by default).
4. On `allow`, inference proceeds normally. On `deny`, the request is rejected and the user sees a blocked-by-policy message with two parts. The first is the per-request reason your AI security server supplied in the verdict’s `deny_reason` field. The second is a standing message your administrators configure (for example, who to contact or where to request an exception); if they haven’t configured one, a built-in default directs the user to contact them. Each denial is also recorded in your organization’s [Activity Feed](https://platform.claude.com/docs/en/manage-claude/compliance-activity-feed).
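
The signature check in step 2 can be sketched as follows, assuming the symmetric (`v1`, HMAC-SHA256) scheme from the Standard Webhooks specification. The header names and the `whsec_` secret prefix come from that specification; confirm them against the integration guide before relying on them. The function name `verify_signature` and the five-minute tolerance are assumptions for illustration.

```python
import base64
import hashlib
import hmac
import time
from typing import Optional

TOLERANCE_SECONDS = 300  # assumption: reject requests more than 5 minutes off


def verify_signature(
    secret: str, headers: dict, body: bytes, now: Optional[float] = None
) -> bool:
    """Check a Standard Webhooks v1 signature. Header keys are assumed lowercase."""
    msg_id = headers.get("webhook-id", "")
    timestamp = headers.get("webhook-timestamp", "")
    signatures = headers.get("webhook-signature", "")
    if not (msg_id and signatures and timestamp.isascii() and timestamp.isdigit()):
        return False

    # Reject stale or future-dated requests to limit replay.
    current = time.time() if now is None else now
    if abs(current - int(timestamp)) > TOLERANCE_SECONDS:
        return False

    # The signed content is "<id>.<timestamp>.<raw body>".
    key = base64.b64decode(secret.removeprefix("whsec_"))
    signed = f"{msg_id}.{timestamp}.".encode() + body
    expected = base64.b64encode(hmac.new(key, signed, hashlib.sha256).digest())

    # The header can list several space-separated "version,signature" entries.
    for entry in signatures.split():
        version, _, value = entry.partition(",")
        if version == "v1" and hmac.compare_digest(value.encode(), expected):
            return True
    return False
```

Verify against the raw request bytes, before parsing JSON: re-serializing the body can change whitespace or key order and break the match.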

The following diagram traces one example (a Cowork request where Claude also calls an O365 tool) to illustrate which parts of the flow are hooked. The hooked points are the diagram’s steps 1, 2, and 3, where the prompt arrives, Claude calls the tool, and the tool result returns. At each one, your AI security server returns a verdict before the flow continues. Step 2 is hooked only with **Validate tool calls** on, and its one verdict covers all the tool calls in a response.

<Frame>
  ![Flow diagram: the prompt, the tool call, and the tool result are each checked by the AI security server; the response is not](https://platform.claude.com/docs/images/inference-hooks-flow-2.svg)

  * Hooked flows, highlighted
  * Highlighted flows are checked by your security server before Claude Inference uses them.
  * Legend
    * Highlighted: hooked. Sent to the AI security server for validation.
    * Grey: not hooked today.
  * Components
    * Application / Harness
      * Cowork
    * Claude Inference
      * Anthropic-hosted
    * MCP connector
      * O365
  * Steps, in order
    * Step 1: Prompt
      * “Find my calendar for tomorrow”
      * Hooked: from Application / Harness to Claude Inference
    * Step 2: Tool call (new)
      * “Check calendar”
      * Requires tool call setting
      * Hooked: from Claude Inference to MCP connector
    * Step 3: Tool result
      * “Return meetings”
      * Hooked: from MCP connector to Claude Inference
    * Step 4: Response
      * “Schedule for tomorrow”
      * Not hooked today: from Claude Inference to Application / Harness
</Frame>

A verdict is a small JSON object: `{"action": "allow"}` lets the request proceed, and a deny carries the user-facing reason. For the full verdict schema, see [Return a verdict](https://platform.claude.com/docs/en/manage-claude/inference-hooks-endpoint#return-a-verdict).
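
As a minimal sketch, the helpers below build both verdict bodies and approximate how a denial’s two-part message is put together for the user. The deny shape (`"action": "deny"` plus `deny_reason`) is inferred from this page, so check it against the verdict schema. The function names, the default wording, and the blank-line separator are hypothetical; Anthropic, not your server, assembles the real message.

```python
import json
from typing import Optional

# Hypothetical wording; the built-in default text is not reproduced here.
DEFAULT_STANDING_MESSAGE = "Contact your administrators for help."


def allow_verdict() -> str:
    """Serialize the verdict that lets a request proceed."""
    return json.dumps({"action": "allow"})


def deny_verdict(reason: str) -> str:
    """Serialize a denial. Assumption: a deny is action plus deny_reason."""
    return json.dumps({"action": "deny", "deny_reason": reason})


def blocked_message(verdict_json: str, standing: Optional[str] = None) -> str:
    """Approximate what the user sees: the reason, then the standing message."""
    reason = json.loads(verdict_json)["deny_reason"]
    # Fall back to the default when administrators haven't configured a message.
    return f"{reason}\n\n{standing or DEFAULT_STANDING_MESSAGE}"
```

Because `deny_reason` is shown to the user, it helps to name the policy that was violated rather than repeat the sensitive content.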

In prompt and tool call frames, your AI security server can see message text, tool calls and their results, and text extracted from attachments. These frames never hold system prompts, raw file bytes, or raw image bytes. A file frame holds a file’s metadata and sensitivity labels, and it holds the whole file only if an Owner turns on **Send file content**.

The Inference hooks system doesn’t keep its own copy of prompt or response content. It stores only your hook configuration and metadata about hook activity, such as verdicts, timestamps, and request identifiers. The Claude product you use stores prompts and responses under its own data retention rules, whether or not hooks are on. For example, a message that a hook blocks on claude.ai stays in the conversation.

File checks follow the same rule. A file check keeps no copy of the file or its file frame after the verdict, and the file check’s own records hold no file name, label, or content. An upload that the check refuses isn’t stored.

If your AI security server is unreachable, returns an error, or doesn’t respond within the timeout, your organization’s failure handling setting determines the outcome: block the request, or allow it to proceed without inspection. Sustained failures attributable to your server trip a circuit breaker. Anthropic then stops contacting your server and applies your failure handling setting to every request. The breaker can reset automatically when your server returns verdicts again; see [Circuit breaker](https://platform.claude.com/docs/en/manage-claude/inference-hooks-configuration#circuit-breaker).

Enforcement can roll out at your pace, so nobody has to be blocked on day one:

* Shadow mode observes verdicts on live traffic without acting on them.
* A rollout percentage inspects a chosen fraction of requests.
* Exclusions exempt only members who are set to **Custom roles** and are assigned a chosen role.

See [Configure Inference hooks](https://platform.claude.com/docs/en/manage-claude/inference-hooks-configuration).
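
One way to picture how these three controls interact is the sketch below. All names are hypothetical; this page doesn’t say how Anthropic selects the inspected fraction, so the sketch takes that as an input.

```python
from dataclasses import dataclass
from typing import Callable


@dataclass(frozen=True)
class Rollout:
    """Hypothetical rollout settings."""

    shadow_mode: bool
    excluded_roles: frozenset[str]


def outcome(
    rollout: Rollout,
    in_inspected_fraction: bool,
    uses_custom_roles: bool,
    roles: set[str],
    get_verdict: Callable[[], str],
) -> str:
    """Return the action applied to the request: "allow" or "deny"."""
    # An exclusion needs both conditions: Custom roles and a chosen role.
    if uses_custom_roles and roles & rollout.excluded_roles:
        return "allow"
    # The rollout percentage inspects only a chosen fraction of requests.
    if not in_inspected_fraction:
        return "allow"
    verdict = get_verdict()
    # Shadow mode still asks for a verdict but doesn't act on it.
    return "allow" if rollout.shadow_mode else verdict
```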

For the full request and response schemas, signature verification, and operational details, see [Develop an Inference hooks integration](https://platform.claude.com/docs/en/manage-claude/inference-hooks-endpoint).

***

## Continue a conversation after a denied request

Each request includes the whole conversation, so a denied message is sent again with every later message. If your AI security server evaluates the whole transcript, it denies those requests too. To continue, the user removes the denied content from what the app sends next, including any file Claude would read again.

The steps depend on the app:

* **claude.ai, including Claude Desktop and the mobile apps.** The user edits the denied message, or an earlier one, rather than sending a corrected copy as a new message. On the web and in Claude Desktop, the edit resends the message’s attachments unless the user removes them. A new chat also works.
* **Claude Code.** The user runs `/rewind` and selects the prompt that first brought the content in. If asked, they select **Restore conversation**, then edit or clear the prompt that returns to the input field. `/clear` starts over. See [Checkpointing](https://code.claude.com/docs/en/checkpointing).
* **Cowork.** The user edits the denied message if it is their latest one. The edit resends attached files, and **Restart from here** resends the whole message unchanged. If the content is in a file or an earlier message, the user selects **New task**.
* **Claude Tag.** In Slack, the user first edits the denied message, or deletes it if it is a reply. They then send `@Claude !restart` on its own where Claude was answering: in that thread, or at the channel’s top level. The new session rereads the messages still in Slack, so the edit or deletion comes first. See the [`!restart` command](https://claude.com/docs/claude-tag/users/commands#restart-a-stuck-or-wrong-context-session).
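
To see why each of these paths removes the content instead of appending a correction, consider a server that evaluates the whole transcript. In this minimal sketch, the transcript is simplified to a list of strings, and the `evaluate` function and `BLOCKED_MARKER` rule are hypothetical.

```python
BLOCKED_MARKER = "CONFIDENTIAL"  # hypothetical policy rule


def evaluate(transcript: list[str]) -> str:
    """Deny if any message in the conversation matches the rule."""
    if any(BLOCKED_MARKER in message for message in transcript):
        return "deny"
    return "allow"


original = ["Summarize this CONFIDENTIAL memo"]

# Sending a corrected copy keeps the denied message in the transcript.
resent = original + ["Summarize this public memo"]

# Editing replaces the denied message, so it is no longer sent.
edited = ["Summarize this public memo"]

print(evaluate(original))  # deny
print(evaluate(resent))  # deny
print(evaluate(edited))  # allow
```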

***

## Use cases

* **Data loss prevention (DLP).** Forward the transcript to your DLP scanner and deny prompts that carry regulated or classified material. This is the most common deployment.
* **Sensitivity label checks.** Allow or deny an uploaded file by its Microsoft Purview sensitivity labels (MIP labels), without turning on **Send file content**. See [Check Microsoft Purview sensitivity labels (MIP labels) without file content](https://platform.claude.com/docs/en/manage-claude/inference-hooks-configuration#check-labels-only).
* **Real-time transcript archival.** Archive each transcript as it arrives and always return `allow`, as a push-based alternative to polling the [Compliance API](https://platform.claude.com/docs/en/manage-claude/compliance-api).
* **Prompt telemetry.** Measure how your organization uses Claude, at the moment of use.
* **Policy engines.** Enforce your own rules before inference: model allowlists, project-scoped restrictions, or working-hours controls.
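
The DLP and sensitivity label cases might look like the following sketch, assuming your server has already pulled message text and label names out of the request. The function names, the single regular expression standing in for a DLP scanner, and the blocked label name are placeholders for illustration.

```python
import re

# Stand-in for a real DLP scanner: matches text shaped like a US SSN.
SSN_PATTERN = re.compile(r"\b\d{3}-\d{2}-\d{4}\b")
# Hypothetical label name; use the labels your organization defines.
BLOCKED_LABELS = {"Highly Confidential"}


def check_texts(texts: list[str]) -> dict:
    """DLP check over message text and text extracted from attachments."""
    if any(SSN_PATTERN.search(text) for text in texts):
        # The reason names the policy, not the matched value.
        return {
            "action": "deny",
            "deny_reason": "The conversation appears to contain a Social Security number.",
        }
    return {"action": "allow"}


def check_labels(labels: list[str]) -> dict:
    """Label check that needs no file content."""
    blocked = sorted(BLOCKED_LABELS.intersection(labels))
    if blocked:
        return {
            "action": "deny",
            "deny_reason": f"Files labeled {', '.join(blocked)} can't be uploaded.",
        }
    return {"action": "allow"}
```

Whatever scanner replaces the regular expression needs to finish within the verdict timeout, or the failure handling setting decides the outcome instead.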

***

## Current limitations

* Prompt frames can hold an attachment’s metadata and extracted text, but never raw file or image bytes. As a result, prompt checks don’t inspect image-only content, such as a screenshot of a document.
* File checks don’t cover every upload or every way that content reaches Claude; see [What a file check doesn’t cover](https://platform.claude.com/docs/en/manage-claude/inference-hooks-file-checks#what-a-file-check-doesnt-cover).
* The transcript might hold only the parts of a document that Claude reads as text.
* System prompts are never sent. Content that a user provides outside a message, such as saved preferences, project instructions, project documents, or selected code, might not be inspected.
* Verdicts are allow or deny. Rewriting or redacting a prompt is not supported.
* Claude Platform organizations (API access through the Platform) are out of scope.

***

## Availability

Inference hooks are available to Claude Enterprise organizations. Configuring them requires the `organization:manage` permission, which only the Owner and Primary owner roles hold.

One hook governs conversations across all Claude products in your Claude Enterprise organization, including, but not limited to, claude.ai, Cowork, Claude Code, Claude for Microsoft 365, Claude Tag, and Claude in Chrome, whether they run on the web, in the desktop or mobile apps, in the CLI, or in Slack. Inference hooks are not available on Amazon Bedrock or Google Cloud. File checks have narrower coverage and apply only to some uploads on claude.ai; see [What a file check covers](https://platform.claude.com/docs/en/manage-claude/inference-hooks-file-checks#what-a-file-check-covers).

Governed requests are the inference requests behind the user’s conversation or session. System prompts and tool definitions are never sent to your endpoint.

In voice mode, prompts and most tool calls are sent to your endpoint too. A small share of tool calls isn’t, so don’t rely on Inference hooks as your only control for voice. If your endpoint denies a request in voice mode, the voice call usually ends with a general error message, and your deny reason isn’t shown.

With **Validate tool calls** on, `tool_call` events might leave out calls to some of claude.ai’s own tools, such as tools that do the following:

* List, search for, or suggest connectors, plugins, or skills
* Suggest starting research or turning on web search
* Search for other tools
* Switch to a larger model
* End the chat
* Give Claude the user’s local time
* Read the user’s own past chats and saved memory

These calls and their results stay in the conversation, so the next `prompt` event from that conversation, if there is one, includes them.

Some features that Anthropic runs for your organization make model calls of their own. Your organization sees the results of those calls but not their transcripts. These calls aren’t governed requests and aren’t sent to your endpoint. They include the following:

* **Claude Approvals (beta).** [Claude Approvals](https://code.claude.com/docs/en/approvals) makes model calls to evaluate your GitHub pull requests, including runs of the [custom classifiers](https://code.claude.com/docs/en/approvals-classifiers) that your repositories define. The pull request content, classifier prompts, and tool calls from these evaluations aren’t sent to your endpoint.
* **Claude Security scans (beta).** [Claude Security](https://claude.com/product/claude-security) runs hosted scans on your connected repositories. A session a user opens to fix a finding, and the Claude Security plugin in Claude Code, are governed.
* **Code Review (research preview).** [Code Review](https://code.claude.com/docs/en/code-review) runs reviews on your GitHub pull requests. A review a user runs locally in Claude Code with `/code-review` is governed.
* **Smart reports.** Anthropic makes model calls to build your organization’s [smart reports](https://support.claude.com/en/articles/16893491-get-started-with-smart-reports). What a user types or uploads when creating a report is governed.

***

## Inference hooks versus the Compliance API

Both features serve security, legal, and compliance teams at Claude Enterprise organizations.

| Aspect | Inference hooks | Compliance API |
| ----- | ----- | ----- |
| When it acts | Inline, before inference runs | After the fact |
| What it does | Allows or denies each governed request and covered file in real time | Retrieves activity, chats, files, projects, session transcripts, and users for audit and export |
| Direction | Anthropic calls your AI security server | You call Anthropic’s API |

Use Inference hooks to stop a request before it reaches the model, and use the [Compliance API](https://platform.claude.com/docs/en/manage-claude/compliance-api) to audit activity after the fact.

***

## In this section

<CardGroup>
  <Card href="https://platform.claude.com/docs/en/manage-claude/inference-hooks-configuration" title="Configure Inference hooks">
    Allow Inference hooks for your organization, set up and test your AI security server, choose what to check and how failures are handled, and enforce verdicts.
  </Card>

  <Card href="https://platform.claude.com/docs/en/manage-claude/inference-hooks-file-checks" title="File checks (beta)">
    Check files that members upload on claude.ai, and learn what a file check covers and what it doesn’t.
  </Card>

  <Card href="https://platform.claude.com/docs/en/manage-claude/inference-hooks-endpoint" title="Develop an Inference hooks integration">
    The request and verdict schemas, signature verification, operational semantics, and integration patterns for building the AI security server.
  </Card>
</CardGroup>
