---
title: Compliance API
url: https://platform.claude.com/docs/en/manage-claude/compliance-api
description: Programmatic access to your organization's Claude activity, chats, files, projects, sessions in Claude apps, and users for compliance, audit, and governance.
---

The Compliance API gives Claude Enterprise and Claude Console customers programmatic access to their organization’s Activity Feed. For Claude Enterprise organizations, it also covers:

* The directory of users, roles, and groups across every linked organization.
* The effective settings in force for each organization.
* The underlying chats, files, and projects in claude.ai organizations.
* Sessions in Cowork, Claude Code, Claude Science, Claude for Microsoft 365, the Claude add-ins (for Google Docs, Google Sheets, and Google Slides), Claude in Chrome, Claude Tag, and the new projects experience.

Security, legal, and compliance teams use the API to audit activity, retrieve or delete content, and feed events into downstream tooling.

<Note>
  What you can reach depends on your credential. To compare the key types, see [Which key do you need?](https://platform.claude.com/docs/en/manage-claude/compliance-api-access#which-key-do-you-need) on the Compliance API setup page.
</Note>

The following call returns the most recent activity event in your organization. Any key with the `read:compliance_activities` scope can make it. To create a key and grant it that scope, see [Set up the Compliance API](https://platform.claude.com/docs/en/manage-claude/compliance-api-access).

```bash cURL
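# Request one activity record; --fail-with-body exits nonzero on an HTTP error but still prints the error body.
curl --fail-with-body -sS \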
  "https://api.anthropic.com/v1/compliance/activities?limit=1" \
  -H "x-api-key: $ANTHROPIC_COMPLIANCE_ACCESS_KEY" \
  -H "anthropic-version: 2026-10-21"
```

A successful response returns a JSON object containing `data` (an array of `Activity` records), `has_more`, `first_id`, and `last_id`:

```json Response
{
  "data": [
    {
      "id": "activity_01DeFgHjKmNpQrStUvWxYzAb",
      "created_at": "2026-04-10T08:09:10Z",
      "organization_id": "org_01Wv6QeBcDfGhJkLmNpQrSt8",
      "organization_uuid": "abcdef01-2345-6789-abcd-ef0123456789",
      "actor": {
        "type": "user_actor",
        "email_address": "user@example.com",
        "user_id": "user_01TuVwXyZaBcDeFgH2JkLmN4",
        "ip_address": "192.0.2.34",
        "user_agent": "Mozilla/5.0..."
      },
      "type": "claude_chat_created",
      "claude_chat_id": "claude_chat_01CdEfGhJkMnPqRsTuVwXyZa",
      "claude_project_id": "claude_proj_01KGp4eZNug9ri4kE35RSppq"
    }
  ],
  "has_more": true,
  "first_id": "activity_01DeFgHjKmNpQrStUvWxYzAb",
  "last_id": "activity_01DeFgHjKmNpQrStUvWxYzAb"
}
```
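
A script that walks the feed needs to know whether another page exists and where the current page ended. The following is a minimal sketch that reads `has_more` and `last_id` from a response. The helper name `next_cursor` is hypothetical, and the sketch assumes that those two keys appear only at the top level of the response and that `last_id` is the value you continue from. For the actual pagination parameters, see [Query the Activity Feed](https://platform.claude.com/docs/en/manage-claude/compliance-activity-feed).

```bash
# Hypothetical helper: read a response on stdin and print last_id when
# has_more is true. Prints nothing on the final page.
# Assumption: has_more and last_id appear only at the top level.
next_cursor() {
  # Join the lines so that compact and pretty-printed JSON both match.
  body=$(tr -d '\n')
  if printf '%s\n' "$body" | grep -Eq '"has_more"[[:space:]]*:[[:space:]]*true'; then
    printf '%s\n' "$body" |
      sed -nE 's/.*"last_id"[[:space:]]*:[[:space:]]*"([^"]*)".*/\1/p'
  fi
}

# Offline check with a trimmed sample response.
echo '{"data": [], "has_more": true, "last_id": "activity_01DeFgHjKmNpQrStUvWxYzAb"}' | next_cursor
# prints activity_01DeFgHjKmNpQrStUvWxYzAb
```

The sketch uses `grep` and `sed` only to avoid extra dependencies. A JSON parser is sturdier: with `jq` installed, `jq -r 'if .has_more then .last_id else empty end'` performs the same check.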

***

## How the Compliance API works

Every endpoint lives under `/v1/compliance/*` and takes the `anthropic-version` header ([API versions](https://platform.claude.com/docs/en/api/versioning)) on every request. How you send a request depends on your organization:

* **Organizations with a Compliance Access Key or an Admin API key:** Send requests to `https://api.anthropic.com` and pass the key in the `x-api-key` header. To provision a key, see [Set up the Compliance API](https://platform.claude.com/docs/en/manage-claude/compliance-api-access).
* **Claude Models on Google Cloud (Anthropic managed) organizations:** You don’t create these keys. To read the Activity Feed or call the [Safety Cases API](https://platform.claude.com/docs/en/manage-claude/enterprise-frontier-safeguards/safety-cases-api?cloud=gcp#get-access), use the platform’s credentials and its base URL without the workspace. See [Making requests on Claude Models on Google Cloud (Anthropic managed)](https://platform.claude.com/docs/en/build-with-claude/claude-models-on-google-cloud/anthropic-managed#making-requests).
* **Claude Platform on AWS organizations:** You don’t create these keys. To read the Activity Feed or call the [Safety Cases API](https://platform.claude.com/docs/en/manage-claude/enterprise-frontier-safeguards/safety-cases-api?cloud=aws#get-access), use the platform’s base URL and credentials. See [Making requests on Claude Platform on AWS](https://platform.claude.com/docs/en/build-with-claude/claude-platform-on-aws#making-requests).
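
For organizations that use a key, the host, path prefix, and both headers are the same on every call that authenticates with the key, so they can live in one place. The following minimal sketch wraps them in a hypothetical `compliance_get` function. It covers only the key-based case; Google Cloud and AWS organizations use their platform’s base URL and credentials instead.

```bash
# Hypothetical wrapper: send a GET request to a path under /v1/compliance/.
# Reads the Compliance Access Key from ANTHROPIC_COMPLIANCE_ACCESS_KEY.
compliance_get() {
  # The :? expansion stops with an error if the key is unset or empty.
  curl --fail-with-body -sS \
    "https://api.anthropic.com/v1/compliance/$1" \
    -H "x-api-key: ${ANTHROPIC_COMPLIANCE_ACCESS_KEY:?set the key first}" \
    -H "anthropic-version: 2026-10-21"
}
```

For example, `compliance_get "activities?limit=1"` requests the most recent activity event. Quote the argument so that the shell doesn’t treat `?` as a glob character.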

A credential’s type and scopes determine what it reaches:

* The Activity Feed (`GET /v1/compliance/activities`) is available to any key that carries the `read:compliance_activities` scope. For filters, pagination, and the full `Activity` object, see [Query the Activity Feed](https://platform.claude.com/docs/en/manage-claude/compliance-activity-feed).
* The Safety Case endpoints accept some Compliance Access Keys and Console Admin API keys. See [Get access to the Safety Cases API](https://platform.claude.com/docs/en/manage-claude/enterprise-frontier-safeguards/safety-cases-api#get-access).
* To [read a flagged message](https://platform.claude.com/docs/en/manage-claude/enterprise-frontier-safeguards/safety-cases-api#read-a-message), use an access token instead of a key.
* The remaining endpoints require a Compliance Access Key carrying the relevant scope.
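
These rules can be sketched as a lookup, for example in a setup script that tells an operator which credential to provision. The function name `credential_for` and the labels it accepts are hypothetical shorthand for the endpoint groups, not API paths or identifiers.

```bash
# Hypothetical lookup: map an endpoint-group label to the credential it needs.
# Assumption: the labels are local shorthand, not values the API defines.
credential_for() {
  case "$1" in
    activity-feed)   echo "any key with read:compliance_activities" ;;
    safety-cases)    echo "an eligible Compliance Access Key or Console Admin API key" ;;
    flagged-message) echo "an access token" ;;
    # Every remaining endpoint group falls through to this rule.
    *)               echo "a Compliance Access Key with the relevant scope" ;;
  esac
}

credential_for flagged-message   # prints: an access token
```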

A Claude Enterprise tenant has one parent organization, the top-level container that centralizes identity. It links two kinds of organizations: claude.ai organizations, where users chat and store content, and Claude Console organizations, where users manage Claude API workloads. For a key that covers the parent organization, the directory endpoints (organizations, users, roles, and groups) return data from every linked organization of either kind.

The content endpoints (chats, files, projects, project attachments, and sessions) serve Claude Enterprise data only:

| Content endpoints | What they return |
| ----- | ----- |
| Chat, file, and project endpoints | claude.ai chats, files, and projects. |
| Local session endpoints | Transcripts of local sessions, which run on users’ machines and are captured while users are signed in with their Claude Enterprise account: sessions in Cowork, Claude Code, Claude Science, Claude for Microsoft 365, the Claude add-ins (for Google Docs, Google Sheets, and Google Slides), and Claude in Chrome. |
| Remote session endpoints | Transcripts of remote sessions: Cowork sessions started on claude.ai web or mobile, and Claude Tag sessions started in Slack. Remote sessions run in the cloud in Anthropic-managed environments. Claude Tag sessions can also run on a self-hosted runner pool. Sessions in the [new projects experience](https://platform.claude.com/docs/en/manage-claude/compliance-content-data#the-new-projects-experience) are remote sessions too, wherever they run. |

A standalone Claude Console organization (one with no parent organization) is not part of a Claude Enterprise tenant; it uses Admin API keys.

All `/v1/compliance/*` endpoints share a rate limit of 600 requests per minute for each parent organization. A standalone Claude Console organization has its own limit of 600 requests per minute. The local session endpoints count only against that shared limit, whereas the remote session endpoints also count against a second request budget. See [429 Too Many Requests](https://platform.claude.com/docs/en/manage-claude/compliance-errors#429-too-many-requests) for the response headers and retry contract.
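
Because the limit is shared, every worker that calls the API for the same parent organization draws from the same 600 requests per minute (10 per second). The following minimal sketch computes how far apart each worker’s requests should start to stay within a chosen share of that limit. The helper name `request_interval_ms` and its parameters are hypothetical, the sketch assumes evenly spaced requests from equally busy workers, and it doesn’t model the second budget on the remote session endpoints.

```bash
RATE_LIMIT_PER_MINUTE=600

# Hypothetical helper: print the minimum milliseconds between request starts
# for each worker.
#   $1: number of workers that share the limit
#   $2: percentage of the limit to use (1-100), leaving headroom for other tools
# Assumption: all workers send requests at the same, even pace.
request_interval_ms() {
  workers=$1
  percent=$2
  budget=$(( RATE_LIMIT_PER_MINUTE * percent / 100 ))
  # Round up so that the combined rate never exceeds the budget.
  echo $(( (60000 * workers + budget - 1) / budget ))
}

request_interval_ms 1 100   # prints 100
request_interval_ms 4 80    # prints 500
```

Four workers that each start a request every 500 ms send 480 requests per minute in total, or 80% of the limit. Pacing reduces 429 responses but doesn’t replace handling them.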

***

## Versioning

Send the `anthropic-version` header on every request, set to an available version such as `2026-10-21`. For the list of versions, see [API versions](https://platform.claude.com/docs/en/api/versioning).

If the `anthropic-version` value is empty or is not an available version, every endpoint returns a [400 `invalid_request_error`](https://platform.claude.com/docs/en/manage-claude/compliance-errors#missing-or-invalid-version-header). If a request omits the header entirely, some endpoints return a 400 `invalid_request_error`, and the others process the request as version `2023-06-01`. Always send the header so that the same code works on every endpoint.
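
This matters when the version comes from a variable: curl doesn’t send a header that has nothing after the colon, so an empty variable turns into an omitted header rather than an empty one. The following minimal sketch checks the value before sending the request. The function name `latest_activity` and its exit status of 2 are hypothetical choices.

```bash
# Hypothetical helper: fetch one activity record with an explicit API version.
#   $1: the anthropic-version value, for example 2026-10-21
latest_activity() {
  version=${1:-}
  # curl drops a header with an empty value, so stop here instead of letting
  # the request go out with no version header at all.
  if [ -z "$version" ]; then
    echo "anthropic-version is empty; request not sent" >&2
    return 2
  fi
  curl --fail-with-body -sS \
    "https://api.anthropic.com/v1/compliance/activities?limit=1" \
    -H "x-api-key: $ANTHROPIC_COMPLIANCE_ACCESS_KEY" \
    -H "anthropic-version: $version"
}
```

Call it as `latest_activity 2026-10-21`. The check catches only an empty value; the API still rejects a version that isn’t available.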

***

## Compliance API versus related features

A few adjacent features overlap with the Compliance API; here is how to choose.

### Export audit logs

The audit log export is a separate feature on the [Data and privacy](https://claude.ai/admin-settings/data-privacy-controls) page under **Organization settings** in claude.ai. It lets owners and primary owners download a CSV of organization events. It’s significantly narrower than the Compliance API: it has a capped lookback window, offers CSV download only, and gives no access to chat, file, or project content. Standardize on the Compliance API for ongoing programmatic use.

### Analytics API

Anthropic provides two analytics APIs: the Claude Enterprise Analytics API and the [Claude Code Analytics API](https://platform.claude.com/docs/en/manage-claude/claude-code-analytics-api). Both return aggregated usage and cost figures for IT, FinOps, and platform teams, whereas the Compliance API returns per-event records for security, legal, and compliance teams. The two API families answer different questions, use different keys, and are provisioned separately.

### OpenTelemetry logging

[Cowork’s OpenTelemetry logging](https://support.claude.com/en/articles/14477985-monitor-claude-cowork-activity-with-opentelemetry) and [Claude Code monitoring](https://code.claude.com/docs/en/monitoring-usage) stream per-event telemetry, including token, cost, and host metadata, as activity occurs to a collector that you run. The Compliance API instead returns retained per-session transcripts from Anthropic on request and works with your existing Compliance Access Key. OpenTelemetry logging can also capture prompts and responses, but Anthropic recommends the Compliance API for retrieving the content of Cowork and Claude Code sessions. For a table comparing local sessions, remote sessions, and OpenTelemetry logging, see the introduction to [Retrieve session transcripts](https://platform.claude.com/docs/en/manage-claude/compliance-sessions).

### Inference hooks

[Inference hooks](https://platform.claude.com/docs/en/manage-claude/inference-hooks) act inline: your organization’s AI security server receives each governed prompt before inference and can deny it in real time. The Compliance API instead retrieves records after the fact and returns richer data, such as organization settings and full non-text files.

***

## In this section

<CardGroup>
  <Card href="https://platform.claude.com/docs/en/manage-claude/compliance-api-access" title="Set up the Compliance API">
    Enable the Compliance API for your organization, then create a Compliance Access Key (with scoped permissions) or an Admin API key, and learn which to use.
  </Card>

  <Card href="https://platform.claude.com/docs/en/manage-claude/compliance-activity-feed" title="Query the Activity Feed">
    Retrieve, filter, and paginate the shared Activity Feed. Supported by both key types.
  </Card>

  <Card href="https://platform.claude.com/docs/en/manage-claude/compliance-content-data" title="Retrieve and delete chats, files, and projects">
    Read chat content, files, and project attachments; delete chats, files, and projects on demand. Compliance Access Key required.
  </Card>

  <Card href="https://platform.claude.com/docs/en/manage-claude/compliance-sessions" title="Retrieve session transcripts">
    List the sessions your users run in Claude apps and agents, such as Cowork and Claude Code, and retrieve their transcripts. Compliance Access Key required.
  </Card>

  <Card href="https://platform.claude.com/docs/en/manage-claude/compliance-org-data" title="List organizations, users, roles, groups, and settings">
    Enumerate linked organizations, members, roles, and directory groups, and read each organization’s effective settings.
  </Card>

  <Card href="https://platform.claude.com/docs/en/manage-claude/compliance-integration-patterns" title="Design your compliance integration">
    Choose a feed-consumption pattern, plan SIEM correlation, and decide your retention approach.
  </Card>

  <Card href="https://platform.claude.com/docs/en/manage-claude/compliance-security-posture/overview" title="Security posture in the Compliance API">
    Bring changes from the Security posture page into your SIEM and other security tools.
  </Card>

  <Card href="https://platform.claude.com/docs/en/manage-claude/compliance-errors" title="Handle Compliance API errors">
    Common 400, 401, 403, 404, 409, 429, and 5xx responses from the Compliance API, with the cause and fix for each.
  </Card>

  <Card href="https://platform.claude.com/docs/en/api/compliance" title="API reference">
    Endpoint paths, parameters, and response schemas for every Compliance API call.
  </Card>

  <Card href="https://platform.claude.com/docs/en/manage-claude/compliance-faq" title="Compliance API FAQ">
    Answers to common key, scope, availability, and integration questions.
  </Card>
</CardGroup>