---
title: Design your compliance integration
url: https://platform.claude.com/docs/en/manage-claude/compliance-integration-patterns
description: Choose between polling and cursor-driven Activity Feed consumption, correlate Compliance API events with your SIEM, and plan retention.
---

<Note>
  To enable the Compliance API, see [Set up the Compliance API](https://platform.claude.com/docs/en/manage-claude/compliance-api-access).
</Note>

<Check>
  **Required scope:** `read:compliance_activities` on the Compliance Access Key or Admin API key.
</Check>

A production Compliance API integration makes three design choices: how it consumes the Activity Feed, how its output correlates with your security information and event management (SIEM) system, and where long-term copies of activity and content live. These choices are independent of the endpoints themselves; this page helps you evaluate the tradeoffs.

This page assumes you have read the following pages:

* [Query the Activity Feed](https://platform.claude.com/docs/en/manage-claude/compliance-activity-feed), which defines the parameters and pagination contract referenced throughout.
* [Retrieve and delete chats, files, and projects](https://platform.claude.com/docs/en/manage-claude/compliance-content-data), which defines the chat, file, and project endpoints and the `deleted_at` semantics referenced in [Plan content retention](https://platform.claude.com/docs/en/manage-claude/compliance-integration-patterns#plan-content-retention).
* [Retrieve session transcripts](https://platform.claude.com/docs/en/manage-claude/compliance-sessions), which defines the local and remote session endpoints.

For the base URL and credentials on [Claude Models on Google Cloud (Anthropic managed)](https://platform.claude.com/docs/en/build-with-claude/claude-models-on-google-cloud/anthropic-managed) and [Claude Platform on AWS](https://platform.claude.com/docs/en/build-with-claude/claude-platform-on-aws), see [How the Compliance API works](https://platform.claude.com/docs/en/manage-claude/compliance-api#how-the-compliance-api-works).

## Choose a feed-consumption pattern

The Activity Feed supports two consumption patterns: periodic window polling bounded by `created_at.gte` and `created_at.lt`, and cursor-driven incremental reads that persist a cursor from one response and pass it on the next request. Both return identical `Activity` objects; the difference is the state your client persists between calls.

Both patterns share these constraints:

* Activities are queryable within 1 minute of occurring and retained for 6 years. Recording is not retroactive: it begins when the Compliance API is first enabled for your organization, and activity from before enablement is not backfilled. Access Transparency events are an exception. If your organization is enrolled in [Access Transparency](https://platform.claude.com/docs/en/manage-claude/access-transparency), these events are recorded even while the Compliance API is off. The feed can therefore include some from before the Compliance API was first enabled.
* The maximum `limit` for each page is 5,000.
* Cursor values are opaque strings that you must not parse.
* Requests are limited to 600 per minute for each [parent organization](https://platform.claude.com/docs/en/manage-claude/compliance-api#how-the-compliance-api-works), shared across every key, every linked organization, and every `/v1/compliance/*` endpoint. The remote session endpoints carry a second request budget on top of this limit; the local session endpoints do not. See [429 Too Many Requests](https://platform.claude.com/docs/en/manage-claude/compliance-errors#429-too-many-requests) for the response headers and retry contract.

| Pattern | Choose when |
| ----- | ----- |
| Window polling | Your pipeline runs on a fixed schedule, you prefer stateless workers, and you can tolerate replaying or overlapping windows |
| Cursor-driven incremental reads | You want the lowest latency between an activity occurring and your pipeline ingesting it, you want to avoid re-reading pages you already drained, and you have a durable place to persist a cursor between runs |
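
Whichever pattern you choose, every worker draws on the same 600 requests per minute. The following minimal sketch shows one way to pace requests on the client, assuming a fixed number of workers that split the budget equally. The `Pacer` class and the 80% `headroom` default are hypothetical, and pacing does not replace handling 429 responses.

```python
import time

ORG_LIMIT_PER_MINUTE = 600  # Shared across the parent organization.


class Pacer:
    """Hypothetical helper that spaces one worker's requests evenly."""

    def __init__(self, workers, headroom=0.8, clock=time.monotonic, sleep=time.sleep):
        # Assumption: workers split the budget equally, and headroom leaves
        # part of it for other callers in the same parent organization.
        per_worker = ORG_LIMIT_PER_MINUTE * headroom / workers
        self.interval = 60.0 / per_worker  # Seconds between requests.
        self._clock = clock
        self._sleep = sleep
        self._next_allowed = None

    def wait(self):
        """Call before each request; sleeps until the next slot is free."""
        now = self._clock()
        if self._next_allowed is not None and now < self._next_allowed:
            self._sleep(self._next_allowed - now)
            now = self._next_allowed
        self._next_allowed = now + self.interval
```

With four workers and 80% headroom, each worker gets 120 requests per minute, or one request every 0.5 seconds.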

### Window polling

Set `created_at.lt` at least 1 minute in the past so that every activity in the window is already queryable. Use `created_at.gte` for the lower bound and `created_at.lt` for the upper bound so that consecutive windows tile without gaps or overlap; reuse the previous window’s `lt` value as the next window’s `gte`.

```bash cURL
curl --fail-with-body -sS -G \
  "https://api.anthropic.com/v1/compliance/activities" \
  -H "x-api-key: $ANTHROPIC_COMPLIANCE_ACCESS_KEY" \
  -H "anthropic-version: 2026-10-21" \
  --data-urlencode "created_at.gte=2026-04-20T07:00:00Z" \
  --data-urlencode "created_at.lt=2026-04-20T08:00:00Z" \
  --data-urlencode "limit=5000"
```
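
A scheduler can derive these bounds instead of hard-coding them. This minimal sketch yields consecutive windows and holds back any window whose upper bound is less than 1 minute old. The function names and the 1-hour default window size are assumptions for illustration.

```python
from datetime import datetime, timedelta, timezone

INDEXING_LAG = timedelta(minutes=1)  # Documented queryability lag.


def to_timestamp(moment):
    """Hypothetical helper: format a timezone-aware datetime as UTC."""
    return moment.astimezone(timezone.utc).strftime("%Y-%m-%dT%H:%M:%SZ")


def closed_windows(start, now, size=timedelta(hours=1)):
    """Hypothetical helper: yield query bounds for windows safe to poll."""
    while start + size <= now - INDEXING_LAG:
        end = start + size
        yield {
            "created_at.gte": to_timestamp(start),
            "created_at.lt": to_timestamp(end),
        }
        start = end  # This window's lt becomes the next window's gte.


start = datetime(2026, 4, 20, 7, 0, tzinfo=timezone.utc)
now = datetime(2026, 4, 20, 9, 0, 30, tzinfo=timezone.utc)
# At 09:00:30 the 08:00 to 09:00 window is still too recent to poll.
windows = list(closed_windows(start, now))
```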

When the response has `has_more: true`, the window might contain more than one page of activities. Either page within the window by passing the response’s `last_id` as `after_id` on the next request (stopping when `has_more` is `false`), or choose a smaller time window. See [Paginate results](https://platform.claude.com/docs/en/manage-claude/compliance-activity-feed#paginate-results) for the full contract.
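
Paging within a window might look like the following sketch. It reuses the URL and headers from the cURL request, and it assumes that you resend the window bounds alongside `after_id`. The `fetch_page` and `drain_window` helpers are hypothetical, and retry handling is left out for brevity.

```python
import json
import os
import urllib.request
from urllib.parse import urlencode

URL = "https://api.anthropic.com/v1/compliance/activities"


def fetch_page(params):
    """Hypothetical helper: request one page (no retries or 429 handling)."""
    request = urllib.request.Request(
        f"{URL}?{urlencode(params)}",
        headers={
            "x-api-key": os.environ["ANTHROPIC_COMPLIANCE_ACCESS_KEY"],
            "anthropic-version": "2026-10-21",
        },
    )
    with urllib.request.urlopen(request) as response:
        return json.load(response)


def drain_window(gte, lt, fetch=fetch_page):
    """Hypothetical helper: yield every activity in the window [gte, lt)."""
    params = {"created_at.gte": gte, "created_at.lt": lt, "limit": 5000}
    while True:
        page = fetch(params)
        yield from page["data"]
        if not page["has_more"]:
            return
        # Assumption: the window bounds stay on the request with after_id.
        params = {**params, "after_id": page["last_id"]}
```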

Even with clean tiling, an activity that is indexed after you have polled its window never appears in a later window. To catch it, either widen each new window so it overlaps the previous one by a few minutes or run a periodic reconciliation pass that re-queries an older window. Both approaches return some activities more than once, so deduplicate on the activity `id`.
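
The overlap approach can be sketched as follows, assuming a 5-minute overlap and an in-memory set of seen IDs (a production worker would likely keep these in durable storage). The function names and sample activities are hypothetical.

```python
from datetime import datetime, timedelta, timezone


def poll_with_overlap(fetch_window, previous_lt, new_lt, seen_ids,
                      overlap=timedelta(minutes=5)):
    """Hypothetical helper: return activities not seen on earlier polls."""
    fresh = []
    # Start before previous_lt to pick up activities that were indexed late.
    for activity in fetch_window(previous_lt - overlap, new_lt):
        if activity["id"] not in seen_ids:
            seen_ids.add(activity["id"])
            fresh.append(activity)
    return fresh


def at(hour, minute):
    return datetime(2026, 4, 20, hour, minute, tzinfo=timezone.utc)


# Hypothetical feed: "late" was indexed after the 07:00 to 08:00 poll ran.
feed = [
    {"id": "early", "created_at": at(7, 57)},
    {"id": "late", "created_at": at(7, 58)},
    {"id": "new", "created_at": at(8, 30)},
]


def fetch_window(gte, lt):
    """Stand-in for an Activity Feed query over [gte, lt)."""
    return [a for a in feed if gte <= a["created_at"] < lt]


seen = {"early"}
fresh = poll_with_overlap(fetch_window, at(8, 0), at(9, 0), seen)
print([a["id"] for a in fresh])  # ['late', 'new']
```

An activity delayed by more than the overlap is still missed, which is the case a reconciliation pass covers.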

<Warning>
  A `created_at.lt` bound too close to the present silently and permanently drops late-indexed activities: once `created_at.gte` advances past them, no later window can recover them. Treat the 1-minute queryability figure as the documented indexing lag, not a soft recommendation. Security posture activities can take longer than 1 minute to become queryable; see [Send Security posture events to your SIEM](https://platform.claude.com/docs/en/manage-claude/compliance-security-posture/send-events#run-it-on-a-schedule).
</Warning>

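### Cursor-driven incremental reads

Pass the `first_id` from a previous response as `before_id` to fetch activities newer than that cursor: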

```bash cURL
# before_id is the first_id from a previous response
curl --fail-with-body -sS -G \
  "https://api.anthropic.com/v1/compliance/activities" \
  -H "x-api-key: $ANTHROPIC_COMPLIANCE_ACCESS_KEY" \
  -H "anthropic-version: 2026-10-21" \
  --data-urlencode "limit=5000" \
  --data-urlencode "before_id=activity_01DeFgHjKmNpQrStUvWxYzAb"
```

Page through until `has_more` is `false`, then persist `first_id` from the final response and pass it unchanged as `before_id` on the next run to retrieve activities newer than the saved cursor. To walk in the opposite direction for a backfill, persist `last_id` and pass it as `after_id` instead. For the full cursor-versus-page-token reference and retry semantics, see [Paginate results](https://platform.claude.com/docs/en/manage-claude/compliance-activity-feed#paginate-results).

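A production **catch-up** loop fetches activities recorded since your last poll by driving iteration off `has_more` and `first_id`. In this sketch, `fetch_page`, `store`, and `persist` are hypothetical callables that you supply:

```python
def catch_up(stored_cursor, fetch_page, store, persist):
    # Hypothetical callables: fetch_page sends GET /v1/compliance/activities,
    # store saves activities, and persist saves the cursor.
    cursor = stored_cursor
    while True:
        page = fetch_page(before_id=cursor, limit=5000)
        store(page["data"])
        if page["first_id"] is not None:  # Keep the cursor if first_id is null.
            cursor = page["first_id"]
        if not page["has_more"]:
            break
    persist(cursor)  # Runs only after has_more is false.
```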

Cursors survive key rotation; see [Manage and rotate keys](https://platform.claude.com/docs/en/manage-claude/compliance-api-access#manage-and-rotate-keys).

<Warning>
  Each page is adjacent to the cursor you pass: the loop walks forward toward the present, one page at a time. Do not treat a single response as caught up while `has_more` is `true`. Persist the cursor only after `has_more` is `false`; the unfetched pages are the newer ones between this response’s `first_id` and the present, and they stay unread until you finish the loop or run again.
</Warning>
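
Cursor-driven reads depend on a durable place to keep the cursor. As one possible approach, this sketch stores it in a local file and swaps the file in atomically, so an interrupted write leaves the previous cursor intact. The file-based store and both function names are assumptions; a database row would serve the same purpose.

```python
import os
import tempfile
from pathlib import Path


def persist_cursor(path, cursor):
    """Hypothetical helper: replace the stored cursor atomically."""
    path = Path(path)
    # Write in the same directory so os.replace stays on one filesystem.
    fd, temp_path = tempfile.mkstemp(dir=path.parent)
    with os.fdopen(fd, "w") as temp_file:
        temp_file.write(cursor)  # Stored unchanged: cursors are opaque.
        temp_file.flush()
        os.fsync(temp_file.fileno())
    os.replace(temp_path, path)


def load_cursor(path):
    """Hypothetical helper: return the stored cursor, or None on first run."""
    try:
        return Path(path).read_text()
    except FileNotFoundError:
        return None
```

If a run fails before it persists a new cursor, the next run restarts from the old one and re-reads some activities, so deduplicate on `id` when you store them.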

## Correlate with your SIEM

Each `Activity` carries fields you can join against events already in your SIEM (Splunk, Datadog, Microsoft Sentinel, Cribl, or similar):

| Compliance API field | Join target |
| ----- | ----- |
| `actor.user_id` | Your identity provider’s stable user identifier |
| `actor.email_address` | Directory email when a stable ID is unavailable |
| `actor.ip_address` | Network, VPN, and endpoint logs |
| `actor.user_agent` | Endpoint and device inventory, and the client app that made the request |
| `created_at` | Time-window correlation across any source |

`actor.user_id` and `actor.email_address` are present when `actor.type` is `user_actor`. `actor.ip_address` and `actor.user_agent` are absent on some actor types, such as `anthropic_actor` and `scim_directory_sync_actor`. Check the discriminator before reading any of these fields. `user_id` is a stable, opaque identifier for the user account: it is consistent across every Compliance API endpoint and activity payload, and it does not change when the user’s email or display name changes. Use `user_id`, not `email_address`, as the primary join key.
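
A minimal sketch of that check, assuming each activity is already parsed into a dictionary. The `siem_join_keys` function and its flat output shape are hypothetical; map the keys to your SIEM’s own schema.

```python
def siem_join_keys(activity):
    """Hypothetical helper: collect the join fields this actor type carries."""
    actor = activity["actor"]
    keys = {"created_at": activity["created_at"]}
    if actor["type"] == "user_actor":
        keys["user_id"] = actor["user_id"]  # Primary join key.
        keys["email_address"] = actor["email_address"]  # Fallback only.
    # Some actor types omit these fields, so copy them only when present.
    for field in ("ip_address", "user_agent"):
        if actor.get(field) is not None:
            keys[field] = actor[field]
    return keys
```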

Most calls to the Compliance API itself emit `compliance_api_accessed` activities. Ingest these alongside other activity types so your SIEM records who queried compliance data, and when. Pass `activity_types[]=compliance_api_accessed` to scope the query. Then, in your client, read `actor.api_key_id` from each activity whose `actor.type` is `api_actor`. That value attributes the access to a specific Compliance Access Key or Admin API key.

Some calls to the Compliance API, including calls that succeed, leave no activity in the Activity Feed. A gap in these activities therefore does not prove that nobody queried compliance data.
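
Attribution by key can be sketched as a scoped query plus a client-side filter. The `accesses_by_key` function is hypothetical, and its counts are a lower bound because some calls leave no activity.

```python
from collections import Counter
from urllib.parse import urlencode

# Query string that scopes the feed to Compliance API access events.
query = urlencode({"activity_types[]": "compliance_api_accessed", "limit": 5000})


def accesses_by_key(activities):
    """Hypothetical helper: count recorded accesses for each API key ID."""
    return Counter(
        activity["actor"]["api_key_id"]
        for activity in activities
        if activity["actor"]["type"] == "api_actor"
    )
```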

## Plan content retention

Six retention horizons govern what you can retrieve later:

| Data | Retained for | Controlled by |
| ----- | ----- | ----- |
| Activity Feed records | 6 years | Anthropic |
| Chat, file, and project content | Your organization’s claude.ai retention policy, unless a user deletes it sooner | Your organization |
| Local session transcripts (sessions on users’ machines) | 6 years by default, or your organization’s custom conversation retention period when a finite one is set; 30 days in organizations with HIPAA readiness enabled | Anthropic by default; your organization when it sets a custom period |
| Remote session transcripts (sessions in the cloud), other than Claude Tag | No default period; see [Retention and deletion](https://platform.claude.com/docs/en/manage-claude/compliance-sessions#retention-and-deletion) | Your users by default; also your organization’s retention policy for sessions that Claude starts from a chat |
| Claude Tag session transcripts (sessions in the cloud) | No default period; deleted with their channel or Slack workspace (see [Retention and deletion](https://platform.claude.com/docs/en/manage-claude/compliance-sessions#retention-and-deletion)) | Your organization |
| Content hard-deleted through the Compliance API | Not retained; deletion is permanent | The caller of the `DELETE` endpoint |

To learn how the rest of the Claude Platform handles retention, see [API and data retention](https://platform.claude.com/docs/en/manage-claude/api-and-data-retention).

Decide between export-and-archive and on-demand API retrieval as follows:

* If your legal-hold or audit horizon exceeds 6 years for activity metadata or local session transcripts, export Activity Feed pages and local session transcripts to your own archive as you ingest them.
* If your content-retention policy is shorter than your eDiscovery horizon, export chat and file content before the retention window expires. The Compliance API can’t return content that retention has already removed.
* If your organization sets a finite custom conversation retention period, export each local session transcript that you must keep past that period before it expires. The period applies even when it’s shorter than 6 years. Lengthening it later doesn’t restore expired transcripts. To learn when a change to the period takes effect, see [Sessions on users’ machines](https://platform.claude.com/docs/en/manage-claude/compliance-sessions#retrieve-local-sessions).
* If you must retain chat content or remote session transcripts after they are deleted (for example, under a legal hold), export chat, file, artifact, and remote session content to your own archive as you ingest it; the Compliance API cannot return content that has already been deleted.
* If you must retain Claude Tag session transcripts, export them to your own archive as you ingest them. Removing a channel, deleting it in Slack, or disconnecting a Slack workspace deletes them, and the Compliance API cannot return them after that.
* If a workflow might issue a Compliance API hard-delete (for example, to enforce data loss prevention rules), retrieve and archive the target content first. There is no recovery window after a hard-delete. For what to export, see [Delete a project or file in the new projects experience](https://platform.claude.com/docs/en/manage-claude/compliance-content-data#delete-a-project-or-file-in-the-new-projects-experience).

In every other case, rely on direct API retrieval and avoid maintaining a parallel copy.
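
These rules roughly reduce to one check that you run for each data type. The following sketch is a simplification, assuming you express both horizons in days and pass `None` when a data type has no finite retention period. The function and parameter names are hypothetical.

```python
def should_archive(required_days, retention_days,
                   keep_after_deletion=False, hard_delete_possible=False):
    """Hypothetical helper: True means export to your own archive.

    Assumption: retention_days is None when no finite period applies.
    """
    # Deleted content cannot be retrieved later, whatever the period is.
    if keep_after_deletion or hard_delete_possible:
        return True
    if retention_days is None:
        return False
    # Archive when you need the data longer than it is retained.
    return required_days > retention_days


# A 7-year audit horizon outlasts 6-year retention (years approximated as 365 days).
print(should_archive(7 * 365, 6 * 365))  # True
```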

### Delivery guarantees and completeness

Treat the Activity Feed as **at-least-once**: a correctly paginated traversal returns every activity at least once, but a retry after a partial failure can re-deliver activities you already stored. Deduplicate on the activity `id` field.
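
One way to deduplicate is to make the write idempotent, so a re-delivered activity has no effect. This minimal sketch assumes SQLite as the store; the table layout and the `store` function are hypothetical.

```python
import json
import sqlite3

# Assumption: an in-memory database for illustration; use a file in practice.
db = sqlite3.connect(":memory:")
db.execute(
    "CREATE TABLE IF NOT EXISTS activities (id TEXT PRIMARY KEY, body TEXT NOT NULL)"
)


def store(db, activities):
    """Hypothetical helper: insert new activities and return how many were new."""
    before = db.total_changes
    with db:  # Commits on success, rolls back on error.
        db.executemany(
            "INSERT OR IGNORE INTO activities (id, body) VALUES (?, ?)",
            [(a["id"], json.dumps(a)) for a in activities],
        )
    return db.total_changes - before


first = store(db, [{"id": "a"}, {"id": "b"}])
retry = store(db, [{"id": "b"}, {"id": "c"}])  # "b" is re-delivered and ignored.
```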

The list endpoints do not return a `total_count` field or a checksum. To attest that an export run is complete, log:

* The starting cursor and the terminal `last_id`.
* The number of records exported.
* The run timestamp and the `request-id` of the final page.
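
These items can be collected during the traversal itself. The following sketch covers an export that pages with `after_id`, assuming a hypothetical `fetch_page` that returns the parsed page together with its `request-id`. The `store` callable and the log field names are also assumptions.

```python
from datetime import datetime, timezone


def export_run(fetch_page, store, starting_cursor):
    """Hypothetical helper: drain the feed and return a run log entry."""
    run_timestamp = datetime.now(timezone.utc).isoformat()
    cursor = starting_cursor
    record_count = 0
    while True:
        # Assumption: fetch_page returns (page, request_id).
        page, request_id = fetch_page(after_id=cursor)
        store(page["data"])
        record_count += len(page["data"])
        if page["last_id"] is not None:
            cursor = page["last_id"]
        if not page["has_more"]:
            break
    # Reached only when has_more is false, so a failed run logs no entry.
    return {
        "starting_cursor": starting_cursor,
        "terminal_last_id": cursor,
        "record_count": record_count,
        "run_timestamp": run_timestamp,
        "final_request_id": request_id,
    }
```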

Activity volume is not a completeness check. The `claude_*_viewed` activity types, such as `claude_chat_viewed`, follow each app’s loading pattern (see [Understand the Activity object](https://platform.claude.com/docs/en/manage-claude/compliance-activity-feed#understand-the-activity-object)). A period with chat messages but no `claude_chat_viewed` activities does not on its own indicate missing data. Rely on the traversal and the overlap or reconciliation pass described in [Window polling](https://platform.claude.com/docs/en/manage-claude/compliance-integration-patterns#window-polling) instead.

The content endpoints (chats, files, projects, project attachments, and local and remote session transcripts) serve Claude Enterprise data only. The Activity Feed surfaces administrative and resource events organization-wide. The Compliance API does not include:

* Prompt text or model responses from Claude Console, or from Claude API workloads authenticated with an API key. The exception is a [flagged message](https://platform.claude.com/docs/en/manage-claude/enterprise-frontier-safeguards/safety-cases-api#read-a-message) that the Safety Cases API returns.
* On-device activity in local sessions that is never sent to Anthropic, such as local files that Claude did not read.
* Claude Code usage authenticated with a Claude Console Developer API key, run through any [cloud platform](https://platform.claude.com/docs/en/api/overview#claude-api-vs-cloud-platforms), or run in a [Claude Code cloud session](https://code.claude.com/docs/en/claude-code-on-the-web). A Claude Code cloud session runs on cloud infrastructure instead of the user’s machine. The remote session endpoints return a Claude Code cloud session only when it belongs to a project in the [new projects experience](https://platform.claude.com/docs/en/manage-claude/compliance-content-data#the-new-projects-experience).
* Local sessions from products other than Cowork and Claude Code in organizations with [HIPAA readiness](https://platform.claude.com/docs/en/manage-claude/api-and-data-retention#hipaa-readiness) enabled, and local sessions for which [zero data retention](https://platform.claude.com/docs/en/manage-claude/api-and-data-retention#zero-data-retention-zdr-scope) is in effect.
* Thinking blocks, and images or other binary content, inside session transcripts (transcripts carry user prompts, assistant responses, and tool activity only; local session transcripts show a placeholder `text` block where binary content was omitted).
* The original file for a chat attachment that claude.ai stored as extracted text, such as some Word, PowerPoint, and PDF uploads (the file content endpoint returns the extracted text; see [Retrieve files and artifacts](https://platform.claude.com/docs/en/manage-claude/compliance-content-data#retrieve-files-and-artifacts)).
* The system prompt of local sessions (a marker message stands in for it).
* Tool definitions and MCP server configuration in session transcripts (local or remote), and citation metadata on `text` blocks in local session transcripts.
* Local session transcript content in an organization whose [customer-managed encryption key](https://platform.claude.com/docs/en/manage-claude/cmek) cannot currently be used. Those requests return [503 Service Unavailable](https://platform.claude.com/docs/en/manage-claude/compliance-errors#local-sessions-temporarily-unavailable), and session metadata is still listed.
* Content removed by your organization’s retention policy.
* Content of chats that users delete in claude.ai (the chats are still listed, with `deleted_at` populated).
* Remote sessions that have been deleted (deleted sessions are not listed, and the messages endpoint returns 404 for them).
* Content hard-deleted through the Compliance API.

See the [Compliance API FAQ](https://platform.claude.com/docs/en/manage-claude/compliance-faq#data-coverage-and-retention) for more on what the Compliance API does and does not capture.

For chain of custody, store the exported records with provenance metadata: source endpoint, query parameters, run timestamp, and a content hash of each record.
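
A minimal sketch of such a wrapper, assuming SHA-256 over JSON serialized with sorted keys so that the hash does not depend on field order. The hash algorithm, envelope fields, and function names are assumptions; follow your own evidence-handling requirements.

```python
import hashlib
import json


def content_hash(record):
    """Hypothetical helper: SHA-256 (assumed) of a stable JSON serialization."""
    serialized = json.dumps(record, sort_keys=True, separators=(",", ":"))
    return hashlib.sha256(serialized.encode("utf-8")).hexdigest()


def with_provenance(record, endpoint, params, run_timestamp):
    """Hypothetical helper: wrap a record with its provenance metadata."""
    return {
        "source_endpoint": endpoint,
        "query_parameters": params,
        "run_timestamp": run_timestamp,
        "content_hash": content_hash(record),
        "record": record,
    }


def is_intact(envelope):
    """Return True if the record still matches its stored hash."""
    return content_hash(envelope["record"]) == envelope["content_hash"]
```

A hash stored next to its record detects accidental changes only. To detect tampering, also keep the hashes somewhere the archive’s writers cannot modify.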

## Next steps

<CardGroup cols={2}>
  <Card title="Query the Activity Feed" href="https://platform.claude.com/docs/en/manage-claude/compliance-activity-feed">
    Filter parameters, pagination, and the `Activity` object schema.
  </Card>

  <Card title="Retrieve and delete chats, files, and projects" href="https://platform.claude.com/docs/en/manage-claude/compliance-content-data">
    The chat, file, and project endpoints, including hard delete.
  </Card>

  <Card title="Retrieve session transcripts" href="https://platform.claude.com/docs/en/manage-claude/compliance-sessions">
    List the sessions your users run in Claude apps and agents, such as Cowork and Claude Code, and retrieve their transcripts.
  </Card>
</CardGroup>