---
title: List organizations, users, roles, groups, and settings
url: https://platform.claude.com/docs/en/manage-claude/compliance-org-data
description: Enumerate organizations under your parent organization (their users, roles, and groups) and read each organization's effective settings through the Compliance API.
---

<Note>
  To enable the Compliance API, see [Set up the Compliance API](https://platform.claude.com/docs/en/manage-claude/compliance-api-access).
</Note>

<Check>
  **Required scope:** `read:compliance_org_data` on the Compliance Access Key. The user, user-preference, and group-member endpoints require `read:compliance_user_data` instead.

  Compliance Access Keys (`sk-ant-api01-...`) created in claude.ai, or at [admin.claude.com](https://admin.claude.com) if your parent organization is enrolled in Centralized Management, are the only key type accepted. See [Set up the Compliance API](https://platform.claude.com/docs/en/manage-claude/compliance-api-access) to provision one. Calls authenticated with an Admin API key (`sk-ant-admin01-...`) return [403 Forbidden](https://platform.claude.com/docs/en/manage-claude/compliance-errors#403-forbidden).
</Check>

The endpoints on this page expose the directory side of a Claude Enterprise organization: its linked organizations, the users in each one, the roles defined on each, and its groups and their members. Groups include role-based access control (RBAC) groups and groups provisioned through SCIM (System for Cross-domain Identity Management). Use these endpoints to seed eDiscovery user lists, build reporting dashboards, and reconcile group membership against an external system of record.

A Compliance Access Key that covers the parent organization returns data from every linked organization underneath it, so a single key reaches the entire tree. The [effective-settings endpoint](https://platform.claude.com/docs/en/manage-claude/compliance-org-data#get-effective-organization-settings) complements the directory: it returns the data-privacy, security, and capability settings actually in force for one organization.

## List organizations

The [List organizations](https://platform.claude.com/docs/en/api/compliance/organizations/list) endpoint returns every organization that the key covers.

The response is a `data` array of organization records sorted by `created_at` ascending, plus `has_more` and `next_page` for pagination. When `has_more` is `true`, pass the returned `next_page` token back unchanged as the `page` query parameter on your next request. See [List organizations](https://platform.claude.com/docs/en/api/compliance/organizations/list) in the API reference for the `limit` and `page` parameter defaults and ranges.

```bash cURL
curl --fail-with-body -sS \
  "https://api.anthropic.com/v1/compliance/organizations" \
  -H "x-api-key: $ANTHROPIC_COMPLIANCE_ACCESS_KEY" \
  -H "anthropic-version: 2026-10-21"
```

```json Response
{
  "data": [
    {
      "uuid": "91012d09-e48b-438e-a489-1bebfd8fa6f9",
      "name": "Acme Engineering",
      "created_at": "2025-06-01T10:00:00Z",
      "organization_type": "claude_enterprise"
    },
    {
      "uuid": "5a1b2c3d-4e5f-6789-abcd-ef0123456789",
      "name": "Acme API",
      "created_at": "2025-07-15T14:30:00Z",
      "organization_type": "claude_platform"
    }
  ],
  "has_more": false,
  "next_page": null
}
```
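
A single call returns only one page. The following is a minimal sketch of a loop that follows `next_page` to the end, assuming `jq` is installed. The function name `list_all_orgs` is hypothetical, and the sketch omits retries.

```bash
# list_all_orgs is a hypothetical helper. Assumes curl and jq are installed.
# Prints every organization record as one JSON object per line.
list_all_orgs() {
  local page="" body
  while :; do
    # The page parameter is sent only after the first request.
    body=$(curl --fail-with-body -sS -G \
      "https://api.anthropic.com/v1/compliance/organizations" \
      -H "x-api-key: $ANTHROPIC_COMPLIANCE_ACCESS_KEY" \
      -H "anthropic-version: 2026-10-21" \
      ${page:+--data-urlencode "page=$page"}) \
      || { printf '%s\n' "$body" >&2; return 1; }

    printf '%s\n' "$body" | jq -c '.data[]'

    # Reuse next_page unchanged; stop when has_more is false.
    page=$(printf '%s\n' "$body" | jq -r 'if .has_more then .next_page else empty end')
    [ -n "$page" ] || break
  done
}
```

For example, `list_all_orgs | jq -r '.uuid'` prints one organization UUID per line.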

The `organization_type` field gives the kind of organization: `claude_enterprise` for a claude.ai organization on the Enterprise plan, `claude_team` for a claude.ai organization on the Team plan, or `claude_platform` for a Claude Console organization. It is `null` for an organization of any other kind, such as a claude.ai organization on another plan. Anthropic can add values, so treat a value you don’t recognize as you would `null`.
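
One way to apply that rule is a default branch that catches both `null` and unrecognized values. In this sketch, the function name `describe_org_type` and the label strings are hypothetical.

```bash
# describe_org_type and its labels are hypothetical.
# Pass the value as text; jq -r prints a JSON null as the word "null".
describe_org_type() {
  case "$1" in
    claude_enterprise) echo "claude.ai, Enterprise plan" ;;
    claude_team)       echo "claude.ai, Team plan" ;;
    claude_platform)   echo "Claude Console" ;;
    *)                 echo "other" ;;  # null or any value added later
  esac
}
```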

The `uuid` field is the canonical identifier for downstream lookups. The following table maps it to the other organization identifiers across the Compliance API:

| Field | Where | Relationship to `uuid` |
| ----- | ----- | ----- |
| `{org_uuid}` | Path parameter on per-organization endpoints on this page | Same value |
| `organization_uuid` | Activity Feed, chat, project, and session records | Same value; join on these two fields directly |
| `organization_id` | Activity Feed, chat, and project records | Same organization, `org_`-prefixed. Deprecated on chat and project records; use `organization_uuid` instead. |
| `organization_ids[]` | Filter on [Query the Activity Feed](https://platform.claude.com/docs/en/manage-claude/compliance-activity-feed), [Retrieve chats and messages](https://platform.claude.com/docs/en/manage-claude/compliance-content-data#retrieve-chats-and-messages), and the [remote session list](https://platform.claude.com/docs/en/manage-claude/compliance-sessions#retrieve-remote-sessions) (the local session list has no organization filter) | Accepts `uuid` or the `org_`-prefixed form |
| `organization_id` | [Effective organization settings](https://platform.claude.com/docs/en/manage-claude/compliance-org-data#get-effective-organization-settings) response | Same value, bare UUID; this response does **not** use the `org_`-prefixed form that `organization_id` carries on Activity Feed, chat, and project records |

Most other Anthropic APIs use the `org_`-prefixed form.
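
Because `uuid` and `organization_uuid` hold the same value, you can join on them without conversion. This sketch assumes `jq`, a file of saved List organizations responses, and a file with one activity, chat, project, or session record per line. The function name `add_org_names` and the output field `organization_name` are hypothetical.

```bash
# add_org_names and organization_name are hypothetical names. Assumes jq.
# $1: saved List organizations response(s)
# $2: records that carry organization_uuid, one JSON object per line
add_org_names() {
  jq -c --slurpfile orgs "$1" '
    # Build a uuid -> name lookup from every saved page.
    ([$orgs[].data[] | {(.uuid): .name}] | add // {}) as $names
    # Records with no matching organization get null.
    | . + {organization_name: $names[.organization_uuid // ""]}
  ' "$2"
}
```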

To track organization-membership changes over time, call this endpoint periodically, follow the `next_page` token through every page on each pass, and compare the result with the previous pass. The Activity Feed also surfaces membership events through the `org_deletion_requested`, `org_deleted_via_bulk`, `org_parent_join_proposal_created`, and `org_join_proposal_decided` activity types; see [Query the Activity Feed](https://platform.claude.com/docs/en/manage-claude/compliance-activity-feed).
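
A minimal sketch of the comparison between two passes, assuming you save each complete pass as a file with one `uuid` per line, sorted with `LC_ALL=C sort -u`. The function name `diff_org_snapshots` is hypothetical.

```bash
# diff_org_snapshots is a hypothetical helper.
# Assumes both files hold one uuid per line, sorted with: LC_ALL=C sort -u
# $1: previous pass, $2: current pass
diff_org_snapshots() {
  LC_ALL=C comm -13 "$1" "$2" | sed 's/^/added /'    # only in the current pass
  LC_ALL=C comm -23 "$1" "$2" | sed 's/^/removed /'  # only in the previous pass
}
```

Discard a pass that failed partway through; otherwise the organizations on the pages you missed are reported as removed.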

## List organization users

The [List organization users](https://platform.claude.com/docs/en/api/compliance/organizations/users/list) endpoint returns a paginated list of user records for one organization.

This endpoint requires `read:compliance_user_data`, not `read:compliance_org_data`. Create the Compliance Access Key with both scopes when you intend to use it for directory enumeration; otherwise the call returns [403 Forbidden](https://platform.claude.com/docs/en/manage-claude/compliance-errors#403-forbidden).

See [List organization users](https://platform.claude.com/docs/en/api/compliance/organizations/users/list) in the API reference for the `limit` and `page` query parameter defaults and ranges.

Results are sorted by organization join date ascending. Unlike the Activity Feed’s `before_id`/`after_id` cursors (see [Paginate results](https://platform.claude.com/docs/en/manage-claude/compliance-activity-feed#paginate-results)), the directory endpoints paginate with a `next_page` token: when `has_more` is `true`, pass `next_page` back unchanged as the `page` query parameter on the next request.

```bash cURL
curl --fail-with-body -sS -G \
  "https://api.anthropic.com/v1/compliance/organizations/91012d09-e48b-438e-a489-1bebfd8fa6f9/users" \
  -H "x-api-key: $ANTHROPIC_COMPLIANCE_ACCESS_KEY" \
  -H "anthropic-version: 2026-10-21" \
  --data-urlencode "limit=500"
```

```json Response
{
  "data": [
    {
      "id": "user_01WxYzAbCdEfGhJkMnPqRsTu",
      "full_name": "Priya Sharma",
      "email": "priya@example.com",
      "organization_role": "admin",
      "created_at": "2025-06-01T10:00:00Z"
    }
  ],
  "has_more": true,
  "next_page": "page_8aW5kZXgicG9zaXRpb25fdG9rZW5fOTE0"
}
```

The user IDs returned here are the same `user_...` identifiers accepted by the [Query the Activity Feed](https://platform.claude.com/docs/en/manage-claude/compliance-activity-feed) `actor_ids[]` filter. The `user_ids[]` filters on [Retrieve chats and messages](https://platform.claude.com/docs/en/manage-claude/compliance-content-data#retrieve-chats-and-messages) and the [remote session list](https://platform.claude.com/docs/en/manage-claude/compliance-sessions#retrieve-remote-sessions) accept the same identifiers. The [local session list](https://platform.claude.com/docs/en/manage-claude/compliance-sessions#retrieve-local-sessions) has no user filter, so attribute local sessions by the `user.id` on each session object.

The `organization_role` field carries the user’s built-in membership level within the listed organization (one of `admin`, `billing`, `claude_code_user`, `developer`, `managed`, `membership_admin`, `owner`, `primary_owner`, or `user`), an axis independent of any custom RBAC role assignments returned by [List roles](https://platform.claude.com/docs/en/manage-claude/compliance-org-data#list-roles).

A typical eDiscovery flow lists users for one or more organizations, filters against your own external records, and feeds the resulting IDs into chat and project queries.
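
The filtering step of that flow might look like the following sketch. It assumes `jq` 1.6 or later and that your external records are a plain file of email addresses, one per line. Matching on a lowercased email and the function name `match_custodians` are illustrative choices.

```bash
# match_custodians is a hypothetical helper. Assumes jq 1.6+ (--rawfile, IN).
# $1: saved List organization users response(s)
# $2: external list of email addresses, one per line (assumed format)
match_custodians() {
  jq -r --rawfile emails "$2" '
    # Normalize the external list and drop blank lines.
    ($emails | split("\n") | map(select(length > 0) | ascii_downcase)) as $wanted
    | .data[]
    | select((.email // "") | ascii_downcase | IN($wanted[]))
    | .id
  ' "$1"
}
```

The output is one `user_...` ID per line, which you can pass to the `actor_ids[]` and `user_ids[]` filters.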

A user appears here only while they are an active member of the organization. Removed users are dropped from the list immediately, but their historical activity remains queryable through the Activity Feed for the full retention window, indexed by the same `user_...` ID.

## List user preferences

The `GET /v1/compliance/organizations/{org_uuid}/user_preferences` endpoint returns the instructions that current members of one organization saved for Claude. It covers **Instructions for Claude** in claude.ai (`conversation_preferences`) and **Global instructions** in Cowork (`cowork_global_instructions`). Both are account-level settings, so the endpoint returns the same text under every Claude Enterprise organization a member belongs to. This endpoint is in beta and is available only for Claude Enterprise organizations.

This endpoint requires `read:compliance_user_data`, not `read:compliance_org_data`; a call with a key that lacks `read:compliance_user_data` returns [403 Forbidden](https://platform.claude.com/docs/en/manage-claude/compliance-errors#403-forbidden).

By default, the response lists only members who have set at least one of the two values and whose instructions are not withheld. Pass `include_unset=true` to list every current member, with `null` for values that are not set and for [withheld instructions](https://platform.claude.com/docs/en/manage-claude/compliance-org-data#withheld-instructions). To narrow either list to specific members, pass up to 10 user IDs in `user_ids[]`.
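
To look up more than 10 members, split the IDs into batches. This sketch turns a list of IDs into one query string per batch. It assumes user IDs contain no characters that need URL encoding, and the function name `user_id_queries` is hypothetical.

```bash
# user_id_queries is a hypothetical helper.
# Reads user IDs on stdin (one per line) and prints one query string
# per batch of at most 10. Assumes the IDs need no URL encoding.
user_id_queries() {
  xargs -n 10 \
    | sed -e '/^$/d' -e 's/ /\&user_ids[]=/g' -e 's/^/user_ids[]=/'
}
```

Send each output line as its own request, for example with `curl -G --data "$query"`.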

Results paginate with `limit` (default 20, maximum 100) and `page`. As on the [organization users endpoint](https://platform.claude.com/docs/en/manage-claude/compliance-org-data#list-organization-users), pass `next_page` back unchanged as `page`. This endpoint has two more pagination rules:

* Send the same `include_unset` and `user_ids[]` values with every page, or the call returns [400 Bad Request](https://platform.claude.com/docs/en/manage-claude/compliance-errors#invalid-pagination-cursor).
* Keep requesting pages until `next_page` is `null`, which is also when `has_more` is `false`. A page can hold fewer results than `limit`, or none, and still not be the last.
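
A loop that follows both rules can be sketched as shown here, assuming `jq` is installed. The function name `list_user_preferences` is hypothetical. It repeats the caller’s filters on every request and stops only when `next_page` is `null`.

```bash
# list_user_preferences is a hypothetical helper. Assumes curl and jq.
# $1: organization UUID; remaining arguments: extra curl filter options.
list_user_preferences() {
  local org_uuid="$1" page="" body
  shift
  while :; do
    # "$@" resends the same include_unset and user_ids[] values on every page.
    body=$(curl --fail-with-body -sS -G \
      "https://api.anthropic.com/v1/compliance/organizations/$org_uuid/user_preferences" \
      -H "x-api-key: $ANTHROPIC_COMPLIANCE_ACCESS_KEY" \
      -H "anthropic-version: 2026-10-21" \
      --data-urlencode "limit=100" \
      "$@" \
      ${page:+--data-urlencode "page=$page"}) \
      || { printf '%s\n' "$body" >&2; return 1; }

    printf '%s\n' "$body" | jq -c '.data[]'

    # A short or empty page is not the end; only a null next_page is.
    page=$(printf '%s\n' "$body" | jq -r '.next_page // empty')
    [ -n "$page" ] || break
  done
}
```

For example, `list_user_preferences "$ORG_UUID" --data-urlencode "include_unset=true"` lists every current member, where `ORG_UUID` is a variable you set.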

The following request returns the first page of the default list:

```bash cURL
curl --fail-with-body -sS \
  "https://api.anthropic.com/v1/compliance/organizations/91012d09-e48b-438e-a489-1bebfd8fa6f9/user_preferences" \
  -H "x-api-key: $ANTHROPIC_COMPLIANCE_ACCESS_KEY" \
  -H "anthropic-version: 2026-10-21"
```

```json Response
{
  "data": [
    {
      "user": {
        "id": "user_01WxYzAbCdEfGhJkMnPqRsTu",
        "email_address": "priya@example.com"
      },
      "conversation_preferences": "Keep answers brief and cite sources.",
      "cowork_global_instructions": null
    }
  ],
  "has_more": false,
  "next_page": null
}
```

### Withheld instructions

The endpoint withholds both `conversation_preferences` and `cowork_global_instructions` for a member who did any of the following:

* Chose to start fresh in a [domain claim](https://support.claude.com/en/articles/14625619-claim-and-migrate-accounts-on-your-domain). A domain claim asks people to either move their personal account’s data into an organization or start fresh without that data.
* Missed the deadline to respond to a domain claim.
* Started [moving their personal account’s data](https://support.claude.com/en/articles/9267400-move-your-personal-claude-account-to-a-team-or-enterprise-organization) into an organization before September 1, 2026 (UTC). The move counts with or without a domain claim, and even if it didn’t finish.

The claim or move can involve any organization, including one outside your parent organization.

The endpoint treats these members as having no instructions, even if they save new ones later:

* By default, the response leaves these members out.
* With `include_unset=true`, the response lists them with `null` for both values.

You can’t tell from the response whether a member’s instructions are withheld or not set. Don’t treat a missing member or a `null` value as proof that the member has no instructions.
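
In a report, one option is to label members with two `null` values as unknown rather than empty. This sketch assumes `jq` and a response fetched with `include_unset=true`. The function name `preference_status` and its labels are hypothetical.

```bash
# preference_status and its labels are hypothetical. Assumes jq.
# Reads a user_preferences response on stdin; prints "user ID<TAB>status".
preference_status() {
  jq -r '
    .data[]
    | [ .user.id,
        # Two nulls can mean unset or withheld, so do not report "none".
        (if .conversation_preferences == null and .cowork_global_instructions == null
         then "unknown" else "has instructions" end) ]
    | @tsv
  '
}
```

The endpoint withholds both values together, so a member with at least one non-null value is not withheld.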

## List roles

The [List Compliance Roles](https://platform.claude.com/docs/en/api/compliance/organizations/roles/list) endpoint returns a paginated list of role records defined on one organization, and [Get Compliance Role](https://platform.claude.com/docs/en/api/compliance/organizations/roles/retrieve) returns one role by ID.

Both role endpoints require `read:compliance_org_data`. The list endpoint accepts the same `limit` and `page` parameters as the [organization users endpoint](https://platform.claude.com/docs/en/manage-claude/compliance-org-data#list-organization-users).

```bash cURL
curl --fail-with-body -sS \
  "https://api.anthropic.com/v1/compliance/organizations/91012d09-e48b-438e-a489-1bebfd8fa6f9/roles" \
  -H "x-api-key: $ANTHROPIC_COMPLIANCE_ACCESS_KEY" \
  -H "anthropic-version: 2026-10-21"
```

```json Response
{
  "data": [
    {
      "id": "rbac_role_01N2pQrS8tUvWxYz5AbCdEfGh",
      "name": "Compliance Reviewer",
      "description": "Read-only access to chat and project content for legal review.",
      "created_at": "2025-06-01T10:00:00Z",
      "updated_at": "2025-06-15T14:30:00Z"
    }
  ],
  "has_more": false,
  "next_page": null
}
```

See the [List Compliance Roles](https://platform.claude.com/docs/en/api/compliance/organizations/roles/list) response schema for the full role record shape. To list the permissions currently granted to a role, use [List Compliance Role Permissions](https://platform.claude.com/docs/en/api/compliance/organizations/roles/permissions/list). To audit historical role assignments and permission changes, query the RBAC activity types (for example, `rbac_role_assigned` and `rbac_role_permission_added`) through the Activity Feed; see [Filter activities](https://platform.claude.com/docs/en/manage-claude/compliance-activity-feed#filter-activities).

## List groups and members

The [List Compliance Groups](https://platform.claude.com/docs/en/api/compliance/groups/list) endpoint returns a paginated list of RBAC and SCIM-provisioned groups, and [Get Compliance Group](https://platform.claude.com/docs/en/api/compliance/groups/retrieve) returns one group by ID. The [List Compliance Group Members](https://platform.claude.com/docs/en/api/compliance/groups/members/list) endpoint returns the members of one group.

The group list and retrieval endpoints require `read:compliance_org_data`. The members endpoint requires `read:compliance_user_data`. Create the key with both scopes to walk groups end to end. Both list endpoints accept the same `limit` and `page` parameters as the [organization users endpoint](https://platform.claude.com/docs/en/manage-claude/compliance-org-data#list-organization-users).

See the [List Compliance Groups](https://platform.claude.com/docs/en/api/compliance/groups/list) response schema for the full group record shape. The `roles` array lists the IDs of the roles assigned to the group; these match the IDs from [List roles](https://platform.claude.com/docs/en/manage-claude/compliance-org-data#list-roles). The `source_type` field distinguishes groups created manually through claude.ai (`direct`) from groups synced from an external identity provider through SCIM (`scim`).
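
To show role names instead of IDs, you can join the two lists. This sketch assumes `jq` and saved responses. Roles are listed per organization, so it also assumes the roles file holds the responses for every organization you care about. The function name `group_role_names` is hypothetical.

```bash
# group_role_names is a hypothetical helper. Assumes jq.
# $1: saved roles response(s), $2: saved groups response(s)
# Prints "group name<TAB>role name" for each role on each group.
group_role_names() {
  jq -r --slurpfile roles "$1" '
    ([$roles[].data[] | {(.id): .name}] | add // {}) as $names
    | .data[] | . as $group
    | .roles[]
    # Fall back to the raw role ID when it is not in the roles file.
    | [$group.name, ($names[.] // .)]
    | @tsv
  ' "$2"
}
```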

First, list the groups:

```bash cURL
curl --fail-with-body -sS -G \
  "https://api.anthropic.com/v1/compliance/groups" \
  -H "x-api-key: $ANTHROPIC_COMPLIANCE_ACCESS_KEY" \
  -H "anthropic-version: 2026-10-21"
```

```json Response
{
  "data": [
    {
      "id": "rbac_group_01P9qRsTuVwXyZa2BcDeFgHjK",
      "name": "Engineering",
      "description": "Engineering team members",
      "source_type": "scim",
      "roles": ["rbac_role_01N2pQrS8tUvWxYz5AbCdEfGh"],
      "created_at": "2025-06-01T10:00:00Z",
      "updated_at": "2025-06-15T14:30:00Z"
    }
  ],
  "has_more": false,
  "next_page": null
}
```

For each group ID, list its members:

```bash cURL
curl --fail-with-body -sS -G \
  "https://api.anthropic.com/v1/compliance/groups/rbac_group_01P9qRsTuVwXyZa2BcDeFgHjK/members" \
  -H "x-api-key: $ANTHROPIC_COMPLIANCE_ACCESS_KEY" \
  -H "anthropic-version: 2026-10-21"
```

```json Response
{
  "data": [
    {
      "user_id": "user_01WxYzAbCdEfGhJkMnPqRsTu",
      "email": "priya@example.com",
      "created_at": "2025-06-01T10:00:00Z",
      "updated_at": "2025-06-15T14:30:00Z"
    }
  ],
  "has_more": false,
  "next_page": null
}
```

See the [List Compliance Group Members](https://platform.claude.com/docs/en/api/compliance/groups/members/list) response schema for the full member record shape. The `user_id` field is the same `user_...` identifier that the Activity Feed, chat list, and remote session list accept. It also matches `user.id` on local session objects and on user-owned remote session objects. Agent-owned remote sessions carry a human’s ID in `started_by_user.id` instead, when one is recorded. To get a member’s full name, look it up through the organization users list.
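
The two calls combine into a full membership export. The following is a minimal sketch, assuming `jq` and a key with both scopes. The function names `fetch_all` and `list_group_memberships` are hypothetical, and the sketch omits retries.

```bash
# fetch_all and list_group_memberships are hypothetical helpers.
# Assumes curl, jq, and a key with both compliance scopes.

# Print every record from a paginated endpoint under /v1/compliance/.
fetch_all() {
  local page="" body
  while :; do
    body=$(curl --fail-with-body -sS -G \
      "https://api.anthropic.com/v1/compliance/$1" \
      -H "x-api-key: $ANTHROPIC_COMPLIANCE_ACCESS_KEY" \
      -H "anthropic-version: 2026-10-21" \
      ${page:+--data-urlencode "page=$page"}) \
      || { printf '%s\n' "$body" >&2; return 1; }
    printf '%s\n' "$body" | jq -c '.data[]'
    page=$(printf '%s\n' "$body" | jq -r 'if .has_more then .next_page else empty end')
    [ -n "$page" ] || break
  done
}

# Print "group ID<TAB>user ID<TAB>email" for every group member.
list_group_memberships() {
  local groups members group_id
  groups=$(fetch_all groups) || return 1
  for group_id in $(printf '%s\n' "$groups" | jq -r '.id'); do
    members=$(fetch_all "groups/$group_id/members") || return 1
    printf '%s\n' "$members" \
      | jq -r --arg g "$group_id" '[$g, .user_id, .email] | @tsv'
  done
}
```

The function returns a nonzero status on the first failed call, so check it before you reconcile the output against a system of record.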

## Get effective organization settings

The [Get effective organization settings](https://platform.claude.com/docs/en/api/compliance/organizations/settings/retrieve) endpoint returns the settings in force for one organization under your parent. These values are the enforced state after regulatory restrictions (such as HIPAA), feature-availability rules, organization-type defaults, and inter-feature dependencies are applied, so they can differ from what an administrator configured. Use the endpoint to attest that retention windows, content redaction, single sign-on enforcement, the IP allowlist, and session-duration controls match your documented baseline, without administrator Console access.

This endpoint requires `read:compliance_org_data`; a call with a key that lacks that scope returns [403 Forbidden](https://platform.claude.com/docs/en/manage-claude/compliance-errors#403-forbidden). The target must be one of the parent’s linked organizations; the parent organization itself is not a valid target. All of the following return the same [404 Not Found](https://platform.claude.com/docs/en/manage-claude/compliance-errors#404-not-found):

* An unknown organization
* An organization ID that is not a valid UUID
* An organization outside your parent’s tree
* A parent organization that does not have access to this endpoint

A 404 therefore does not reveal whether an organization exists. The settings endpoint is enabled per parent organization separately from the rest of the Compliance API; if every request returns 404, contact your Anthropic representative.
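
A preflight check can keep these cases apart without reading too much into a 404. In this sketch, the function name `check_settings_access` and the messages are hypothetical.

```bash
# check_settings_access and its messages are hypothetical.
# $1: UUID of a linked organization
check_settings_access() {
  local code
  # Discard the body and keep only the HTTP status code.
  code=$(curl -sS -o /dev/null -w '%{http_code}' \
    "https://api.anthropic.com/v1/compliance/organizations/$1/settings" \
    -H "x-api-key: $ANTHROPIC_COMPLIANCE_ACCESS_KEY" \
    -H "anthropic-version: 2026-10-21") || return 1
  case "$code" in
    200) echo "ok" ;;
    403) echo "forbidden: check the key type and scopes" ;;
    404) echo "not found: invalid target or endpoint not enabled" ;;
    *)   echo "unexpected status $code" ;;
  esac
}
```

Run it against a `uuid` taken from the organizations list. A 404 for every listed organization suggests the endpoint is not enabled for your parent organization.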

<Note>
  Before June 30, 2026, this endpoint required the separate `read:compliance_org_settings` scope. That scope has been retired: it can no longer be selected or granted when creating a key, and a call with a key that carries only the retired scope returns [403 Forbidden](https://platform.claude.com/docs/en/manage-claude/compliance-errors#403-forbidden). Create a new Compliance Access Key with `read:compliance_org_data` instead.
</Note>

```bash cURL
curl --fail-with-body -sS \
  "https://api.anthropic.com/v1/compliance/organizations/91012d09-e48b-438e-a489-1bebfd8fa6f9/settings" \
  -H "x-api-key: $ANTHROPIC_COMPLIANCE_ACCESS_KEY" \
  -H "anthropic-version: 2026-10-21"
```

The response contains a `settings` array of typed setting rows, and which rows appear varies by organization. A setting is omitted when the organization’s administrators cannot change it, either because Anthropic policy controls it or because it is not available to the organization. Treat a missing row as “not controllable by this organization’s administrators”, not as “off”. The following abridged example shows three of the rows a response can contain:

```json Response
{
  "type": "effective_organization_settings",
  "organization_id": "91012d09-e48b-438e-a489-1bebfd8fa6f9",
  "settings": [
    {
      "name": "data_retention_periods",
      "type": "data_retention",
      "value": {
        "chat": {
          "type": "fixed",
          "timescale": "day",
          "duration": 90
        }
      }
    },
    {
      "name": "content_redaction_enabled",
      "type": "boolean",
      "value": true
    },
    {
      "name": "ip_allowlist_ip_ranges",
      "type": "string_list",
      "value": ["10.0.0.0/8", "203.0.113.0/24"]
    }
  ],
  "api_keys": [
    {
      "type": "compliance_api_key",
      "id": "apikey_01Hx7k2mP9nQ4rS6tU8vW0xY",
      "name": "Compliance Export Key",
      "scopes": ["read:compliance_activities", "read:compliance_org_data"],
      "is_active": true,
      "created_at": "2026-03-14T09:30:00Z",
      "created_by_id": "user_01Jz3a4bC5dE6fG7hI8jK9lM",
      "expires_at": null
    }
  ]
}
```

Each row carries `name`, `type`, and `value`; the `type` field (`boolean`, `integer`, `string_list`, `provisioning_mode`, or `data_retention`) tells you the shape of `value`. The full list of setting names, and the `value` schema for each type, is in [Get effective organization settings](https://platform.claude.com/docs/en/api/compliance/organizations/settings/retrieve) in the API reference.
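
When you compare a response with your baseline, keep a missing row distinct from a `false` value. This sketch assumes `jq`; the function name `get_setting` and the `not-controllable` marker are hypothetical.

```bash
# get_setting and the "not-controllable" marker are hypothetical. Assumes jq.
# Reads a settings response on stdin; $1 is the setting name.
get_setting() {
  jq -rc --arg name "$1" '
    [.settings[] | select(.name == $name)]
    # Test for the row itself so that false is reported as false.
    | if length == 0 then "not-controllable" else .[0].value end
  '
}
```

The sketch avoids the `jq` alternative operator (`//`) because that operator treats `false` like a missing value, which would hide a setting that is present and off.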

The `api_keys` array lists every Compliance Access Key configured for your parent organization, so the same list is returned regardless of which linked organization you query. The exception is a call made with a key restricted to one organization, which lists only that organization’s keys. Each entry carries the key’s `type` (`compliance_api_key`), `id`, `name`, `scopes`, `is_active` flag, `created_at` and `expires_at` timestamps, and `created_by_id` (the ID of the user who created the key, or `null`). The key’s secret value is never returned.

Deactivated keys are included with `is_active: false` so you can review keys that previously had access. Keys that carry only the retired `read:compliance_org_settings` scope also remain in the list for audit and cleanup, even though that scope no longer grants access.
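
For a key review, you might sort the entries into a few buckets. This sketch assumes `jq`; the function name `classify_api_keys` and the bucket labels are hypothetical.

```bash
# classify_api_keys and its labels are hypothetical. Assumes jq.
# Reads a settings response on stdin; prints "key ID<TAB>bucket".
classify_api_keys() {
  jq -r '
    .api_keys[]
    | [ .id,
        (if .is_active | not then "deactivated"
         # Still active, but its only scope no longer grants access.
         elif .scopes == ["read:compliance_org_settings"] then "retired-scope-only"
         else "active" end) ]
    | @tsv
  '
}
```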

The top-level `organization_id` is the organization’s bare UUID: the same value as `uuid` in the organizations list, not the `org_`-prefixed form that `organization_id` carries on Activity Feed, chat, and project records (see the [organization identifier table](https://platform.claude.com/docs/en/manage-claude/compliance-org-data#list-organizations)).

Rows reflect the enforced state rather than the last-stored configuration, as in these examples:

* `sso_provisioning_mode` reports a configured SCIM mode only while directory sync is enabled.
* `ip_allowlist_enabled` is `true` only while the allowlist is on and has at least one active range.
* `code_execution_network_egress_enabled` is `false` whenever code execution is off.

The response reflects the state at read time; nothing is snapshotted. Changes to most of these settings surface as events in the [Activity Feed](https://platform.claude.com/docs/en/manage-claude/compliance-activity-feed); use this endpoint for the current resolved state and the feed to audit who changed what, and when. For the current results of Anthropic’s recommended security controls, see [Security posture in the Compliance API](https://platform.claude.com/docs/en/manage-claude/compliance-security-posture/overview).

## Read plugins and plugin marketplaces

Your organization’s plugins and plugin marketplaces are part of the Admin API’s [Plugins API](https://platform.claude.com/docs/en/manage-claude/plugins-api) rather than the Compliance API. While the Compliance API is on, a Compliance Access Key with `read:compliance_org_data` can call the Plugins API’s read endpoints directly:

* List plugins and retrieve a plugin
* List a plugin’s versions, retrieve a version, and download a version’s files
* List a plugin’s installation settings and its shares
* List plugin marketplaces and retrieve a marketplace

Each call reads one organization. A key that covers the parent organization reads the linked organization it was created in. To [read a different organization](https://platform.claude.com/docs/en/manage-claude/plugins-api#reading-another-organization-under-the-same-parent), pass the `organization_id` query parameter (a linked organization’s UUID or its `org_`-prefixed ID). A key restricted to one organization reads only that organization. A key with no organization of its own must always pass `organization_id`. These calls count against the Admin API’s [rate limits](https://platform.claude.com/docs/en/manage-claude/plugins-api#rate-limiting), not the Compliance API’s.

To create, change, or delete plugins, or to change their installation settings or a marketplace’s settings, use an [Enterprise Admin API key](https://platform.claude.com/docs/en/manage-claude/admin-api-keys#create-a-key-for-a-claude-enterprise-organization) with `write:plugins`. The [Activity Feed](https://platform.claude.com/docs/en/manage-claude/compliance-activity-feed) can record only one kind of read call: a download of a plugin’s files from a member’s personal marketplace (`claude_plugin_archive_accessed`). See the [Plugins API](https://platform.claude.com/docs/en/manage-claude/plugins-api) guide for each endpoint, request examples, and the [events the API records](https://platform.claude.com/docs/en/manage-claude/plugins-api#activity-feed-events).

## Read connectors and connector requests

Your organization’s connectors and its members’ requests for connectors are part of the Admin API’s Connectors API rather than the Compliance API. While the Compliance API is on, a Compliance Access Key with `read:compliance_org_data` can call the Connectors API’s read endpoints directly. The Connectors API is in beta for Claude Enterprise organizations, and it isn’t available to organizations with HIPAA readiness enabled.

Each path in this table starts with `/v1/organizations`:

| Endpoint | Returns |
| ----- | ----- |
| `GET /connectors`<br />`GET /connectors/{connector_id}` | Your organization’s connectors, including any that Anthropic added. Each one shows whether it’s on, which tools it restricts, and who added it. |
| `GET /connectors/{connector_id}/rbac_roles` | What each custom role allows on one connector. |
| `GET /connector_requests`<br />`GET /connector_requests/{directory_connector_id}` | One entry for each connector that current members asked for, with its status (`pending`, `approved`, or `denied`) and who decided. |
| `GET /connector_requests/{directory_connector_id}/requesters` | One entry for each time a current member asked. |
| `GET /connector_request_blocks`<br />`GET /connector_request_blocks/{directory_connector_id}` | The connectors that your organization has blocked from requests. |

Wherever an entry names a member, it carries their user ID, name, and email address. `{connector_id}` is a connector’s `id`, and `{directory_connector_id}` is the `directory_connector.id` of a request or block.

Send the `anthropic-beta: ce-connectors-2026-09-16` header on every request; without it, these endpoints return 404 Not Found. The `organization_id` query parameter works as it does for [plugins and plugin marketplaces](https://platform.claude.com/docs/en/manage-claude/compliance-org-data#read-plugins-and-plugin-marketplaces).
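
A request might look like the following sketch. It assumes these endpoints take the same `x-api-key` and `anthropic-version` headers as the other examples on this page. The function name `list_connectors` is hypothetical, and the sketch makes a single request.

```bash
# list_connectors is a hypothetical helper.
# Assumes the same x-api-key and anthropic-version headers as other calls here.
# $1 (optional): a linked organization's UUID or org_-prefixed ID
list_connectors() {
  curl --fail-with-body -sS -G \
    "https://api.anthropic.com/v1/organizations/connectors" \
    -H "x-api-key: $ANTHROPIC_COMPLIANCE_ACCESS_KEY" \
    -H "anthropic-version: 2026-10-21" \
    -H "anthropic-beta: ce-connectors-2026-09-16" \
    ${1:+--data-urlencode "organization_id=$1"}
}
```

For example, `list_connectors 91012d09-e48b-438e-a489-1bebfd8fa6f9` reads that linked organization’s connectors.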

### Connector request activities in the Activity Feed

A Compliance Access Key can’t approve or deny requests, and it can’t set or remove blocks. Those writes need an Enterprise Admin API key with the [write scope for connector requests](https://platform.claude.com/docs/en/manage-claude/enterprise-admin-api-key-scopes#connectors-api). The [Activity Feed](https://platform.claude.com/docs/en/manage-claude/compliance-activity-feed) records the writes in the key’s organization, with the key as an `api_actor`. Reads record no activity, and neither do writes that change nothing. To read the feed, a key needs `read:compliance_activities` or `read:org_audit`.

| Activity | Recorded when |
| ----- | ----- |
| `admin_request_created` | A member asks for a connector in claude.ai. The actor is the member, the `request_type` is `enable_connector`, and the activity doesn’t name the connector. |
| `admin_connector_request_resolved` | A key approves a request (`decision` is `approved`), or a key or an owner denies one (`decision` is `dismissed`). `resolved_count` is the number of waiting members that the decision answered. |
| `mcp_server_created` | A key’s approval adds the connector, or an owner adds it in claude.ai. Adding the connector is how an owner approves a request, and doing so normally records only this activity. |

Watch for two things in `admin_connector_request_resolved`:

* **Blocks:** The activity doesn’t say whether a block was set or removed. Setting a block records `dismissed`. Removing one on its own records `approved` with a `resolved_count` of `0`.
* **IDs:** Its `mcp_server_id` identifies the directory connector that the request was for. It isn’t a connector’s `id`, and for a decision made in claude.ai it can be an older identifier.
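
Because the activity is ambiguous about blocks, a report can flag the uncertain cases instead of guessing. This sketch assumes you have already extracted `decision` and `resolved_count` from the activity. The function name `describe_resolution` and its labels are hypothetical.

```bash
# describe_resolution and its labels are hypothetical.
# $1: decision, $2: resolved_count (both assumed to be extracted already)
describe_resolution() {
  case "$1:$2" in
    approved:0)  echo "approved, no waiting members (possibly a block removal)" ;;
    approved:*)  echo "approved" ;;
    dismissed:*) echo "dismissed (denial or block set)" ;;
    *)           echo "unrecognized decision" ;;
  esac
}
```

To see which connectors are blocked now, read `GET /connector_request_blocks` rather than inferring it from the feed.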

## Next steps

<CardGroup cols={2}>
  <Card title="Compliance organizations API reference" href="https://platform.claude.com/docs/en/api/compliance/organizations">
    The full request and response schema for every organization, user, role, group, and settings endpoint.
  </Card>

  <Card title="Handle Compliance API errors" href="https://platform.claude.com/docs/en/manage-claude/compliance-errors">
    Verbatim error payloads and the fix for each.
  </Card>
</CardGroup>