---
title: Query the Activity Feed
url: https://platform.claude.com/docs/en/manage-claude/compliance-activity-feed
description: Retrieve, filter, and paginate your organization's Compliance API Activity Feed.
---

<Note>
  To enable the Compliance API, see [Set up the Compliance API](https://platform.claude.com/docs/en/manage-claude/compliance-api-access).
</Note>

<Check>
  **Required scope:** `read:compliance_activities` on the Compliance Access Key or Admin API key.

  Compliance Access Keys (`sk-ant-api01-...`) and Admin API keys (`sk-ant-admin01-...`) can both call the Activity Feed when they carry this scope. See [Set up the Compliance API](https://platform.claude.com/docs/en/manage-claude/compliance-api-access) for the conditions under which each key type carries it.
</Check>

The Activity Feed records authentication, chat, file, project, administrative, and platform activity across your organization and returns it in reverse chronological order.

* **Availability:** Activities are queryable within 1 minute of occurring, with two exceptions. Some `ccr_session_deleted` activities take longer; see [Understand the Activity object](https://platform.claude.com/docs/en/manage-claude/compliance-activity-feed#understand-the-activity-object). Security posture activities can also take longer; see [Send Security posture events to your SIEM](https://platform.claude.com/docs/en/manage-claude/compliance-security-posture/send-events#run-it-on-a-schedule).
* **Retention:** Activities are retained for 6 years.
* **No backfill:** Recording begins when the Compliance API is first enabled for your organization. Earlier activity is not backfilled.
* **Access Transparency:** If your organization is enrolled in [Access Transparency](https://platform.claude.com/docs/en/manage-claude/access-transparency), those events are recorded even while the Compliance API is off, so the feed can include Access Transparency events from before the Compliance API was first enabled.

```bash cURL
curl --fail-with-body -sS \
  "https://api.anthropic.com/v1/compliance/activities?limit=1" \
  -H "x-api-key: $ANTHROPIC_COMPLIANCE_ACCESS_KEY" \
  -H "anthropic-version: 2026-10-21"
```

```json Response
{
  "data": [
    {
      "id": "activity_01DeFgHjKmNpQrStUvWxYzAb",
      "created_at": "2026-04-10T08:09:10Z",
      "organization_id": "org_01Wv6QeBcDfGhJkLmNpQrSt8",
      "organization_uuid": "abcdef01-2345-6789-abcd-ef0123456789",
      "actor": {
        "type": "user_actor",
        "email_address": "user@example.com",
        "user_id": "user_01TuVwXyZaBcDeFgH2JkLmN4",
        "ip_address": "192.0.2.34",
        "user_agent": "Mozilla/5.0..."
      },
      "type": "claude_chat_created",
      "claude_chat_id": "claude_chat_01CdEfGhJkMnPqRsTuVwXyZa",
      "claude_project_id": "claude_proj_01KGp4eZNug9ri4kE35RSppq"
    }
  ],
  "has_more": true,
  "first_id": "activity_01DeFgHjKmNpQrStUvWxYzAb",
  "last_id": "activity_01DeFgHjKmNpQrStUvWxYzAb"
}
```

On [Claude Models on Google Cloud (Anthropic managed)](https://platform.claude.com/docs/en/build-with-claude/claude-models-on-google-cloud/anthropic-managed) and [Claude Platform on AWS](https://platform.claude.com/docs/en/build-with-claude/claude-platform-on-aws), use the platform’s base URL and credentials instead of a key. See [How the Compliance API works](https://platform.claude.com/docs/en/manage-claude/compliance-api#how-the-compliance-api-works).

## Filter activities

Filter by organization, actor, activity type, or time window. Set a time window with the dotted sub-parameters `created_at.gte`, `.gt`, `.lte`, and `.lt`. See the [API reference](https://platform.claude.com/docs/en/api/compliance/activities/list) for each parameter’s type and accepted values.

Repeatable parameters use array-bracket query syntax: pass `activity_types[]=...`, `actor_ids[]=...`, or `organization_ids[]=...` once for each value. A request that filters by `organization_ids[]` does not return [activities that belong to an account](https://platform.claude.com/docs/en/manage-claude/compliance-activity-feed#activities-that-belong-to-an-account). To read an organization’s sign-ins and sign-outs, use a key restricted to that organization; see [Activities copied to each organization](https://platform.claude.com/docs/en/manage-claude/compliance-activity-feed#activities-copied-to-each-organization).

```bash cURL
curl --fail-with-body -sS -G \
  "https://api.anthropic.com/v1/compliance/activities" \
  --data-urlencode "activity_types[]=claude_file_uploaded" \
  --data-urlencode "activity_types[]=claude_chat_created" \
  --data-urlencode "created_at.gte=2026-04-01T00:00:00Z" \
  -H "x-api-key: $ANTHROPIC_COMPLIANCE_ACCESS_KEY" \
  -H "anthropic-version: 2026-10-21"
```

The Activity Feed produces hundreds of distinct activity types. See [Query compliance activities](https://platform.claude.com/docs/en/api/compliance/activities/list) in the API reference for the full list of values that `activity_types[]` accepts.
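If you build requests in code, the filters translate to a list of key-value pairs. This minimal sketch repeats each array-bracket key once per value. The `activities_url` helper and its argument names are hypothetical; the query parameter names come from this page.

```python
from urllib.parse import urlencode

BASE_URL = "https://api.anthropic.com/v1/compliance/activities"


# Hypothetical helper: the function and argument names are illustrative.
def activities_url(activity_types=(), actor_ids=(), organization_ids=(),
                   created_gte=None, created_lt=None):
    params = []
    # Repeatable parameters: one "name[]" pair for each value.
    params += [("activity_types[]", value) for value in activity_types]
    params += [("actor_ids[]", value) for value in actor_ids]
    params += [("organization_ids[]", value) for value in organization_ids]
    # Time window bounds are RFC 3339 strings; unset bounds are left out.
    if created_gte is not None:
        params.append(("created_at.gte", created_gte))
    if created_lt is not None:
        params.append(("created_at.lt", created_lt))
    # safe="[]" leaves the brackets unescaped in the parameter names.
    return f"{BASE_URL}?{urlencode(params, safe='[]')}"


url = activities_url(
    activity_types=["claude_file_uploaded", "claude_chat_created"],
    created_gte="2026-04-01T00:00:00Z",
)
```

Pairing `.gte` with `.lt` gives half-open windows, so consecutive windows that share a boundary neither overlap nor leave a gap.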

## Paginate results

Activities are returned newest first, with ties in `created_at` broken by activity ID. Each response holds at most `limit` results (default 100, max 5,000). See the [API reference](https://platform.claude.com/docs/en/api/compliance/activities/list) for the full response schema.

The Compliance API uses two pagination schemes depending on the endpoint family:

| Endpoint family | Sort order | Scheme | Parameters |
| ----- | ----- | ----- | ----- |
| Activities | Newest first | Cursor | `after_id`, `before_id` (returned as `first_id`, `last_id`) |
| Chats and chat messages | Oldest first | Cursor | `after_id`, `before_id` (returned as `first_id`, `last_id`) |
| Organizations, projects, project attachments, users, roles, role permissions, groups, group members | Endpoint-specific | Page token | `page` (returned as `next_page`) |
| Local and remote sessions and session messages | Sessions newest first; messages oldest first by default | Page token | `page` (returned as `next_page`) |

Files do not paginate: they are retrieved individually by ID.

Pagination cursors and page tokens are opaque strings: pass them back unchanged. Their internal format is not stable, so code that parses them can break without notice. Set at most one of `after_id` or `before_id` in each request.

Both schemes return `has_more` so you know when to stop. The session endpoints (local and remote) are the exception: they return `next_page` without `has_more`, so stop when `next_page` is `null`.
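A client that calls several endpoint families can keep these stop conditions in one place. This sketch uses a hypothetical `next_page_params` helper and assumes that the presence of a `next_page` key identifies a page-token response.

```python
# Hypothetical helper. Takes a decoded JSON response and returns the query
# parameters for the next page, or None when there are no more pages.
def next_page_params(page):
    # Assumption: only page-token responses include a "next_page" key.
    if "next_page" in page:
        # Session endpoints omit has_more, so a null token also means stop.
        if page.get("has_more") is False or page["next_page"] is None:
            return None
        return {"page": page["next_page"]}
    # Cursor scheme: advance in result order with the opaque last_id.
    if not page["has_more"]:
        return None
    return {"after_id": page["last_id"]}
```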

To page through activities:

* Pass the response’s `last_id` as `after_id` to advance to the next page in result order. With activities sorted newest first, the next page contains older entries.
* Pass `first_id` as `before_id` to return to the previous page, which contains newer entries.
* Stop when `has_more` is `false`. A page can hold fewer than `limit` activities while `has_more` is `true`.

The cursor parameter sets the page direction; the endpoint’s sort order sets the time direction. Because activities sort newest first, `after_id` moves back in time on this endpoint. Chats sort oldest first; see [Retrieve and delete chats, files, and projects](https://platform.claude.com/docs/en/manage-claude/compliance-content-data) for the cursor semantics there.

<Note>
  **Cursors are safe to reuse on retry.** A cursor or page token from a successfully returned page remains valid; a request that fails (5xx, timeout, network error) does not advance your position. Retry the same request with the same cursor. Only move to the next cursor after you have stored the page it points past.

  Page tokens on the local session endpoints are the exception over longer pauses. On the [local session messages endpoint](https://platform.claude.com/docs/en/manage-claude/compliance-sessions#retrieve-a-local-session-transcript), a walk’s `page` tokens expire 24 hours after its first page (a walk is one pass through the pages), so finish or resume within that window, or restart without the `page` parameter. On the [local session list](https://platform.claude.com/docs/en/manage-claude/compliance-sessions#retrieve-local-sessions), an older `page` token is still accepted but is re-evaluated against the current retention boundary and can skip sessions, so complete list walks within 24 hours as well.
</Note>
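One way to apply the retry rule is to wrap the request so that a transient failure repeats it with the same cursor. In this sketch, `fetch` is a hypothetical callable that takes a cursor, makes the request with `urllib`, and returns the decoded page. The attempt count is illustrative; the exponential backoff (start at 1 second, double up to 60 seconds) follows the Compliance API error guidance.

```python
import time
import urllib.error


# Hypothetical helper. attempts is an illustrative default.
def fetch_with_retry(fetch, cursor, attempts=5, base_delay=1.0):
    for attempt in range(attempts):
        last_attempt = attempt == attempts - 1
        delay = min(base_delay * 2 ** attempt, 60)
        try:
            # The cursor is unchanged between attempts, so no page is skipped.
            return fetch(cursor)
        except urllib.error.HTTPError as err:
            # Do not retry when x-should-retry is false.
            if last_attempt or err.headers.get("x-should-retry") == "false":
                raise
            # Retry 429 after retry-after and 5xx with backoff; raise every other status at once.
            if err.code == 429:
                delay = float(err.headers.get("retry-after", delay))
            elif err.code < 500:
                raise
        except OSError:
            # Covers URLError, timeouts, and connection errors.
            if last_attempt:
                raise
        time.sleep(delay)
```

The sketch raises on every 4xx response except 429. Check [Handle Compliance API errors](https://platform.claude.com/docs/en/manage-claude/compliance-errors) for any other statuses your client should retry.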

```bash cURL
# Fetch the first page (newest activities first).
FIRST_PAGE=$(curl --fail-with-body -sS \
  "https://api.anthropic.com/v1/compliance/activities?limit=2" \
  -H "x-api-key: $ANTHROPIC_COMPLIANCE_ACCESS_KEY" \
  -H "anthropic-version: 2026-10-21")
echo "$FIRST_PAGE"

# Read last_id from the first response (requires jq).
LAST_ID=$(jq -r '.last_id' <<<"$FIRST_PAGE")

# Pass last_id back unchanged to fetch the next (older) page.
curl --fail-with-body -sS -G \
  "https://api.anthropic.com/v1/compliance/activities" \
  -H "x-api-key: $ANTHROPIC_COMPLIANCE_ACCESS_KEY" \
  -H "anthropic-version: 2026-10-21" \
  --data-urlencode "limit=2" \
  --data-urlencode "after_id=$LAST_ID"
```

A production **backfill** loop pages through older activities, using `last_id` to advance and `has_more` to stop:

1. Start from your stored cursor (or omit `after_id` to start from the newest activity).
2. Page through with `after_id=<last_id>` until `has_more` is `false`.
3. Persist the final `last_id` only after you’ve stored every page it covers.

```text
cursor = stored_cursor
loop:
  if cursor is not null:
    page = GET /v1/compliance/activities?after_id={cursor}&limit=100
  else:
    page = GET /v1/compliance/activities?limit=100
  store(page.data)
  if page.last_id is not null:
    cursor = page.last_id
  if not page.has_more: break
persist(cursor)
```

## Understand the Activity object

Every entry in `data` is an Activity with this top-level shape:

| Field | Type | Description |
| ----- | ----- | ----- |
| `id` | string | Unique identifier for the activity. |
| `created_at` | RFC 3339 string | When the activity occurred. |
| `organization_id` | string or null | Organization where the activity occurred, or `null` for events not tied to an organization, such as [activities that belong to an account](https://platform.claude.com/docs/en/manage-claude/compliance-activity-feed#activities-that-belong-to-an-account). On a [copy of an activity](https://platform.claude.com/docs/en/manage-claude/compliance-activity-feed#activities-copied-to-each-organization), the organization it was copied to. |
| `organization_uuid` | string or null | Same scoping as `organization_id`, expressed as a UUID. |
| `actor` | Actor union | Who or what performed the activity. See the following actor table. |
| `type` | string | The activity type, for example `claude_chat_created`. |
| *additional fields* | varies | Type-specific fields, for example `claude_chat_id` on chat events or `claude_file_id` on file events. See [Query compliance activities](https://platform.claude.com/docs/en/api/compliance/activities/list) in the API reference for the per-type field list. |

The `actor` field is a discriminated union. The `type` discriminator tells you which other fields are present:

| `actor.type` | When it appears | Key fields |
| ----- | ----- | ----- |
| `user_actor` | A signed-in claude.ai or Claude Console user took the action. Processes Anthropic runs on the user’s behalf can also appear as this type; see the paragraph after this table. | `email_address`, `user_id`, `ip_address`, `user_agent` |
| `api_actor` | A request called the Claude API or the Compliance API with a customer-issued API key. Compliance API calls produce this actor type for both Compliance Access Keys and Admin API keys. | `api_key_id`, `ip_address`, `user_agent` |
| `admin_api_key_actor` | An organization admin used an Admin API key to manage users, invites, workspaces, or API keys. | `admin_api_key_id`, `ip_address`, `user_agent` |
| `unauthenticated_user_actor` | An action occurred before sign-in completed, for example `sso_login_initiated`. | `unauthenticated_email_address`, `ip_address`, `user_agent` |
| `anthropic_actor` | Anthropic acted on the organization, for example through internal tooling. | `email_address` (always `null`; present for shape consistency with `user_actor`, because Anthropic operators are not represented by individual email) |
| `system_actor` | Automated background processing performed by Anthropic systems, acting without a user or customer credential. | `service` (nullable; the name of the automated process that performed the action, when known) |
| `scim_directory_sync_actor` | An identity provider (such as Okta, Microsoft Entra ID, or JumpCloud) pushed a change through SCIM directory sync. | `workos_event_id`, `directory_id`, `idp_connection_type` (nullable; for example `OktaSCIMV2`, `AzureSCIMV2`) |

A `user_actor` activity does not always mean the user took the action. Processes that Anthropic runs on a user’s behalf can appear as `user_actor` for that user rather than as `system_actor`.

On the memory activities `platform_memory_store_created`, `platform_memory_created`, `platform_memory_updated`, and `platform_memory_deleted`, an `ip_address` of `0.0.0.0` means that no client address was recorded. That value does not show whether the user or Anthropic acted.

A `claude_*_viewed` activity means a Claude app loaded content, not that a person viewed it. Types such as `claude_chat_viewed`, `claude_file_viewed`, and `claude_project_viewed` are recorded each time a Claude app loads the chat, file, or project from Anthropic’s servers. Repeated loads are not deduplicated. The web, desktop, and mobile apps load content at different moments, sometimes in the background, and can display a cached copy without loading it. Counts of these activities vary by platform as a result, and they do not correspond to messages sent or screens viewed.
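If you need a summary from these activities, the set of chats loaded for each user is a steadier signal than a raw count. This sketch assumes that `claude_chat_viewed` activities carry `claude_chat_id` like other chat events; the helper name is hypothetical.

```python
from collections import defaultdict


# Hypothetical helper. Maps each user_id to the set of chat IDs loaded for it.
def chats_loaded_per_user(activities):
    loaded = defaultdict(set)
    for activity in activities:
        actor = activity["actor"]
        if activity["type"] != "claude_chat_viewed" or actor["type"] != "user_actor":
            continue
        # Assumption: claude_chat_viewed carries claude_chat_id.
        # The set collapses repeated loads of the same chat into one entry.
        loaded[actor["user_id"]].add(activity["claude_chat_id"])
    return dict(loaded)
```

The result still describes loads rather than views: a background load adds an entry, and a cached display adds none.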

A missing `*_deleted` activity does not mean the content still exists. When your organization’s retention policy deletes a chat, project, or published artifact, the Activity Feed records no `claude_chat_deleted`, `claude_project_deleted`, or `claude_published_artifact_deleted` activity. An admin’s change to the policy is recorded as a `data_retention_periods` update in `claude_organization_settings_updated`.

A `ccr_session_deleted` activity records the deletion of a session in the cloud. It can take hours or days to arrive after the Compliance API or your retention policy deletes the session’s chat. Its `created_at` is the time of the deletion, so to collect it, query older time windows again and deduplicate on `id`. Sessions that are deleted because a user deleted a scheduled task get no such activity; see [Limits for scheduled tasks](https://platform.claude.com/docs/en/manage-claude/compliance-sessions#limits-for-scheduled-tasks).
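A minimal sketch of that collection pattern re-queries a trailing window on each run and drops IDs it has already handled. The seven-day lookback is an assumption, since this page gives no upper bound on the delay, and both helper names are hypothetical.

```python
from datetime import timedelta, timezone


# Hypothetical helper. The 7-day default is an assumption; tune it to your needs.
def late_deletion_params(now, lookback=timedelta(days=7)):
    # now should be timezone-aware; convert to UTC for the RFC 3339 "Z" form.
    start = (now - lookback).astimezone(timezone.utc)
    return {
        "activity_types[]": "ccr_session_deleted",
        "created_at.gte": start.strftime("%Y-%m-%dT%H:%M:%SZ"),
    }


# Hypothetical helper. Returns activities not yet in seen_ids and records them.
def unseen(activities, seen_ids):
    fresh = []
    for activity in activities:
        if activity["id"] not in seen_ids:
            seen_ids.add(activity["id"])
            fresh.append(activity)
    return fresh
```

Keep `seen_ids` in durable storage for at least as long as the lookback window, so that a restart does not process the same deletion twice.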

Activities such as `claude_organization_settings_updated` record a change that someone saves to a setting. When Anthropic changes a setting’s default, the Activity Feed records no activity. For a setting’s current value, call [Get effective organization settings](https://platform.claude.com/docs/en/manage-claude/compliance-org-data#get-effective-organization-settings).

Activities about a file, project document, or artifact do not include its name or title. As of September 24, 2026, the `filename` and `title` fields on these activities are always `null`, an empty string, or omitted, including on activities recorded before that date. To look up a name or title, pass the activity’s `claude_file_*`, `claude_proj_doc_*`, or `claude_artifact_version_*` ID to the matching metadata endpoint in [Retrieve files and artifacts](https://platform.claude.com/docs/en/manage-claude/compliance-content-data#retrieve-files-and-artifacts), using a Compliance Access Key with the `read:compliance_user_data` scope. You cannot look up a name or title after the file, document, or artifact is deleted, or when the activity has no such ID.
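To pick out the IDs worth looking up, you can match values on those prefixes. This sketch checks the activity's top-level fields, where type-specific fields such as `claude_file_id` appear; check the per-type field list in the API reference. The helper name is hypothetical.

```python
LOOKUP_PREFIXES = ("claude_file_", "claude_proj_doc_", "claude_artifact_version_")


# Hypothetical helper. Returns the IDs to pass to a metadata endpoint.
def lookup_ids(activity):
    return [
        value
        for field, value in activity.items()
        # Skip "type", whose value can start with "claude_file_".
        if field != "type"
        and isinstance(value, str)
        and value.startswith(LOOKUP_PREFIXES)
    ]
```

An empty list means the sketch found no ID to resolve. Because the lookup stops working after deletion, resolve names soon after you ingest the activity.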

<Note>
  **Build forward-compatible handlers.** Pass through unrecognized `type` and `actor.type` values, and ignore fields your handler does not expect, so your integration keeps working when new activity types ship.
</Note>
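A forward-compatible handler might look like the following sketch. It reads one identifying field for each known `actor.type` from the actor table and keeps the full record for everything else. The output shape and the choice of identifying field are assumptions.

```python
# Assumption: one identifying field chosen for each known actor type.
# anthropic_actor is absent because its email_address is always null.
ACTOR_LABEL_FIELD = {
    "user_actor": "user_id",
    "api_actor": "api_key_id",
    "admin_api_key_actor": "admin_api_key_id",
    "unauthenticated_user_actor": "unauthenticated_email_address",
    "system_actor": "service",
    "scim_directory_sync_actor": "directory_id",
}


# Hypothetical helper with an illustrative output shape.
def normalize(activity):
    actor = activity["actor"]
    # An unrecognized actor type yields no label instead of an error.
    field = ACTOR_LABEL_FIELD.get(actor["type"])
    return {
        "id": activity["id"],
        "created_at": activity["created_at"],
        "type": activity["type"],  # passed through without validation
        "actor_type": actor["type"],
        "actor_label": actor.get(field) if field else None,
        "raw": activity,  # keeps type-specific and unexpected fields
    }
```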

## Activities copied to each organization

Sign-ins, sign-outs, and some setting changes are recorded once for your [parent organization](https://platform.claude.com/docs/en/manage-claude/compliance-api#how-the-compliance-api-works). The feed also records a copy for each linked organization that the activity applies to. A [key restricted to one organization](https://platform.claude.com/docs/en/manage-claude/compliance-api-access#set-up-the-compliance-api) reads its organization’s copies.

The feed copies these activity types only:

| Activity | Types | Linked organizations that get a copy |
| ----- | ----- | ----- |
| Sign-in or sign-out | `sso_login_succeeded`, `magic_link_login_succeeded`, `social_login_succeeded`, `user_logged_out` | The member’s organizations |
| Failed sign-in | `sso_login_failed`, `magic_link_login_failed` | The organizations of the member with that email address |
| Security setting change | `org_sso_toggled`, `org_domain_sso_enforcement_updated`, `org_connector_domain_guard_updated`, `org_compliance_api_settings_updated` | Every organization that the setting applies to |

If a setting was changed from one organization’s settings page, that organization has the original activity instead of a copy.

The key you use determines whether a request returns copies:

* **Key for one organization:** The request returns that organization’s copies.
* **Key for the parent organization:** The request never returns copies, even when it filters by `organization_ids[]`. To read the original activities, leave out that filter.

A copy has its own `id`, and its `organization_id` is the organization it was copied to.
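Because the key selects between copies and originals, one request shape can serve both cases. This sketch builds a request for sign-ins and sign-outs with no `organization_ids[]` filter; the `sign_in_request` helper is hypothetical.

```python
from urllib.parse import urlencode
from urllib.request import Request

URL = "https://api.anthropic.com/v1/compliance/activities"
SIGN_IN_TYPES = [
    "sso_login_succeeded",
    "magic_link_login_succeeded",
    "social_login_succeeded",
    "user_logged_out",
]


# Hypothetical helper. Builds the request but does not send it.
def sign_in_request(api_key):
    # No organization_ids[] filter: a key for one organization gets its
    # copies, and a key for the parent organization gets the originals.
    query = urlencode([("activity_types[]", t) for t in SIGN_IN_TYPES], safe="[]")
    headers = {"x-api-key": api_key, "anthropic-version": "2026-10-21"}
    return Request(f"{URL}?{query}", headers=headers)
```

If you collect with both kinds of key, deduplicating on `id` does not merge a copy with its original, so store the two result sets separately to avoid counting a sign-in twice.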

The feed doesn’t backfill copies. Activities from before December 2026 have none.

## Activities that belong to an account

Some activities belong to a member’s account rather than to one organization, so their `organization_id` is `null`. The Activity Feed records them only for members whose email address is on a domain that your [parent organization](https://platform.claude.com/docs/en/manage-claude/compliance-api#how-the-compliance-api-works) has verified. These activities are:

* Sign-ins by email link or social login: `magic_link_login_succeeded`, `social_login_succeeded`
* Sign-outs: `user_logged_out`
* Account deletion: `account_deleted`
* Trusted devices: `trusted_device_enrolled`, `trusted_device_credential_rotated`, `trusted_device_revoked`
* Step-up verification: `step_up_authentication_succeeded`, `step_up_authentication_failed`, `step_up_credential_enrolled`
* Changes to personal settings: `claude_user_settings_updated`

Some `claude_user_settings_updated` activities have an `organization_id`. Those belong to that organization, and this section does not apply to them. SSO sign-in activities (`sso_login_*`) are not on this list.

Until about 17:00 UTC on November 13, 2026, the feed could also record these activities for members on other domains. Those activities stay in the feed.

Only a [key for the parent organization](https://platform.claude.com/docs/en/manage-claude/compliance-api-access#set-up-the-compliance-api) returns these activities. An organization with no parent organization does not receive them. A key for one linked organization returns [copies of sign-ins and sign-outs](https://platform.claude.com/docs/en/manage-claude/compliance-activity-feed#activities-copied-to-each-organization) instead.

To record these activities for members on other domains, verify those domains.

The feed returns placeholders for some details of these activities if they were recorded for a member on a domain you have not verified. The `ip_address` is `0.0.0.0` and the `user_agent` is `UNKNOWN`. In `claude_user_settings_updated`, each `previous_value` and `current_value` is `null`. Verifying the domain restores most of these details.
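To keep placeholders out of IP or device analysis, you can flag these activities on ingest. This sketch assumes the placeholder values appear in the `actor` object, where `ip_address` and `user_agent` are normally returned; the helper name is hypothetical.

```python
ACCOUNT_ACTIVITY_TYPES = frozenset({
    "magic_link_login_succeeded", "social_login_succeeded", "user_logged_out",
    "account_deleted", "trusted_device_enrolled",
    "trusted_device_credential_rotated", "trusted_device_revoked",
    "step_up_authentication_succeeded", "step_up_authentication_failed",
    "step_up_credential_enrolled", "claude_user_settings_updated",
})


# Hypothetical helper. True when an account activity shows placeholder details.
def has_placeholder_details(activity):
    # An activity with an organization_id belongs to that organization instead.
    if activity.get("organization_id") is not None:
        return False
    if activity["type"] not in ACCOUNT_ACTIVITY_TYPES:
        return False
    # Assumption: the placeholders are returned inside the actor object.
    actor = activity["actor"]
    return actor.get("ip_address") == "0.0.0.0" and actor.get("user_agent") == "UNKNOWN"
```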

<Warning>
  If your parent organization requires SSO, a newly verified domain requires it too, for the same products. Everyone with an email address on that domain, member or not, must then sign in with SSO, and anyone who is not set up in your identity provider cannot sign in.
</Warning>

To verify a domain, follow the **Verify your domain(s)** step in [Set up single sign-on (SSO)](https://support.claude.com/en/articles/13132885-set-up-single-sign-on-sso). Each subdomain counts separately: verifying `example.com` does not cover `eu.example.com`. Recording starts when you verify a domain, and the feed does not backfill earlier activity. The feed does not record these activities for members whose domain you cannot verify, such as `gmail.com`.
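To find coverage gaps, compare member email domains with your verified domains by exact match. This sketch assumes you supply both lists yourself and that domains compare case-insensitively; the helper name is hypothetical.

```python
# Hypothetical helper. Both arguments are lists that you supply.
def unverified_domains(member_emails, verified_domains):
    # Assumption: domains compare case-insensitively.
    verified = {domain.lower() for domain in verified_domains}
    # The domain is the text after the last "@" in each address.
    domains = {email.rsplit("@", 1)[1].lower() for email in member_emails}
    # Exact match only: example.com does not cover eu.example.com.
    return sorted(domains - verified)


gaps = unverified_domains(
    ["user@example.com", "user@eu.example.com", "user@gmail.com"],
    ["example.com"],
)
# gaps == ["eu.example.com", "gmail.com"]
```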

## Consent activities

The feed returns consent activities (`user_consent_recorded`, `user_consent_revoked`) only when they have an `organization_id`, regardless of when they were recorded.

## Microsoft Purview sensitivity labels (MIP labels)

The Activity Feed shows the sensitivity labels of files that members upload to a chat or project. See [Microsoft Purview sensitivity labels (MIP labels)](https://platform.claude.com/docs/en/manage-claude/compliance-content-data#sensitivity-labels).

## Next steps

<CardGroup cols={2}>
  <Card title="API reference" href="https://platform.claude.com/docs/en/api/compliance/activities/list">
    The full request and response schema for `GET /v1/compliance/activities`, including every supported `activity_types[]` value.
  </Card>

  <Card title="Retrieve and delete chats, files, and projects" href="https://platform.claude.com/docs/en/manage-claude/compliance-content-data">
    Query and delete the underlying content for activities you find in the feed (Compliance Access Key required).
  </Card>

  <Card title="Design your compliance integration" href="https://platform.claude.com/docs/en/manage-claude/compliance-integration-patterns">
    Choose a polling or batch consumption pattern and plan SIEM correlation.
  </Card>

  <Card title="Handle Compliance API errors" href="https://platform.claude.com/docs/en/manage-claude/compliance-errors">
    The full error catalog.
  </Card>
</CardGroup>