---
title: Retrieve and delete chats, files, and projects
url: https://platform.claude.com/docs/en/manage-claude/compliance-content-data
description: Access chat content, file attachments, and projects for claude.ai organizations through the Compliance API.
---

<Note>
  The endpoints on this page are available only to Claude Enterprise organizations. They retrieve and delete claude.ai chats, files, and projects; transcripts of sessions in apps such as Cowork and Claude Code are covered on [Retrieve session transcripts](https://platform.claude.com/docs/en/manage-claude/compliance-sessions). See [Set up the Compliance API](https://platform.claude.com/docs/en/manage-claude/compliance-api-access).
</Note>

<Check>
  **Required scope:** `read:compliance_user_data` on the Compliance Access Key. The delete endpoints also require `delete:compliance_user_data`.

  **Prerequisite:** None for listing chats organization-wide. To filter the chat list to specific users, you need user IDs from [List organization users](https://platform.claude.com/docs/en/manage-claude/compliance-org-data#list-organization-users). The other endpoints on this page take resource IDs directly.
</Check>

The endpoints on this page expose Claude Enterprise chat content, file uploads, projects, and project attachments to compliance reviewers. They support eDiscovery (electronic discovery) exports, data loss prevention (DLP) enforcement, and account-deletion responses.

Chat, file, and project content is retained for as long as your organization’s retention policy allows. When a user deletes a chat in claude.ai, its message content, attached files, tool-generated files, and artifacts are deleted with it, except as described in [Content that remains after a delete](https://platform.claude.com/docs/en/manage-claude/compliance-content-data#content-that-remains-after-a-delete). The Compliance API still lists the chat, with `deleted_at` populated and an empty `name`, and returns its messages without their content. Chats that have been hard-deleted (through the Compliance API itself, or after the organization’s retention window expires) are not retrievable.

Both scopes are granted only on Compliance Access Keys (`sk-ant-api01-...`) created in claude.ai; see [Set up the Compliance API](https://platform.claude.com/docs/en/manage-claude/compliance-api-access) to provision one. The `read:compliance_user_data` scope covers retrieval; `delete:compliance_user_data` is required only for the delete endpoints. The chat, file, project, and attachment endpoints are not available to Admin API keys (`sk-ant-admin01-...`); calls authenticated with an Admin API key return [403 Forbidden](https://platform.claude.com/docs/en/manage-claude/compliance-errors#403-forbidden).

Endpoints on this page use one of two pagination schemes, cursors or page tokens; see [Paginate results](https://platform.claude.com/docs/en/manage-claude/compliance-activity-feed#paginate-results) for the full reference. Each section notes which scheme applies.

## Retrieve chats and messages

Use [List chats](https://platform.claude.com/docs/en/api/compliance/apps/chats/list) to page through chat metadata, then [Get chat messages](https://platform.claude.com/docs/en/api/compliance/apps/chats/messages/list) to fetch the full message content of one chat.

These endpoints return chats in the unified Claude experience like any other chat: a chat that continues in a session in the cloud comes back as one chat. The work Claude does there appears in each message’s `content` as `tool_use` blocks (the tool’s `name` and `input`) and `tool_result` blocks (its output, matched by `tool_use_id`). A `tool_result` block can also hold [connector text kept in a file](https://platform.claude.com/docs/en/manage-claude/compliance-sessions#connector-text-in-files). For exceptions, see [What chat messages do not return](https://platform.claude.com/docs/en/manage-claude/compliance-content-data#what-chat-messages-do-not-return).
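
A reviewer usually wants each tool call next to its output. The following is a minimal sketch of that pairing, assuming each `tool_use` block carries an `id` that the result’s `tool_use_id` refers to (this page doesn’t name that field). The `pair_tool_calls` helper and the sample messages are hypothetical.

```python
def pair_tool_calls(messages):
    """Return (name, input, result block or None) for each tool call, in order."""
    # Messages of a deleted chat have no content, so fall back to an empty list.
    blocks = [block for message in messages for block in message.get("content") or []]
    results = {
        block["tool_use_id"]: block
        for block in blocks
        if block.get("type") == "tool_result"
    }
    # Assumption: a tool_use block has an "id" that matches tool_use_id.
    return [
        (block["name"], block["input"], results.get(block["id"]))
        for block in blocks
        if block.get("type") == "tool_use"
    ]


# Hypothetical messages, for illustration only.
messages = [
    {
        "role": "assistant",
        "content": [
            {"type": "tool_use", "id": "t1", "name": "search", "input": {"q": "q3"}},
            {"type": "tool_result", "tool_use_id": "t1"},
            {"type": "tool_use", "id": "t2", "name": "write", "input": {}},
        ],
    },
]
pairs = pair_tool_calls(messages)
```

The sketch indexes results across the whole chat, so it works whether a result sits in the same message as its call or in a later one. A call with no matching result pairs with `None`.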

The chat list endpoint defaults to organization-wide scope: omit `user_ids[]` to include every chat that your key covers. Add `order_by=updated_at` to sort by last update time. This combination is the recommended way to export chats and keep an export current, because one paginated loop picks up new chats, chats with new messages, and chats deleted in claude.ai for every user, without enumerating users first. The following request lists chats updated since a given date.

```bash cURL
curl --fail-with-body -sS -G \
  "https://api.anthropic.com/v1/compliance/apps/chats" \
  -H "x-api-key: $ANTHROPIC_COMPLIANCE_ACCESS_KEY" \
  -H "anthropic-version: 2026-10-21" \
  --data-urlencode "order_by=updated_at" \
  --data-urlencode "updated_at.gte=2025-06-01T00:00:00Z" \
  --data-urlencode "limit=100"
```

```json Response
{
  "data": [
    {
      "id": "claude_chat_01H5CWunD7RpVJ5bHa8RCkja",
      "name": "Product Requirements Discussion",
      "created_at": "2026-04-10T08:09:10Z",
      "updated_at": "2026-04-10T09:10:11Z",
      "deleted_at": null,
      "href": "https://claude.ai/chat/abcdef01-2345-6789-abcd-ef0123456789",
      "model": "claude-opus-5-6",
      "organization_uuid": "91012d09-e48b-438e-a489-1bebfd8fa6f9",
      "project_id": null,
      "user": {
        "id": "user_01WxYzAbCdEfGhJkMnPqRsTu",
        "email_address": "user@example.com"
      },
      "tags": {
        "cost_code": "CC-4410"
      }
    }
  ],
  "has_more": true,
  "first_id": "eyJrIjogInVwZGF0ZWRfYXQiLCAidCI6ICIyMDI2LTA0LTEwVDA5OjEwOjExKzAwOjAwIiwgImlkIjogImFiY2RlZjAxLS4uLiJ9",
  "last_id": "eyJrIjogInVwZGF0ZWRfYXQiLCAidCI6ICIyMDI2LTA0LTEwVDA5OjEwOjExKzAwOjAwIiwgImlkIjogImFiY2RlZjAxLS4uLiJ9"
}
```

Results sort ascending by the `order_by` field, oldest first, with ties broken by `id`. Pagination uses the standard `first_id`/`last_id`/`has_more` cursor fields described in [Paginate results](https://platform.claude.com/docs/en/manage-claude/compliance-activity-feed#paginate-results). To walk forward toward newer chats, pass the response’s `last_id` back as `after_id` on the next request.

That forward walk is also how you keep an export current across runs: persist the final page’s `last_id` and pass it as `after_id` on the next run. Because the list is ordered by `updated_at`, a chat reappears after your saved cursor when it receives a new message, is moved into or out of a project, or is deleted in claude.ai. Each incremental run therefore returns both brand-new chats and older chats that have since changed in one of those ways. Other edits, such as a rename, are not guaranteed to make a chat reappear. To handle reappearances, process results idempotently, keyed by chat `id`. A chat that comes back with `deleted_at` populated has no content left to fetch, so treat it as deleted rather than updated.
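
The following is a minimal sketch of one incremental run. The URL, headers, and response fields come from this page. The `fetch_chats` and `sync_chats` helpers and the in-memory `store` are hypothetical, and the sketch assumes `last_id` can be `null` on an empty page.

```python
import json
import os
import urllib.parse
import urllib.request

CHATS_URL = "https://api.anthropic.com/v1/compliance/apps/chats"


def fetch_chats(params):
    """Hypothetical helper: request one page of List chats."""
    request = urllib.request.Request(
        f"{CHATS_URL}?{urllib.parse.urlencode(params)}",
        headers={
            "x-api-key": os.environ["ANTHROPIC_COMPLIANCE_ACCESS_KEY"],
            "anthropic-version": "2026-10-21",
        },
    )
    with urllib.request.urlopen(request) as response:
        return json.load(response)


def sync_chats(fetch_page, store, cursor=None):
    """Upsert changed chats into store; return (new cursor, chat IDs to fetch)."""
    to_fetch = set()
    while True:
        params = {"order_by": "updated_at", "limit": 100}
        if cursor:
            params["after_id"] = cursor
        page = fetch_page(params)
        for chat in page["data"]:
            store[chat["id"]] = chat  # Keyed by id, so a reappearance overwrites.
            if chat["deleted_at"] is None:
                to_fetch.add(chat["id"])
            else:
                to_fetch.discard(chat["id"])  # Deleted: no content left to fetch.
        # Assumption: last_id can be null on an empty page; keep the old cursor then.
        cursor = page.get("last_id") or cursor
        if not page["has_more"]:
            return cursor, to_fetch
```

Call `sync_chats(fetch_chats, store, saved_cursor)`, fetch the messages for the returned IDs, and only then save the new cursor. If a run fails partway, the next run repeats work instead of skipping chats.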

A few constraints apply to these organization-wide queries:

* Cursors are opaque and bound to the sort key, so an `after_id` issued under one `order_by` value is rejected with a 400 error under the other.
* Time-filter bounds must match the sort key too: pair `updated_at.*` bounds with `order_by=updated_at`, and `created_at.*` bounds with the default `order_by=created_at`.
* Backward pagination with `before_id` is not supported.
* The `project_ids[]` filter is not available.

See [List chats](https://platform.claude.com/docs/en/api/compliance/apps/chats/list) for the full filter reference.
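
One way to avoid a sort-key mismatch is to derive the time bound from the sort key and to save each cursor together with the `order_by` value that issued it. The following is a minimal sketch; the `org_wide_params` helper and the `(order_by, cursor)` storage format are hypothetical client-side conventions, not part of the API.

```python
SORT_KEYS = ("created_at", "updated_at")


def org_wide_params(order_by="created_at", since=None, saved_cursor=None, limit=100):
    """Hypothetical helper: build query parameters for an organization-wide list."""
    if order_by not in SORT_KEYS:
        raise ValueError(f"unsupported sort key: {order_by}")
    params = {"order_by": order_by, "limit": limit}
    if since:
        # The bound is named after the sort key, so the two always match.
        params[f"{order_by}.gte"] = since
    if saved_cursor:
        # Assumption: the client stores cursors as (order_by, last_id) pairs.
        issued_under, after_id = saved_cursor
        if issued_under != order_by:
            raise ValueError(f"cursor was issued under order_by={issued_under}")
        params["after_id"] = after_id
    return params


params = org_wide_params("updated_at", since="2025-06-01T00:00:00Z")
```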

To scope the list to specific users instead (for example, a legal hold on named custodians), pass 1–10 `user_ids[]` values. Obtain the IDs from [List organization users](https://platform.claude.com/docs/en/manage-claude/compliance-org-data#list-organization-users). User-filtered queries always sort by `created_at` (passing `order_by=updated_at` returns a 400 error) and support both `after_id` and `before_id`. Filtering by `project_ids[]` is available only in this user-filtered form.

Combining `user_ids[]` with any `updated_at.*` bound is deprecated and will be rejected with a 400 error after September 22, 2026. To keep a custodian set current by update time, run the organization-wide `order_by=updated_at` walk without `user_ids[]` and select the custodians’ chats from its results. Keep the user-filtered listing for `created_at`-ordered exports. The following request lists one user’s chats created since a given date.

```bash cURL
curl --fail-with-body -sS -G \
  "https://api.anthropic.com/v1/compliance/apps/chats" \
  -H "x-api-key: $ANTHROPIC_COMPLIANCE_ACCESS_KEY" \
  -H "anthropic-version: 2026-10-21" \
  --data-urlencode "user_ids[]=user_01WxYzAbCdEfGhJkMnPqRsTu" \
  --data-urlencode "created_at.gte=2025-06-01T00:00:00Z" \
  --data-urlencode "limit=100"
```
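
For the update-time case, the custodian filter runs on the client, against each page of the organization-wide `order_by=updated_at` walk. The following is a minimal sketch; the `select_custodian_chats` helper and the sample page are hypothetical.

```python
def select_custodian_chats(page, custodian_ids):
    """Hypothetical helper: return (custodians' chats, cursor for the next page)."""
    wanted = set(custodian_ids)
    matches = [
        chat
        for chat in page["data"]
        # Defensive assumption: tolerate a missing or null "user" object.
        if (chat.get("user") or {}).get("id") in wanted
    ]
    # The cursor comes from the unfiltered page, even when nothing matched.
    return matches, page["last_id"]


# Hypothetical page, for illustration only.
page = {
    "data": [
        {"id": "chat_1", "user": {"id": "user_a"}},
        {"id": "chat_2", "user": {"id": "user_b"}},
    ],
    "has_more": True,
    "last_id": "cursor_1",
}
matches, cursor = select_custodian_chats(page, ["user_b"])
```

Because the filter never reaches the API, the limit of 10 `user_ids[]` values doesn’t apply to the custodian set.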

The list response carries chat metadata only. To fetch the chat content, attached files, and inline artifacts (structured documents Claude generates inside a chat), call the messages endpoint for each chat ID:

```bash cURL
curl --fail-with-body -sS \
  "https://api.anthropic.com/v1/compliance/apps/chats/claude_chat_01H5CWunD7RpVJ5bHa8RCkja/messages" \
  -H "x-api-key: $ANTHROPIC_COMPLIANCE_ACCESS_KEY" \
  -H "anthropic-version: 2026-10-21"
```

The messages endpoint returns the chat’s metadata plus a `chat_messages` array sorted by `created_at`. When `limit` is omitted, the full message set is returned in one response; pass `limit`, `after_id`, or `before_id` to page through very long chats. The endpoint also accepts `created_at.*` and `updated_at.*` range bounds (`gt`, `gte`, `lt`, `lte`) and an `order` parameter (`asc` or `desc`). See [Get chat messages](https://platform.claude.com/docs/en/api/compliance/apps/chats/messages/list) for the full parameter list.

For user messages, `created_at` is when the message was sent; for assistant messages, it is when Claude finished generating the message. Each message carries its text content and, when present, any uploaded files (typically on user messages), any tool-generated files, and any artifacts the assistant produced or updated (typically on assistant messages):

```json Response
{
  "id": "claude_chat_01H5CWunD7RpVJ5bHa8RCkja",
  "name": "Product Requirements Discussion",
  "created_at": "2026-04-10T08:09:10Z",
  "updated_at": "2026-04-10T09:10:11Z",
  "deleted_at": null,
  "href": "https://claude.ai/chat/abcdef01-2345-6789-abcd-ef0123456789",
  "model": "claude-opus-5-6",
  "organization_uuid": "91012d09-e48b-438e-a489-1bebfd8fa6f9",
  "project_id": null,
  "user": {
    "id": "user_01WxYzAbCdEfGhJkMnPqRsTu",
    "email_address": "user@example.com"
  },
  "tags": {
    "cost_code": "CC-4410"
  },
  "chat_messages": [
    {
      "id": "claude_chat_msg_01VnBPkLmtj7YdW5QrXKEA8c",
      "role": "user",
      "created_at": "2026-04-10T08:09:10Z",
      "content": [
        {
          "type": "text",
          "text": "Can you help me draft requirements for our new dashboard feature?"
        }
      ],
      "files": [
        {
          "id": "claude_file_01UaT9wBcDfGhJkLmNpQrSv7",
          "filename": "dashboard_mockup_v1.pdf",
          "mime_type": "application/pdf",
          "size_bytes": 482133,
          "md5": "56367e4d2705cc9c025ad07424e944f0",
          "created_at": "2026-04-10T08:09:10Z"
        }
      ]
    },
    {
      "id": "claude_chat_msg_01M8tFcHwbQ2kY6NpEjRZv4D",
      "role": "assistant",
      "created_at": "2026-04-10T08:09:11Z",
      "content": [
        {
          "type": "text",
          "text": "I'd be happy to help you draft requirements for your dashboard feature..."
        }
      ],
      "generated_files": [
        {
          "id": "claude_gen_file_01TbR8wAcCeFhJkLnPqStUvX",
          "filename": "requirements_summary.csv",
          "mime_type": "text/csv",
          "size_bytes": 2048,
          "md5": "89968669461d95416549937168269d6b"
        },
        {
          "id": "claude_file_01Qm7RzKdTgWnYbVx3HcLpE5",
          "filename": "requirements_tracker.xlsx",
          "mime_type": "application/vnd.openxmlformats-officedocument.spreadsheetml.sheet",
          "size_bytes": 18432,
          "md5": "5ccf4e7dd3bdfa729883d6764631ac60"
        }
      ],
      "artifacts": [
        {
          "id": "claude_artifact_01HqRsTuVwXyZa2BcDeFgH4J",
          "version_id": "claude_artifact_version_01KmNpQrSt3UvWxYz5AbCdEfG",
          "title": "Dashboard Requirements Draft",
          "artifact_type": "text/markdown"
        }
      ]
    }
  ],
  "has_more": false,
  "first_id": "eyJtc2dfdXVpZCI6ICIwZjcwYjA2Ni0uLi4ifQ==",
  "last_id": "eyJtc2dfdXVpZCI6ICJhNGUwYjE3Mi0uLi4ifQ=="
}
```

Each message lists its files and artifacts in three arrays. Any of them can be `null`, although the preceding example omits the `null` ones.

* **`files`:** The files and text attachments (for example, PDFs, images, spreadsheets, documents, and pasted text) the user attached to the message, as claude.ai stored them. On an assistant message, `files` can also include files that Claude gave the user from a session in the cloud.
* **`generated_files`:** Files the assistant created during the conversation through tool use (for example, PDFs, spreadsheets, or slide decks).
* **`artifacts`:** Versioned documents (for example, code or Markdown) the assistant generated or updated in its response. An artifact can be revised across multiple assistant turns in the same chat. Each revision appears as a new `version_id` under the same artifact `id`.

An artifact that Claude creates in a chat can instead be a code artifact (ID prefix `cart_`). Code artifacts are not in `artifacts`. [List code artifacts](https://platform.claude.com/docs/en/api/compliance/apps/code/artifacts/list) returns them, but does not identify the chat that each one came from.

A report from Claude’s Research feature can also be missing from `artifacts`. Its text is in the message’s `content` instead.

To download an entry, pass its `id` (or `version_id` for artifacts) to the content endpoint for its array in [Retrieve files and artifacts](https://platform.claude.com/docs/en/manage-claude/compliance-content-data#retrieve-files-and-artifacts). When you download content or get metadata, treat IDs as opaque strings. Choose the endpoint by the array the ID came from, not by the ID’s prefix. The prefix matters only when you [delete files that Claude gave a user](https://platform.claude.com/docs/en/manage-claude/compliance-content-data#content-that-remains-after-a-delete).
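
The following is a minimal sketch that records each ID together with its source array, so a later step can pick the endpoint. The `list_downloads` helper is hypothetical; the IDs come from the sample response on this page.

```python
# The field to download by, for each array on a message.
DOWNLOAD_KEY = {"files": "id", "generated_files": "id", "artifacts": "version_id"}


def list_downloads(chat_messages):
    """Hypothetical helper: return (source array, ID to download) pairs."""
    return [
        (array, entry[key])
        for message in chat_messages
        for array, key in DOWNLOAD_KEY.items()
        # An array can be null or absent; treat both as empty.
        for entry in message.get(array) or []
    ]


message = {
    "files": None,
    "generated_files": [{"id": "claude_file_01Qm7RzKdTgWnYbVx3HcLpE5"}],
    "artifacts": [
        {
            "id": "claude_artifact_01HqRsTuVwXyZa2BcDeFgH4J",
            "version_id": "claude_artifact_version_01KmNpQrSt3UvWxYz5AbCdEfG",
        }
    ],
}
downloads = list_downloads([message])
```

The sample shows why the source array matters: the `generated_files` entry has a `claude_file_` prefix, the same prefix as an uploaded file, but it belongs to the generated-file endpoints.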

### Tags on a chat

Users can set tags, such as a cost code, on a chat that isn’t in a project. Tags are available to eligible Claude Enterprise organizations. To find out whether your organization is eligible, see [Track spend by cost code with project tags](https://support.claude.com/en/articles/18251257-track-spend-by-cost-code-with-project-tags) in the Claude Help Center.

[List chats](https://platform.claude.com/docs/en/api/compliance/apps/chats/list) and [Get chat messages](https://platform.claude.com/docs/en/api/compliance/apps/chats/messages/list) return a chat’s tags in a `tags` object. The object maps each tag’s key to the tag’s current value, such as `{"cost_code": "CC-4410"}`.

`tags` is never `null`: a chat with no tags has `{}`. A chat also has `{}` in cases such as these:

* The chat is in a project. `tags` never holds the [project’s tags](https://platform.claude.com/docs/en/manage-claude/compliance-content-data#tags-on-a-project). If the chat moves out of the project, `tags` holds the chat’s own tags again.
* The chat is deleted, so `deleted_at` is set.
* The chat’s organization isn’t eligible for tags.
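
An export that stores tags might not want these empty objects to overwrite values it already recorded. The following is a minimal sketch of one such policy; the `tags_to_store` helper and the policy itself are assumptions. It doesn’t detect the ineligible-organization case, because the sample chat objects on this page have no field that shows eligibility.

```python
def tags_to_store(chat, last_known_tags):
    """Hypothetical helper: choose which tags an export keeps for a chat."""
    # For a deleted chat or a chat in a project, {} says nothing about the
    # chat's own tags. Assumed policy: keep the values recorded earlier.
    if chat["deleted_at"] is not None or chat["project_id"] is not None:
        return last_known_tags
    # Otherwise take the response as current, including {} for no tags.
    return chat["tags"]


known = {"cost_code": "CC-4410"}
# Hypothetical chat that has moved into a project.
in_project = {"deleted_at": None, "project_id": "proj_1", "tags": {}}
kept = tags_to_store(in_project, known)
```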

If the API can’t read a chat’s tags, the request returns a 503 error. Retry the request with backoff, as [500 Internal Server Error](https://platform.claude.com/docs/en/manage-claude/compliance-errors#500-internal-server-error) describes. On List chats, one chat with unreadable tags fails the whole page of results.
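
The following is a minimal sketch of that retry, using exponential backoff with random jitter. The `with_backoff` helper, the attempt count, and the delays are assumptions, not documented values.

```python
import random
import time
import urllib.error


def with_backoff(send, attempts=5, base_delay=1.0, sleep=time.sleep):
    """Hypothetical helper: call send(), retrying on HTTP 503."""
    # Assumption: 5 attempts and a 1-second base delay are illustrative values.
    for attempt in range(attempts):
        try:
            return send()
        except urllib.error.HTTPError as error:
            if error.code != 503 or attempt == attempts - 1:
                raise  # Not retryable here, or out of attempts.
            # Double the wait each time and add jitter to spread out retries.
            sleep(base_delay * 2**attempt + random.uniform(0, base_delay))
```

Wrap each page request and leave the cursor unchanged between attempts, so a retry asks for the page that failed.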

A tag change might not change a chat’s `updated_at`, so an export that you keep current by `updated_at` can miss the tag change. To follow tag changes, read the `claude_chat_tags_updated` activity in the [Activity Feed](https://platform.claude.com/docs/en/manage-claude/compliance-activity-feed). This activity has the following limits:

* The activity lists the IDs (ID prefix `tkey_`) of the tag keys that changed, never a tag key’s text or a value. To read a tag key’s text, [get the tag key by its ID](https://platform.claude.com/docs/en/manage-claude/project-tags/rules-and-limits#endpoints) with an Enterprise Admin API key that has the [`read:project_tags` scope](https://platform.claude.com/docs/en/manage-claude/enterprise-admin-api-key-scopes#admin-api-project-tags).
* Moving the chat into or out of a project doesn’t record the activity.

Users can also set tags on a session. See [Tags on a local session](https://platform.claude.com/docs/en/manage-claude/compliance-sessions#tags-on-a-local-session) and [Tags on a remote session](https://platform.claude.com/docs/en/manage-claude/compliance-sessions#tags-on-a-remote-session).

### What chat messages do not return

When a chat continues in a session in the cloud, [Get chat messages](https://platform.claude.com/docs/en/api/compliance/apps/chats/messages/list) does not return everything that occurs in the session:

* **Files that Claude does not give the user:** Some files stay in the session, such as intermediate files that a script writes. They are not in `files` or `generated_files`, and no endpoint downloads them.
* **Subagent tool calls:** When Claude delegates work to a subagent, the chat includes the delegation, its result, and the files and artifacts the subagent creates or sends. The subagent’s other tool calls, including connector and web calls, are in the [remote session transcript](https://platform.claude.com/docs/en/manage-claude/compliance-sessions#retrieve-a-remote-session-transcript), where they are not marked as a subagent’s. Calls inside a skill or another subagent that a subagent runs are not always returned.
* **Network connections:** No endpoint lists the network connections that the session attempts. Network activity is visible only through the tool calls and results that the endpoints return.

## Retrieve files and artifacts

Files and artifacts are downloaded by ID. They aren’t listed independently, except for the artifacts returned by [List code artifacts](https://platform.claude.com/docs/en/api/compliance/apps/code/artifacts/list), such as Claude Docs documents (see the end of this section). All other IDs come from the chat messages endpoint in [Retrieve chats and messages](https://platform.claude.com/docs/en/manage-claude/compliance-content-data#retrieve-chats-and-messages) (the `files`, `generated_files`, and `artifacts` arrays on each message) or, for project-level uploads, from the [project attachments endpoint](https://platform.claude.com/docs/en/manage-claude/compliance-content-data#retrieve-projects-and-attachments).

Choose the endpoint by where the ID came from and the data you need. The two endpoints listed for `generated_files` accept every ID in that array.

| You have | You want | Use this endpoint |
| ----- | ----- | ----- |
| An ID from `files`, or a `project_file` attachment’s ID | The file’s content | [Download file content](https://platform.claude.com/docs/en/api/compliance/apps/chats/files/download) |
| An ID from `files`, or a `project_file` attachment’s ID | The file’s metadata only | [Get file metadata](https://platform.claude.com/docs/en/api/compliance/apps/chats/files/retrieve) |
| An ID from `generated_files` | The file’s content | [Download a Claude-generated file](https://platform.claude.com/docs/en/api/compliance/apps/chats/generated_files/download) |
| An ID from `generated_files` | The file’s metadata only | [Get generated-file metadata](https://platform.claude.com/docs/en/api/compliance/apps/chats/generated_files/retrieve) |
| A `version_id` from `artifacts` | One artifact version’s text | [Download artifact content](https://platform.claude.com/docs/en/api/compliance/apps/artifacts/download) |
| A `version_id` from `artifacts` | The artifact version’s metadata only | [Get artifact metadata](https://platform.claude.com/docs/en/api/compliance/apps/artifacts/retrieve) |
| A `project_doc` attachment’s ID | The document’s plain-text content | [Get project document content](https://platform.claude.com/docs/en/api/compliance/apps/projects/documents/retrieve) |
| A `project_doc` attachment’s ID | The document’s metadata only | [Get project document metadata](https://platform.claude.com/docs/en/api/compliance/apps/projects/documents/metadata) |

The file content endpoint streams the content that claude.ai stored for the file as a chunked binary response. That content is not always identical to the file the user uploaded. Images can be served as a processed copy rather than the uploaded bytes. Some documents attached to chats (for example, Word files, PowerPoint files, and some PDFs) are stored as the text claude.ai extracted from them. For these documents, the endpoint returns the extracted text under the original file name, and the original document is not available through the Compliance API.

The `size_bytes` and `md5` fields describe the stored content rather than the uploaded file. The file name and `mime_type` can still name the uploaded document’s format. Identify a file’s format from the returned bytes, not from its name or declared type.
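
One common way to identify a format is to check the leading bytes (the file signature). The following is a minimal sketch that covers a few formats. The `sniff_format` helper is hypothetical.

```python
SIGNATURES = (
    (b"%PDF-", "pdf"),
    (b"\x89PNG\r\n\x1a\n", "png"),
    (b"\xff\xd8\xff", "jpeg"),
    (b"PK\x03\x04", "zip"),  # Also .docx, .pptx, and .xlsx, which are ZIP containers.
)


def sniff_format(body):
    """Hypothetical helper: guess a format from the downloaded bytes."""
    for signature, name in SIGNATURES:
        if body.startswith(signature):
            return name
    try:
        body.decode("utf-8")
    except UnicodeDecodeError:
        return "unknown"
    return "text"
```

A file named `report.docx` whose bytes come back as `text` rather than `zip` was likely stored as extracted text.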

The file content response carries these headers:

* `Content-Disposition: attachment; filename*=utf-8''<percent-encoded filename>` carries the file name in RFC 5987 extended form. The extended form is used for every file name, not only non-ASCII ones.
* `Content-Type` carries the MIME type recorded for the stored content, which for a document stored as extracted text can still name the original document format.
* `Content-MD5` carries the MD5 digest of the served bytes, base64-encoded as specified in RFC 1864.
* `Transfer-Encoding: chunked` is always set.
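
`Content-MD5` lets you check a download as it streams. The following is a minimal sketch; the `digest_forms` helper is hypothetical, and it assumes the `md5` metadata field is a lowercase hex digest, as the sample responses suggest.

```python
import base64
import hashlib


def digest_forms(chunks):
    """Hypothetical helper: return (base64, hex) MD5 digests of streamed chunks."""
    md5 = hashlib.md5()
    for chunk in chunks:
        md5.update(chunk)  # Hash incrementally instead of buffering the whole file.
    # Content-MD5 is base64 of the 16 raw digest bytes, not of the hex string.
    header_form = base64.b64encode(md5.digest()).decode("ascii")
    # Assumption: the md5 metadata field uses lowercase hex.
    return header_form, md5.hexdigest()


header_form, hex_form = digest_forms([b"hel", b"lo"])
```

Compare the first value with the `Content-MD5` header and the second with the `md5` field. An MD5 match detects transfer corruption; it doesn’t prove the content wasn’t deliberately altered.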

The following request downloads a file listed in `files`. For an ID from `generated_files`, replace `files` in the path with `generated-files`.

```bash cURL
curl --fail-with-body -sS \
  "https://api.anthropic.com/v1/compliance/apps/chats/files/claude_file_01UaT9wBcDfGhJkLmNpQrSv7/content" \
  -H "x-api-key: $ANTHROPIC_COMPLIANCE_ACCESS_KEY" \
  -H "anthropic-version: 2026-10-21" \
  --output "dashboard_mockup_v1.pdf"
```

In curl, the `--remote-header-name` (`-J`) option, which normally saves a download under the `Content-Disposition` file name, does not read the `filename*` form, so name the saved file yourself with `--output`. In a script, take the name from the file’s `filename` field in the chat messages or [Get file metadata](https://platform.claude.com/docs/en/api/compliance/apps/chats/files/retrieve) response, or decode `filename*`. Either way, treat it as untrusted before using it as an output path:

* Keep only the base name.
* Allow only characters that are safe on your filesystem.
* Refuse names that begin with `-` or `.`.
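
These rules can be sketched as follows, together with decoding `filename*`. The helper names are hypothetical, and the allowed character set is an assumption to adjust for your filesystem.

```python
import re
import urllib.parse


def filename_from_header(content_disposition):
    """Hypothetical helper: decode the RFC 5987 filename* value, or return None."""
    match = re.search(r"filename\*=utf-8''([^;]+)", content_disposition, re.IGNORECASE)
    return urllib.parse.unquote(match.group(1)) if match else None


def safe_filename(name):
    """Hypothetical helper: reduce an untrusted name to a safe base name."""
    # Keep only the base name, treating both slash styles as separators.
    base = name.replace("\\", "/").rsplit("/", 1)[-1]
    # Assumption: ASCII letters, digits, ".", "_", and "-" are safe here.
    base = re.sub(r"[^A-Za-z0-9._-]", "_", base)
    if not base or base.startswith(("-", ".")):
        raise ValueError(f"refusing file name: {name!r}")
    return base


name = filename_from_header("attachment; filename*=utf-8''..%2F..%2Fq3%20plan.pdf")
print(safe_filename(name))  # q3_plan.pdf
```

Decode before sanitizing, because a percent-encoded separator such as `%2F` becomes a slash only after decoding. Different names can sanitize to the same result, so consider saving each file in a directory named after its ID.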

Unlike the file content endpoint, the artifact content endpoint returns a JSON object. Pass the `version_id` from one of the entries in an assistant message’s `artifacts` array, not the artifact’s stable `id`; each new version of an artifact has its own `version_id`. The response’s `content` field holds exactly that version’s text, and its `title` and `artifact_type` fields describe the artifact. [Get artifact metadata](https://platform.claude.com/docs/en/api/compliance/apps/artifacts/retrieve) computes `size_bytes` and `md5` over the UTF-8 encoding of that text, so compare them with the `content` value rather than the whole response body.
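
The following is a minimal sketch of that comparison. The `artifact_matches` helper is hypothetical, and it assumes `md5` is a lowercase hex digest.

```python
import hashlib


def artifact_matches(artifact, metadata):
    """Hypothetical helper: check parsed artifact content against its metadata."""
    # Hash the UTF-8 bytes of the content value, not the raw response body.
    data = artifact["content"].encode("utf-8")
    # Assumption: md5 is a lowercase hex digest.
    return (
        len(data) == metadata["size_bytes"]
        and hashlib.md5(data).hexdigest() == metadata["md5"]
    )
```

Compare the byte length, not the character count: `café` has four characters but is five bytes in UTF-8.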

Claude Docs documents are listed separately, by [List code artifacts](https://platform.claude.com/docs/en/api/compliance/apps/code/artifacts/list), with `artifact_type` set to `claude_docs`. A document’s `versions` list is empty and its `published_version_id` is `null`. To download a document’s current text, call `GET /v1/compliance/apps/code/artifacts/{artifact_id}/content?multi_file_format=zip`. It returns a ZIP archive with one Word (.docx) file for each tab that holds text. Comments, uploaded files, and edit history aren’t included. Downloading Claude Docs through the Compliance API is in beta.
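
The following is a minimal sketch that builds the download URL for a Claude Docs document and reads the Word files from the returned archive. The helper names are hypothetical.

```python
import io
import urllib.parse
import zipfile

ARTIFACTS_URL = "https://api.anthropic.com/v1/compliance/apps/code/artifacts"


def docs_download_url(artifact_id):
    """Hypothetical helper: build the ZIP download URL for a Claude Docs document."""
    return (
        f"{ARTIFACTS_URL}/{urllib.parse.quote(artifact_id, safe='')}"
        "/content?multi_file_format=zip"
    )


def read_tabs(zip_bytes):
    """Hypothetical helper: map each .docx member name to its bytes."""
    with zipfile.ZipFile(io.BytesIO(zip_bytes)) as archive:
        return {
            member: archive.read(member)
            for member in archive.namelist()
            if member.lower().endswith(".docx")
        }
```

The sketch reads members into memory instead of extracting them. Treat member names as untrusted, like any other file name, before writing them to disk.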

### Microsoft Purview sensitivity labels (MIP labels)

Organizations use Microsoft Purview Information Protection to classify files with [sensitivity labels](https://learn.microsoft.com/purview/sensitivity-labels) (MIP labels), such as Confidential. The Compliance API shows the sensitivity labels of Word, Excel, PowerPoint, and PDF files that members upload to a chat or project. Anthropic reads the labels from the file itself, so you don’t need to set up anything in Microsoft Purview.

The following places in the Compliance API can return the sensitivity labels that a file had at upload:

* [Get file metadata](https://platform.claude.com/docs/en/api/compliance/apps/chats/files/retrieve), for files in chats
* The `files` entries of [Get chat messages](https://platform.claude.com/docs/en/api/compliance/apps/chats/messages/list)
* `claude_file_uploaded`, `claude_project_file_uploaded`, and `claude_project_document_uploaded` activities in the [Activity Feed](https://platform.claude.com/docs/en/manage-claude/compliance-activity-feed)

Labels are in beta for Claude Enterprise organizations, and there is no setting to turn on. Some organizations, such as those on a HIPAA-ready Enterprise plan or with zero data retention, don’t receive labels.

Some content that reaches Claude only as text has no labels in these places. Examples include:

* Text from [Claude connectors](https://claude.com/docs/connectors/getting-started)
* Word and PowerPoint files in a project on claude.ai
* Word and PowerPoint files in a chat with [code execution](https://support.claude.com/en/articles/12111783-create-and-edit-files-with-claude) off

Each place that returns labels can include a `purview_sensitivity_labels` field:

```json
{
  "purview_sensitivity_labels": {
    "type": "found",
    "labels": [
      {
        "label_id": "1e5447a7-0548-4856-b1af-4c253c3ad016",
        "entra_tenant_id": "f44a5b26-9898-45b5-9cf1-e62a1a758d3c",
        "set_at": "2026-09-30T14:02:11Z",
        "has_protection": false
      }
    ]
  }
}
```

The `type` field says whether Anthropic read the labels:

| `type` | What it means |
| ----- | ----- |
| `found` | `labels` lists up to 16 labels that Anthropic found. The list can be empty or incomplete. |
| `unreadable` | Anthropic couldn’t read a label, for example from a damaged, password-protected, or older-format Office file. |
| `not_applicable` | Anthropic doesn’t read labels from this kind of file, such as an image. |
| `not_checked` | Anthropic didn’t read the labels, as with files over 30 MiB, or the read didn’t finish. |
| No field, or `null` | Anthropic recorded no answer. Causes include an organization that doesn’t get labels, an upload from before labels were on, and some ways of adding a file. |

Treat a `type` that isn’t in this table as `not_checked`.
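
The table can be sketched as a small normalization step. The `label_status` helper and the `no_answer` value are hypothetical; the API doesn’t return `no_answer`.

```python
KNOWN_TYPES = {"found", "unreadable", "not_applicable", "not_checked"}


def label_status(record):
    """Hypothetical helper: return (status, label IDs) for a file or activity."""
    field = record.get("purview_sensitivity_labels")
    if field is None:
        # "no_answer" is a client-side placeholder for an absent or null field.
        return "no_answer", []
    # Treat an unrecognized type as not_checked.
    status = field["type"] if field["type"] in KNOWN_TYPES else "not_checked"
    labels = (field.get("labels") or []) if status == "found" else []
    return status, [label["label_id"] for label in labels]
```

Keep the status next to the IDs. An empty ID list alone doesn’t show that a file is unlabeled, because only `found` with an empty `labels` means that the file had no label.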

In file metadata and chat messages, `purview_sensitivity_labels` is always absent or `null` for project files. A file without the field can still have a label, and the Activity Feed might show it.

Each entry in `labels` has `label_id`, the label’s GUID. The other fields can be `null` or absent. Anyone who can edit the file can change or remove these values before upload. For field descriptions, see [Get file metadata](https://platform.claude.com/docs/en/api/compliance/apps/chats/files/retrieve).

An entry in `labels` can include `label_name`, the label name stored in the file. File metadata and chat messages can return it, but the Activity Feed doesn’t. Files uploaded before December 9, 2026, have no `label_name`, and some newer files don’t store one.

`label_name` can differ from the label’s display name in Microsoft Purview. To map each `label_id` to its display name, [list your labels in Microsoft Purview](https://learn.microsoft.com/purview/create-sensitivity-labels).
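
The following is a minimal sketch of that mapping, assuming you export your labels from Microsoft Purview into a dictionary of GUIDs and display names. The `display_name` helper, its fallback order, and the sample display name are hypothetical.

```python
def display_name(label, purview_names):
    """Hypothetical helper: return (name, source) for one entry in labels."""
    # Assumption: purview_names is keyed by lowercase GUID.
    name = purview_names.get(label["label_id"].lower())
    if name:
        return name, "purview"
    if label.get("label_name"):
        return label["label_name"], "file"  # Stored in the file, so editable.
    return label["label_id"], "id_only"


# Hypothetical export from Microsoft Purview.
purview_names = {"1e5447a7-0548-4856-b1af-4c253c3ad016": "Confidential"}
label = {"label_id": "1e5447a7-0548-4856-b1af-4c253c3ad016"}
result = display_name(label, purview_names)
```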

To allow or deny uploads by label, see [label checks in Inference hooks](https://platform.claude.com/docs/en/manage-claude/inference-hooks-configuration#check-labels-only).

## Retrieve projects and attachments

Projects bundle related chats together with custom instructions, knowledge base content, and attached files or text documents. The Compliance API exposes project metadata, project details, and the list of attachments belonging to a project.

* [List projects](https://platform.claude.com/docs/en/api/compliance/apps/projects/list)
* [Get project details](https://platform.claude.com/docs/en/api/compliance/apps/projects/retrieve)
* [List project attachments](https://platform.claude.com/docs/en/api/compliance/apps/projects/attachments/list)
* [Get project document content](https://platform.claude.com/docs/en/api/compliance/apps/projects/documents/retrieve)

The same endpoints also return projects in the new projects experience, in which Claude runs the work in [remote sessions](https://platform.claude.com/docs/en/manage-claude/compliance-sessions#retrieve-remote-sessions). See [The new projects experience](https://platform.claude.com/docs/en/manage-claude/compliance-content-data#the-new-projects-experience) for how they differ.

Project results are sorted by creation date ascending. Attachment results are sorted by `created_at` ascending, with ties broken by `id`. For a project in the new projects experience, attachment results are sorted by file path instead of `created_at`.

Project list and attachment list responses paginate with an opaque `next_page` page token instead of the `first_id`/`last_id` cursors used by chats and the Activity Feed. Pass the token back as the `page` query parameter on the next request. A page of either list can hold fewer entries than `limit`, or none, even when `has_more` is `true`. Keep paginating until `has_more` is `false`.
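
The following is a minimal sketch of the page-token loop. The `iterate_pages` helper, the `fetch_page` callable that sends the request, and the sample pages are hypothetical.

```python
def iterate_pages(fetch_page):
    """Hypothetical helper: yield every entry of a project or attachment list."""
    # Assumption: fetch_page(params) sends the request and returns parsed JSON.
    params = {}
    while True:
        page = fetch_page(params)
        yield from page["data"]
        # Stop on has_more only. A short or empty page is not the end.
        if not page["has_more"]:
            return
        params = {"page": page["next_page"]}


# Hypothetical pages keyed by page token; the middle page is empty.
pages = {
    None: {"data": [{"id": "a"}], "has_more": True, "next_page": "p2"},
    "p2": {"data": [], "has_more": True, "next_page": "p3"},
    "p3": {"data": [{"id": "b"}], "has_more": False, "next_page": None},
}
ids = [entry["id"] for entry in iterate_pages(lambda p: pages[p.get("page")])]
print(ids)  # ['a', 'b']
```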

### Tags on a project

[Get project details](https://platform.claude.com/docs/en/api/compliance/apps/projects/retrieve) returns the project’s tags in a `tags` object. [List projects](https://platform.claude.com/docs/en/api/compliance/apps/projects/list) doesn’t return tags.

A project’s `tags` object works like a [chat’s `tags` object](https://platform.claude.com/docs/en/manage-claude/compliance-content-data#tags-on-a-chat). The object is never `null`. It’s `{}` in cases such as a deleted project or an organization that isn’t eligible for tags. The request returns a 503 error if the API can’t read the tags. A tag change might not change `updated_at`.

To follow tag changes, read the `claude_project_tags_updated` activity in the [Activity Feed](https://platform.claude.com/docs/en/manage-claude/compliance-activity-feed). The activity lists the IDs of the tag keys that changed, never a tag key’s text or a value. To read a tag key’s text, see [Tags on a chat](https://platform.claude.com/docs/en/manage-claude/compliance-content-data#tags-on-a-chat).

### Project files versus project documents

A project attachment has one of two shapes. The `type` field on each entry says which one.

| `type` | What it holds | ID prefix | Content endpoint |
| ----- | ----- | ----- | ----- |
| `project_file` | A file upload, such as a PDF, image, or spreadsheet | `claude_file_`, or `claude_proj_file_` in the new projects experience | [Download file content](https://platform.claude.com/docs/en/api/compliance/apps/chats/files/download) |
| `project_doc` | A plain-text document (always `text/plain`). This includes a document, such as a Word file, that claude.ai converts to text when it is added to a project. | `claude_proj_doc_` | [Get project document content](https://platform.claude.com/docs/en/api/compliance/apps/projects/documents/retrieve) |

A consumer that walks the attachment list must branch on `type` and call the matching content endpoint for each entry. The following request lists one page of attachments; paginate by passing `next_page` back as the `page` parameter until `has_more` is `false`.

```bash cURL
curl --fail-with-body -sS -G \
  "https://api.anthropic.com/v1/compliance/apps/projects/claude_proj_01KGp4eZNug9ri4kE35RSppq/attachments" \
  -H "x-api-key: $ANTHROPIC_COMPLIANCE_ACCESS_KEY" \
  -H "anthropic-version: 2026-10-21"
```

```json Response
{
  "data": [
    {
      "id": "claude_file_01UaT9wBcDfGhJkLmNpQrSv7",
      "created_at": "2026-04-10T08:09:10Z",
      "filename": "dashboard_mockup_v1.pdf",
      "mime_type": "application/pdf",
      "size_bytes": 482133,
      "md5": "56367e4d2705cc9c025ad07424e944f0",
      "type": "project_file"
    },
    {
      "id": "claude_proj_doc_01YnT8sBcWvUtXzQpMkRfDgH",
      "created_at": "2026-04-10T08:09:11Z",
      "filename": "requirements.md",
      "mime_type": "text/plain",
      "type": "project_doc"
    }
  ],
  "has_more": false,
  "next_page": null
}
```
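
The following sketch combines pagination with the branch on `type`. Both helper names are hypothetical and the loop needs `jq`.

```bash
# Hypothetical helper: prints "<type> <id>" for every attachment, across all pages.
walk_attachments() {
  local project_id="$1" page="" body
  while :; do
    # The page parameter is sent only after the first request.
    body=$(curl --fail-with-body -sS -G \
      "https://api.anthropic.com/v1/compliance/apps/projects/$project_id/attachments" \
      ${page:+--data-urlencode "page=$page"} \
      -H "x-api-key: $ANTHROPIC_COMPLIANCE_ACCESS_KEY" \
      -H "anthropic-version: 2026-10-21") || return 1
    printf '%s\n' "$body" | jq -r '.data[] | "\(.type) \(.id)"'
    [ "$(printf '%s\n' "$body" | jq -r '.has_more')" = "true" ] || break
    page=$(printf '%s\n' "$body" | jq -r '.next_page')
  done
}

# Hypothetical helper: maps an attachment type and ID to the name of its content endpoint.
content_endpoint() {
  case "$1" in
    project_file) echo "$2: Download file content" ;;
    project_doc) echo "$2: Get project document content" ;;
    *) echo "unknown attachment type: $1" >&2; return 1 ;;
  esac
}
```

To print the endpoint for each attachment, run `walk_attachments "$PROJECT_ID" | while read -r type id; do content_endpoint "$type" "$id"; done`. An unknown `type` is reported on stderr, so the export does not skip it silently.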

### The new projects experience

In the new projects experience, a project is one ongoing conversation in which Claude coordinates related work and starts a thread for each task. See [Let Claude coordinate ongoing work with Projects](https://code.claude.com/docs/en/claude-projects). A classic project, by contrast, bundles chats.

The project endpoints return both kinds in one list and with the same fields. `is_coordinated` says which kind a project is: `true` for a project in the new projects experience, `false` for a classic project.

A project in the new projects experience differs from a classic project as follows:

* **IDs:** Its ID starts with `chan_` instead of `claude_proj_`. Treat project IDs as opaque strings, and read `is_coordinated`, not the prefix, to tell the kinds apart. Every endpoint on this page that reads a project by ID accepts both forms.
* **Conversations:** It holds remote sessions instead of chats. Its `chats_count` counts those sessions, up to 5,000. To retrieve them, see [List a project’s sessions](https://platform.claude.com/docs/en/manage-claude/compliance-sessions#list-a-projects-sessions).
* **Files:** Each save of a file gives it a new ID, and the previous ID then returns 404. That 404 does not mean the file is gone. To get the current ID, call [List project attachments](https://platform.claude.com/docs/en/api/compliance/apps/projects/attachments/list) again.
* **Deleted projects:** When a user deletes a project in the new projects experience, the API stops returning the project and its files, and its sessions are deleted with it. See [Retention and deletion](https://platform.claude.com/docs/en/manage-claude/compliance-sessions#retention-and-deletion). A classic project that a user deletes stays listed, with `deleted_at` set.
* **Delete requests:** See [Delete a project or file in the new projects experience](https://platform.claude.com/docs/en/manage-claude/compliance-content-data#delete-a-project-or-file-in-the-new-projects-experience).
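
As a small illustration of reading `is_coordinated` instead of the ID prefix, the following sketch labels the project in a saved Get project details response by what it holds. The `describe_project` helper is hypothetical and needs `jq`.

```bash
# Hypothetical helper: reads a Get project details response on stdin and prints
# "<id> <sessions|chats> <count>" for the project.
describe_project() {
  # The session count stops at 5,000, so that value is marked as a lower bound.
  jq -r 'if .is_coordinated
      then "\(.id) sessions \(.chats_count)\(if .chats_count >= 5000 then "+" else "" end)"
      else "\(.id) chats \(.chats_count)"
      end'
}
```

Run it as `describe_project < project.json`, where `project.json` is a placeholder name for one saved response.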

## Delete content

<Warning>
  Every successful delete is permanent. There is no recovery window. A delete does not always remove all related content. See [Content that remains after a delete](https://platform.claude.com/docs/en/manage-claude/compliance-content-data#content-that-remains-after-a-delete).
</Warning>

The Compliance API has delete endpoints for chats, files, project documents, and entire projects. A chat deleted with Delete chat cannot be restored and no longer appears in list responses.

* [Delete chat](https://platform.claude.com/docs/en/api/compliance/apps/chats/delete): also deletes the chat’s messages and any files attached to those messages.
* [Delete file](https://platform.claude.com/docs/en/api/compliance/apps/chats/files/delete): deletes either a chat file or a project file.
* [Delete project document](https://platform.claude.com/docs/en/api/compliance/apps/projects/documents/delete): deletes a single project document by ID.
* [Delete project](https://platform.claude.com/docs/en/api/compliance/apps/projects/delete): for a classic project, see [Detach chats before deleting a project](https://platform.claude.com/docs/en/manage-claude/compliance-content-data#detach-chats-before-deleting-a-project). For a project in the new projects experience, see [Delete a project or file in the new projects experience](https://platform.claude.com/docs/en/manage-claude/compliance-content-data#delete-a-project-or-file-in-the-new-projects-experience).

For a chat in the unified Claude experience, [Delete chat](https://platform.claude.com/docs/en/api/compliance/apps/chats/delete) also deletes the sessions in the cloud that were started for the chat. It does not delete sessions that those sessions started.

All four delete endpoints require the `delete:compliance_user_data` scope, which is granted separately from the read scope when the Compliance Access Key is created.

The following request deletes one chat. The same pattern applies to the other delete endpoints; only the URL changes.

```bash cURL
# WARNING: This operation PERMANENTLY deletes the chat, all of its messages,
# and any attached files. Deletion cannot be undone. It requires the
# `delete:compliance_user_data` scope, which is granted separately
# from `read:compliance_user_data` when the Compliance Access Key is created.
# Ensure you have explicit authorization before running this.

curl --fail-with-body -sS -X DELETE \
  "https://api.anthropic.com/v1/compliance/apps/chats/claude_chat_01H5CWunD7RpVJ5bHa8RCkja" \
  -H "x-api-key: $ANTHROPIC_COMPLIANCE_ACCESS_KEY" \
  -H "anthropic-version: 2026-10-21"
```

```json Response
{
  "id": "claude_chat_01H5CWunD7RpVJ5bHa8RCkja",
  "type": "claude_chat_deleted"
}
```

Each successful delete returns a small confirmation envelope with an `id` and a `type` discriminator. Check the `type` field before treating the delete as confirmed. The chat endpoint returns `claude_chat_deleted`; for the value that each other endpoint returns, see its response schema in the [API reference](https://platform.claude.com/docs/en/api/compliance/apps).
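
One way to apply that check is a wrapper that succeeds only when the envelope confirms the delete. In this sketch, `delete_chat` is a hypothetical name and `jq` is required. Comparing the returned `id` with the requested one is an extra safeguard, not a documented requirement.

```bash
# WARNING: This PERMANENTLY deletes the chat. Deletion cannot be undone.
# Hypothetical helper: exits 0 only if the response confirms the delete.
delete_chat() {
  local body
  body=$(curl --fail-with-body -sS -X DELETE \
    "https://api.anthropic.com/v1/compliance/apps/chats/$1" \
    -H "x-api-key: $ANTHROPIC_COMPLIANCE_ACCESS_KEY" \
    -H "anthropic-version: 2026-10-21") || return 1
  # jq -e exits non-zero when the expression evaluates to false.
  printf '%s\n' "$body" |
    jq -e --arg id "$1" '.type == "claude_chat_deleted" and .id == $id' >/dev/null
}
```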

### Content that remains after a delete

Some content can remain after a delete:

* **Files that Claude gives a user:** In the unified Claude experience, almost all files that Claude gives a user are deleted with the chat, unless another chat or project in your organization uses them. Files that Claude gave a user before October 8, 2026, can remain, no matter how the chat is deleted.
* **Code artifacts:** Deleting a chat does not delete the code artifacts that Claude created in it or the ones that a user created by sharing content from it. Delete them with [Delete code artifact](https://platform.claude.com/docs/en/api/compliance/apps/code/artifacts/delete).
* **File copies in the cloud:** [Delete file](https://platform.claude.com/docs/en/api/compliance/apps/chats/files/delete) does not delete a copy of the file in a chat’s session in the cloud. Deleting the chat deletes the sessions that were started for it, but not sessions that those sessions started.
* **File copies for code execution:** For a file uploaded to a chat with code execution on, [Delete file](https://platform.claude.com/docs/en/api/compliance/apps/chats/files/delete) does not delete the copy that the chat keeps for running code. To delete that copy, delete each chat that uses the file.
* **Scheduled tasks:** [Delete project](https://platform.claude.com/docs/en/api/compliance/apps/projects/delete) does not delete the Cowork scheduled tasks in a classic project, and no Compliance API endpoint deletes them. The user who owns a task can delete it in claude.ai.
* **Projects in the new projects experience:** Deleting one of these projects or its files can leave some content. See [Content the delete can leave](https://platform.claude.com/docs/en/manage-claude/compliance-content-data#content-the-delete-can-leave).

After a chat is deleted, no endpoint lists the remaining files by chat. To delete files that Claude gave a user:

1. Before the chat is deleted, call [Get chat messages](https://platform.claude.com/docs/en/api/compliance/apps/chats/messages/list) and collect each `claude_file_` ID in `generated_files`, and in `files` on assistant messages. The endpoint does not return these IDs after the chat is deleted, and it might not list every file that remains.
2. Before or after the chat is deleted, pass each ID to [Delete file](https://platform.claude.com/docs/en/api/compliance/apps/chats/files/delete). It deletes the file even if another chat or project uses it. It returns 404 for a file that is already deleted.
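
These two steps can be sketched as follows. Both helper names are hypothetical and the first needs `jq`. The sketch assumes that messages are in a `chat_messages` array, that each message has a `role`, that file entries are objects with an `id`, and that Delete file is served at `/v1/compliance/apps/chats/files/{file_id}`. Confirm each of these in the API reference.

```bash
# Hypothetical helper: reads a Get chat messages response on stdin and prints
# the unique claude_file_ IDs in generated_files, plus files on assistant messages.
# Assumptions: "chat_messages", "role", and file entries with an "id" field.
collect_file_ids() {
  jq -r '[.chat_messages[]
      | ((.generated_files // [])[],
         (select(.role == "assistant") | (.files // [])[]))
      | .id
      | select(startswith("claude_file_"))]
    | unique | .[]'
}

# WARNING: This PERMANENTLY deletes the file, even if another chat or project uses it.
# Hypothetical helper. Assumption: the URL path below.
delete_file() {
  local code
  code=$(curl -sS -o /dev/null -w '%{http_code}' -X DELETE \
    "https://api.anthropic.com/v1/compliance/apps/chats/files/$1" \
    -H "x-api-key: $ANTHROPIC_COMPLIANCE_ACCESS_KEY" \
    -H "anthropic-version: 2026-10-21") || return 1
  case "$code" in
    200 | 404) return 0 ;; # A 404 is treated as already deleted.
    *) echo "delete of $1 returned $code" >&2; return 1 ;;
  esac
}
```

Run `collect_file_ids` on every response you fetched for the chat and save the IDs before you delete the chat, because they cannot be read from the chat afterward.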

### Detach chats before deleting a project

A classic project cannot be deleted while any chats remain attached to it. The API returns 409 with this body:

```json
{
  "error": {
    "type": "invalid_request_error",
    "message": "The \"claude_proj_01KGp4eZNug9ri4kE35RSppq\" project cannot be deleted as it has chats attached to it. Delete or detach all chats, and try deleting the project again."
  }
}
```

To resolve the error:

1. List the project’s chats with `GET /v1/compliance/apps/chats?user_ids[]={user_id}&project_ids[]={project_id}`. The `project_ids[]` filter requires at least one `user_ids[]` value; enumerate IDs through [List organization users](https://platform.claude.com/docs/en/manage-claude/compliance-org-data#list-organization-users).
2. Delete each chat with `DELETE /v1/compliance/apps/chats/{claude_chat_id}`, or move it out of the project from claude.ai.
3. Retry the project delete.
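
The listing step might look like the following read-only sketch, which sends one request per user. The `list_project_chats` helper is hypothetical and needs `jq`. It assumes the response has a `data` array and a `has_more` flag, and it reads only the first page for each user.

```bash
# Hypothetical helper: prints the IDs of a project's chats for the given users.
# Usage: list_project_chats PROJECT_ID USER_ID [USER_ID...]
# Assumptions: the response has a "data" array and a "has_more" flag.
list_project_chats() {
  local project_id="$1" user_id body
  shift
  for user_id in "$@"; do
    # -G sends the data fields as query parameters.
    body=$(curl --fail-with-body -sS -G \
      "https://api.anthropic.com/v1/compliance/apps/chats" \
      --data-urlencode "user_ids[]=$user_id" \
      --data-urlencode "project_ids[]=$project_id" \
      -H "x-api-key: $ANTHROPIC_COMPLIANCE_ACCESS_KEY" \
      -H "anthropic-version: 2026-10-21") || return 1
    printf '%s\n' "$body" | jq -r '.data[].id'
    # Only the first page is read, so warn when more results exist.
    if [ "$(printf '%s\n' "$body" | jq -r '.has_more')" = "true" ]; then
      echo "more chats remain for $user_id" >&2
    fi
  done
}
```

Keeping the listing separate from the deletes lets a reviewer decide which chats to delete and which to move out of the project.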

### Delete a project or file in the new projects experience

These endpoints delete a project in the new projects experience or one of its attachments:

* [Delete project](https://platform.claude.com/docs/en/api/compliance/apps/projects/delete) deletes a project together with its remote sessions, its attachments, and the memory that Claude keeps for it. A session that is running stops.
* [Delete file](https://platform.claude.com/docs/en/api/compliance/apps/chats/files/delete) deletes one of the project’s attachments, given the file’s current ID. Export the file first if you must keep it.

Once either call succeeds, the Compliance API no longer returns what it deleted. The stored content is then erased. For what can remain, see [Content the delete can leave](https://platform.claude.com/docs/en/manage-claude/compliance-content-data#content-the-delete-can-leave).

To delete a project:

<Steps>
  <Step title="Export what you must keep">
    Export from these sources:

    * The [project’s sessions](https://platform.claude.com/docs/en/manage-claude/compliance-sessions#list-a-projects-sessions). The session list can leave out some older sessions, and the delete can still remove them.
    * The [project’s attachments](https://platform.claude.com/docs/en/manage-claude/compliance-content-data#retrieve-projects-and-attachments).
    * The chats of the project’s owner. To find them, call [List chats](https://platform.claude.com/docs/en/api/compliance/apps/chats/list) with the owner’s ID in `user_ids[]` and no `project_ids[]`. See [Chats the delete can affect](https://platform.claude.com/docs/en/manage-claude/compliance-content-data#chats-the-delete-can-affect).
  </Step>

  <Step title="Delete the project">
    Call Delete project. If the call fails, see the section for its response:

    * **403:** [Delete refused by organization settings](https://platform.claude.com/docs/en/manage-claude/compliance-errors#delete-refused-by-organization-settings)
    * **409:** [Sessions that block the delete](https://platform.claude.com/docs/en/manage-claude/compliance-content-data#sessions-that-block-the-delete)
    * **Timeout, 429, or 5xx:** [Partial deletes and retries](https://platform.claude.com/docs/en/manage-claude/compliance-content-data#partial-deletes-and-retries)
  </Step>

  <Step title="Confirm the delete">
    A 200 from the delete means the project is gone. If your last delete call didn’t return 200, call [Get project details](https://platform.claude.com/docs/en/api/compliance/apps/projects/retrieve). Use a key that has the read scope and covers the project’s organization.

    | Get project details returns | Meaning |
    | ----- | ----- |
    | The project | The project is not deleted yet. |
    | 404, if a read such as [List projects](https://platform.claude.com/docs/en/api/compliance/apps/projects/list) returned the project just before the delete | The project is usually gone. |
    | 403 or any other 404 | The response doesn’t show whether the project is gone. |
  </Step>
</Steps>
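
The confirmation table can be sketched as a small check. The `check_project_deleted` helper and its output labels are hypothetical, and the `/v1/compliance/apps/projects/{project_id}` path for Get project details is an assumption. The caller passes `yes` as the second argument only if a read returned the project just before the delete.

```bash
# Hypothetical helper: prints "not deleted", "usually gone", or "unknown".
# $1: project ID. $2: "yes" if a read returned the project just before the delete.
# Assumption: Get project details is served at the path below.
check_project_deleted() {
  local code
  code=$(curl -sS -o /dev/null -w '%{http_code}' \
    "https://api.anthropic.com/v1/compliance/apps/projects/$1" \
    -H "x-api-key: $ANTHROPIC_COMPLIANCE_ACCESS_KEY" \
    -H "anthropic-version: 2026-10-21") || code=000
  case "$code:$2" in
    200:*) echo "not deleted" ;;
    404:yes) echo "usually gone" ;;
    *) echo "unknown" ;; # 403, any other 404, or any other result.
  esac
}
```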

#### Chats the delete can affect

Delete project can affect two kinds of chats. They can be in any project or none, and the delete response does not name them.

* **Chats of an upgraded classic project:** These chats can continue in sessions in the cloud. [Upgrading a classic project](https://code.claude.com/docs/en/claude-projects#members-keep-classic-projects) moves most of the owner’s sessions in it to the new project. Delete project can delete some of those sessions.

  A chat whose session is deleted stays, and [Get chat messages](https://platform.claude.com/docs/en/api/compliance/apps/chats/messages/list) still returns its messages. However, the chat can stop taking new messages and lose [content that only its session held](https://platform.claude.com/docs/en/manage-claude/compliance-content-data#what-chat-messages-do-not-return). To delete it, use [Delete chat](https://platform.claude.com/docs/en/api/compliance/apps/chats/delete).

* **Chats opened from a Cowork session:** If the project’s owner opened a chat from a Cowork session that the delete removes, the chat can stop taking messages. Don’t rely on such a chat remaining after the call.

#### Content the delete can leave

Delete project can leave the following content:

* **Remote sessions:** Some of the project’s remote sessions can remain.
* **Sessions from before an upgrade:** Sessions from before [an upgrade from a classic project](https://code.claude.com/docs/en/claude-projects#members-keep-classic-projects) can remain. Until the delete, the API lists these sessions under the new project.
* **Scheduled tasks:** The delete ends some of the project’s scheduled tasks, and others can keep running. The user who owns a task can delete it in claude.ai.
* **Published artifacts and local files:** Artifacts that the sessions published remain. So do files that the sessions left on users’ computers or on self-hosted runners.
* **Uploads:** When a user attaches a file to a message in a project, the project holds its own copy. Deleting the project or that copy can leave the file that the user uploaded.
* **Chats:** Some chats can remain. See [Chats the delete can affect](https://platform.claude.com/docs/en/manage-claude/compliance-content-data#chats-the-delete-can-affect).

#### Partial deletes and retries

Deleting a project with many sessions can take several calls. A 429, or a 503 with no error code, can arrive after some of the project’s sessions are already deleted. Those sessions stay deleted.

After a call that doesn’t return 200, use the first row that matches:

| Result | What to do |
| ----- | ----- |
| `x-should-retry: false` header | Don’t repeat the call. |
| A timeout or a 5xx response | Repeat the call with backoff. |
| 429 | Wait at least `retry-after` seconds, then repeat the call. Back off if the 429 repeats. |
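
The following sketch checks the rows in that order, using exponential backoff. The `delete_project` name, the eight-attempt limit, the 120-second timeout, and the URL path are assumptions. It treats any curl transport failure as a timeout and stops on a response that matches no row, such as 403 or 409.

```bash
# WARNING: This PERMANENTLY deletes the project. Deletion cannot be undone.
# Hypothetical helper. Assumptions: URL path, 8 attempts, 120-second timeout.
delete_project() {
  local project_id="$1" attempt=1 delay=1 result=1 headers code pause
  headers=$(mktemp) || return 1
  while [ "$attempt" -le 8 ]; do
    : > "$headers" # Clear headers from the previous attempt.
    code=$(curl -sS --max-time 120 -o /dev/null -D "$headers" -w '%{http_code}' -X DELETE \
      "https://api.anthropic.com/v1/compliance/apps/projects/$project_id" \
      -H "x-api-key: $ANTHROPIC_COMPLIANCE_ACCESS_KEY" \
      -H "anthropic-version: 2026-10-21") || code=000
    if [ "$code" = 200 ]; then result=0; break; fi
    # First row: the header takes precedence over the status code.
    if grep -qi '^x-should-retry: *false' "$headers"; then break; fi
    case "$code" in
      000 | 5??) pause=$delay ;; # Second row: timeout or 5xx.
      429)
        # Third row: wait at least retry-after, or the backoff delay if it is longer.
        pause=$(awk -F': *' 'tolower($1) == "retry-after" { print $2 + 0 }' "$headers")
        if [ "${pause:-0}" -lt "$delay" ]; then pause=$delay; fi
        ;;
      *) break ;; # No row matches, so do not repeat the call.
    esac
    sleep "$pause"
    delay=$((delay * 2))
    attempt=$((attempt + 1))
  done
  rm -f "$headers"
  return "$result"
}
```

A non-zero result does not prove that the project still exists. Follow the “Confirm the delete” step to find out.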

#### Sessions that block the delete

Delete project returns 409 Conflict and deletes nothing when the project has a session that blocks the delete. One example is the session of a thread connected to the owner’s computer. A project with more than 5,000 sessions can also be refused this way. See [Project has sessions this API cannot delete](https://platform.claude.com/docs/en/manage-claude/compliance-errors#project-has-sessions-this-api-cannot-delete).

## Next steps

<CardGroup cols={2}>
  <Card title="API reference" href="https://platform.claude.com/docs/en/api/compliance/apps">
    The full request and response schema for every chat, file, project, and artifact endpoint.
  </Card>

  <Card title="Retrieve session transcripts" href="https://platform.claude.com/docs/en/manage-claude/compliance-sessions">
    List the sessions your users run in Claude apps and agents, such as Cowork and Claude Code, and retrieve their transcripts.
  </Card>

  <Card title="List organizations, users, roles, groups, and settings" href="https://platform.claude.com/docs/en/manage-claude/compliance-org-data">
    Enumerate the people and teams associated with the chats and projects on this page.
  </Card>
</CardGroup>