---
title: Retrieve session transcripts
url: https://platform.claude.com/docs/en/manage-claude/compliance-sessions
description: List the sessions your users run in Claude apps and agents, such as Claude Cowork and Claude Code, and retrieve their transcripts through the Compliance API.
---

<Note>
  The endpoints on this page are available only to Claude Enterprise organizations, and coverage of some products is in beta. See [Endpoint families and coverage](https://platform.claude.com/docs/en/manage-claude/compliance-sessions#endpoint-families-and-coverage).
</Note>

<Check>
  **Required scope:** `read:compliance_user_data` on the Compliance Access Key. The [chat, file, and project endpoints](https://platform.claude.com/docs/en/manage-claude/compliance-content-data) use the same key and scope, so you need no new key, scope, setting, or client update. See [Set up the Compliance API](https://platform.claude.com/docs/en/manage-claude/compliance-api-access).

  **Prerequisite:** None for listing sessions organization-wide. To filter the remote session list (sessions in the cloud) to specific users, you need user IDs from [List organization users](https://platform.claude.com/docs/en/manage-claude/compliance-org-data#list-organization-users); the local session list has no user filter.
</Check>

The endpoints on this page expose session transcripts from your Claude Enterprise organizations to compliance reviewers. The transcripts cover the sessions your users run in Claude apps and agents (Cowork, Claude Code, Claude Science, Claude for Microsoft 365, the Claude add-ins for Google Docs, Google Sheets, and Google Slides, Claude in Chrome, Claude Tag, and the new projects experience). Each session is a single conversation with Claude; its transcript is the sequence of user prompts, assistant responses, and tool calls and results in that conversation. The endpoints support eDiscovery (electronic discovery) exports and data loss prevention (DLP) enforcement.

## Endpoint families and coverage

The Compliance API groups sessions into two endpoint families:

* **Local session endpoints** return sessions that run on users’ machines.
* **Remote session endpoints** return sessions that run in the cloud in Anthropic-managed environments. They also return Claude Tag sessions that run on a self-hosted runner pool and sessions in the new projects experience, wherever they run.

Both families are read-only. Neither is available to Admin API keys (`sk-ant-admin01-...`): a call authenticated with one returns [403 Forbidden](https://platform.claude.com/docs/en/manage-claude/compliance-errors#403-forbidden).

The following table maps each product, and where it runs, to the endpoint family that returns its sessions and the `product_surface` value that identifies them in responses.

| Product and where it runs | Endpoint family | `product_surface` |
| ----- | ----- | ----- |
| Cowork in Claude Desktop, running on the user’s machine | Local session endpoints (`/v1/compliance/apps/sessions/local`) | `cowork` |
| Claude Code in the terminal, in Claude Desktop, or in an IDE extension, running on the user’s machine | Local session endpoints | `claude_code` |
| Claude Science desktop app, running on the user’s machine | Local session endpoints | `claude_science` |
| Claude for Microsoft 365 (the Claude add-ins for Excel, PowerPoint, Word, and Outlook), running in the Microsoft 365 desktop or web apps | Local session endpoints | `office_agents/excel`, `office_agents/powerpoint`, `office_agents/word`, or `office_agents/outlook` |
| The Claude add-ins for Google Docs, Google Sheets, and Google Slides, running in those Google apps | Local session endpoints | `office_agents/google_docs`, `office_agents/google_sheets`, or `office_agents/google_slides` |
| Claude in Chrome’s [classic side panel and scheduled shortcuts](https://platform.claude.com/docs/en/manage-claude/compliance-sessions#claude-in-chrome-conversations), running on the user’s machine | Local session endpoints | `claude_in_chrome` |
| Cowork sessions running in the cloud in Anthropic-managed environments, including sessions started on claude.ai web or mobile and cloud runs of Cowork scheduled tasks | Remote session endpoints (`/v1/compliance/apps/sessions/remote`) | `cowork_remote` |
| [Claude Tag](https://claude.com/docs/claude-tag/overview) sessions started in Slack, running in the cloud in Anthropic-managed environments or on a self-hosted runner pool | Remote session endpoints | `claude_tag` |
| Sessions in the [new projects experience](https://platform.claude.com/docs/en/manage-claude/compliance-content-data#the-new-projects-experience) (a project’s conversation and its threads) | Remote session endpoints | `claude_projects` |

A Claude in Chrome conversation can be a local session, a remote session, or a chat. See [Claude in Chrome conversations](https://platform.claude.com/docs/en/manage-claude/compliance-sessions#claude-in-chrome-conversations).

Coverage is stable for Cowork sessions (local and remote), Claude Code sessions, and Claude for Microsoft 365 sessions. It is in beta for every other product in the table.

A `product_surface` of `office_agents` with no app suffix does not identify the app the session came from: it can come from Claude for Microsoft 365 or from one of the Google add-ins. See the `product_surface` description under [Sessions on users’ machines](https://platform.claude.com/docs/en/manage-claude/compliance-sessions#retrieve-local-sessions).
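
The product table can be expressed as a small lookup that picks the list endpoint to query for a given `product_surface`. This is a minimal sketch: the paths and values come from the table, while the function name `endpoint_for_surface` and the choice to return `None` for unknown values are assumptions made for illustration.

```python
from typing import Optional

LOCAL_PATH = "/v1/compliance/apps/sessions/local"
REMOTE_PATH = "/v1/compliance/apps/sessions/remote"

LOCAL_SURFACES = {"cowork", "claude_code", "claude_science", "claude_in_chrome"}
REMOTE_SURFACES = {"cowork_remote", "claude_tag", "claude_projects"}


def endpoint_for_surface(surface: Optional[str]) -> Optional[str]:
    """Hypothetical helper: map a product_surface value to its list endpoint."""
    if surface in REMOTE_SURFACES:
        return REMOTE_PATH
    if surface in LOCAL_SURFACES:
        return LOCAL_PATH
    # Covers the bare "office_agents" value and every "office_agents/<app>" value.
    if surface is not None and surface.startswith("office_agents"):
        return LOCAL_PATH
    # Assumption: unknown or null values return None instead of raising.
    return None
```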

Capture of local sessions is tied to the Compliance API being enabled for your organization and applies while users are signed in with their Claude Enterprise account. The session endpoints do not return the following:

* Claude Code sessions authenticated with a Claude Console Developer API key, or run through a third-party cloud platform such as Amazon Bedrock, Claude Models on Google Cloud (Google managed), or Microsoft Foundry.
* [Claude Code cloud sessions](https://code.claude.com/docs/en/claude-code-on-the-web) (including [Claude Code cloud scheduled tasks](https://code.claude.com/docs/en/routines)), which run on cloud infrastructure instead of the user’s machine. Although they run in the cloud, they count as remote sessions only when they belong to a project in the [new projects experience](https://platform.claude.com/docs/en/manage-claude/compliance-content-data#the-new-projects-experience). The remote session endpoints return sessions only from Cowork, Claude Tag, [Claude Duet](https://platform.claude.com/docs/en/manage-claude/compliance-sessions#claude-duet-sessions), and the new projects experience.
* Local sessions from products other than Cowork and Claude Code in organizations with [HIPAA readiness](https://platform.claude.com/docs/en/manage-claude/api-and-data-retention#hipaa-readiness) enabled. In those organizations, the local session endpoints return Cowork and Claude Code sessions only, and captured session content is stored for 30 days.
* Local sessions for which [zero data retention (ZDR)](https://platform.claude.com/docs/en/manage-claude/api-and-data-retention#zero-data-retention-zdr-scope) is in effect. These sessions are excluded from list results, and the retrieve and messages endpoints return 404 for them.

Anthropic recommends the Compliance API for retrieving session content. The following table compares [local sessions](https://platform.claude.com/docs/en/manage-claude/compliance-sessions#retrieve-local-sessions) and [remote sessions](https://platform.claude.com/docs/en/manage-claude/compliance-sessions#retrieve-remote-sessions) with the OpenTelemetry-based alternatives available for Cowork and Claude Code, [Cowork’s OpenTelemetry logging](https://support.claude.com/en/articles/14477985-monitor-claude-cowork-activity-with-opentelemetry) and [Claude Code monitoring](https://code.claude.com/docs/en/monitoring-usage).

| Aspect | Local sessions (on users’ machines) | Remote sessions (in the cloud) | OpenTelemetry logging |
| ----- | ----- | ----- | ----- |
| Delivery | Pull: query and export over HTTPS | Pull: query and export over HTTPS | Push: streamed to your OTLP collector |
| Setup | Works with your existing Compliance Access Key | Works with your existing Compliance Access Key | Admin configures an OTLP endpoint and content-capture settings |
| Infrastructure | Anthropic-hosted | Anthropic-hosted | You run the collector and storage |
| ID prefix | `clls_` | `cse_` | N/A |
| `product_surface` values | `cowork`, `claude_code`, `claude_science`, `claude_in_chrome`, and values starting with `office_agents` | `cowork_remote`, `claude_tag`, `claude_projects` | N/A |
| Retention | 6 years by default, or your organization’s custom conversation retention period when a finite one is set; 30 days in organizations with HIPAA readiness enabled; held by Anthropic | No default period; see [Retention and deletion](https://platform.claude.com/docs/en/manage-claude/compliance-sessions#retention-and-deletion); held by Anthropic | Your infrastructure, your policies |
| User prompts and assistant responses | Yes | Yes | Yes, subject to content-capture settings |
| Tool inputs | Truncated to 10,000 bytes for each input by default; up to about 1 MiB on request | Truncated to 10,000 bytes for each input by default; up to about 1 MiB on request | Truncated summaries |
| Tool result content | Each text entry truncated to 10,000 bytes by default; up to about 1 MiB on request | Each text entry truncated to 10,000 bytes by default; up to about 1 MiB on request | Metadata such as size and success; Claude Code can also capture content with an optional, size-capped setting |
| File contents | Yes, through transcript tool calls (text only; other content appears as a placeholder) | Yes, through transcript tool calls (text only; other content is omitted) | File paths; Claude Code can also capture contents with an optional, size-capped setting |
| Host and device metadata (terminal type, workspace paths) | No | No | Yes |
| Token usage and cost | No; available through the [Claude Enterprise Analytics API](https://platform.claude.com/docs/en/manage-claude/analytics-api#get-access-to-the-claude-enterprise-analytics-api) | No; available through the [Claude Enterprise Analytics API](https://platform.claude.com/docs/en/manage-claude/analytics-api#get-access-to-the-claude-enterprise-analytics-api) | Yes |

## Sessions on users’ machines (local sessions)

Local sessions run on users’ machines while they are signed in with their Claude Enterprise account, in the following products:

* Cowork in Claude Desktop
* Claude Code (in the terminal, in Claude Desktop, or in an IDE extension)
* The Claude Science desktop app
* Claude for Microsoft 365 (in Excel, PowerPoint, Word, and Outlook)
* The Claude add-ins for Google Docs, Google Sheets, and Google Slides
* The Claude in Chrome browser extension, for its [classic side panel and scheduled shortcuts](https://platform.claude.com/docs/en/manage-claude/compliance-sessions#claude-in-chrome-conversations)

The Compliance API exposes local sessions through three endpoints:

* `GET /v1/compliance/apps/sessions/local` lists session metadata.
* `GET /v1/compliance/apps/sessions/local/{session_id}` retrieves one session’s metadata.
* `GET /v1/compliance/apps/sessions/local/{session_id}/messages` returns one session’s transcript.

All three require the `read:compliance_user_data` scope and count only against the shared Compliance API rate limit; they are not subject to the second request budget that applies to the remote session endpoints. See [429 Too Many Requests](https://platform.claude.com/docs/en/manage-claude/compliance-errors#429-too-many-requests).

If local sessions are not available to your parent organization, all three endpoints return 404 with the message `Local sessions are not available.` (see [Local session not found](https://platform.claude.com/docs/en/manage-claude/compliance-errors#local-session-not-found)). While session listings or captured content are temporarily unavailable, they return 503 (see [Local sessions temporarily unavailable](https://platform.claude.com/docs/en/manage-claude/compliance-errors#local-sessions-temporarily-unavailable)).

For local sessions, Anthropic records each conversation server-side as its requests reach the Claude API; nothing is installed on the device, and nothing is collected beyond the requests the client already sends to the Claude API. Local session transcripts show what Claude was asked to do and what it returned, not what occurred on the device. File and network activity is visible only through the tool calls and tool results in the transcript, so activity that never reaches the API (for example, local files the session never sent) is not captured.

In organizations that use [customer-managed encryption keys](https://platform.claude.com/docs/en/manage-claude/cmek), local session transcripts are encrypted under your customer-managed key and returned as usual. While that key cannot be used (for example, because you disabled or revoked it, or because it cannot be reached), the messages endpoint returns [503 Service Unavailable](https://platform.claude.com/docs/en/manage-claude/compliance-errors#local-sessions-temporarily-unavailable) for the affected pages instead of transcript content. Those messages are never reported as `not_captured` (see [Retrieve a local session transcript](https://platform.claude.com/docs/en/manage-claude/compliance-sessions#retrieve-a-local-session-transcript)). Listing sessions and retrieving session metadata are not affected.

The list endpoint returns session metadata, with no transcript content, for every linked organization your key can read. Unlike the remote session list, it has no organization or user filters. Instead, bound the results in time with `created_at.gte`, `created_at.gt`, `created_at.lt`, and `created_at.lte`. Each takes an RFC 3339 timestamp with a required UTC offset. When you supply both a lower and an upper bound, the upper bound must be after the lower bound (or equal to it, if you use `created_at.gte` with `created_at.lte`); otherwise, the request returns [400 Bad Request](https://platform.claude.com/docs/en/manage-claude/compliance-errors#400-bad-request).

A separate time filter, `updated_at.gte`, bounds results by last activity instead of first activity: it returns sessions whose last inference call is at or after the given time. It combines with the `created_at` filters without changing the ordering or pagination. Use it to poll for sessions active since a previous pass, as described later in this section.

New sessions and messages appear in results after a short processing delay, typically within minutes, so a session that is missing immediately after it starts is not necessarily uncaptured. The following request lists sessions created since a given date.

```bash cURL
curl --fail-with-body -sS -G \
  "https://api.anthropic.com/v1/compliance/apps/sessions/local" \
  -H "x-api-key: $ANTHROPIC_COMPLIANCE_ACCESS_KEY" \
  -H "anthropic-version: 2026-10-21" \
  --data-urlencode "created_at.gte=2026-07-01T00:00:00Z" \
  --data-urlencode "limit=100"
```

```json Response
{
  "data": [
    {
      "type": "compliance_local_session",
      "id": "clls_01HxKpLmNoPqRsTuVwXyZaBc",
      "organization_uuid": "9a1e0000-0000-0000-0000-000000000000",
      "workspace_id": "wrkspc_01SvYKoWVRVHoEbwESNvzYdR",
      "user": {
        "id": "user_01GpKpLmNoPqRsTuVwXyZaBc",
        "email_address": "engineer@example.com"
      },
      "product_surface": "cowork",
      "created_at": "2026-07-09T14:02:11Z",
      "updated_at": "2026-07-09T14:02:38Z",
      "tags": {
        "cost_code": "CC-4410"
      }
    },
    {
      "type": "compliance_local_session",
      "id": "clls_01HyLqMnOpQrStUvWxYzAbCd",
      "organization_uuid": "9a1e0000-0000-0000-0000-000000000000",
      "workspace_id": null,
      "user": {
        "id": "user_01HqRsTuVwXyZaBcDeFgHiJk",
        "email_address": null
      },
      "product_surface": "claude_code",
      "created_at": "2026-07-08T09:15:43Z",
      "updated_at": "2026-07-08T09:52:10Z",
      "tags": {}
    }
  ],
  "next_page": "page_AAEfQx7mPdLkq9Rt2VwHbZk"
}
```
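
You can check the time-filter rules on the client before sending a list request, which avoids a 400 for an invalid window. The following sketch builds the query string. The parameter names, the bound rule, and the maximum `limit` of 500 come from this page; the helpers `rfc3339` and `list_query` and the minimum `limit` of 1 are assumptions.

```python
from datetime import datetime, timezone
from typing import Optional
from urllib.parse import urlencode


def rfc3339(moment: datetime) -> str:
    """Hypothetical helper: format an offset-aware datetime as RFC 3339 in UTC."""
    if moment.utcoffset() is None:
        raise ValueError("timestamp needs a UTC offset")
    return moment.astimezone(timezone.utc).isoformat().replace("+00:00", "Z")


def list_query(
    lower: Optional[datetime] = None,
    upper: Optional[datetime] = None,
    lower_op: str = "gte",
    upper_op: str = "lt",
    updated_since: Optional[datetime] = None,
    limit: int = 100,
) -> str:
    """Hypothetical helper: build a query string for the local session list."""
    if lower_op not in ("gte", "gt") or upper_op not in ("lt", "lte"):
        raise ValueError("unsupported comparison operator")
    if not 1 <= limit <= 500:  # Assumption: the minimum limit is 1.
        raise ValueError("limit must be between 1 and 500")

    params = {}
    if lower is not None:
        params[f"created_at.{lower_op}"] = rfc3339(lower)
    if upper is not None:
        params[f"created_at.{upper_op}"] = rfc3339(upper)
    if lower is not None and upper is not None:
        # Equal bounds are valid only for the gte + lte combination.
        inclusive = lower_op == "gte" and upper_op == "lte"
        if upper < lower or (upper == lower and not inclusive):
            raise ValueError("upper bound must be after lower bound")
    if updated_since is not None:
        params["updated_at.gte"] = rfc3339(updated_since)
    params["limit"] = str(limit)
    return urlencode(params)
```

Calling `list_query(lower=datetime(2026, 7, 1, tzinfo=timezone.utc))` produces the same two parameters as the cURL request.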

Results are sorted by `created_at` in reverse chronological order (newest first), with ties broken in a fixed server-side order. Each response holds at most `limit` results (default 100, max 500). The endpoint paginates forward only, with `page` and `next_page` tokens (see [Paginate results](https://platform.claude.com/docs/en/manage-claude/compliance-activity-feed#paginate-results)): pass the response’s `next_page` value back as the `page` query parameter on the next request, and stop when `next_page` is `null`. The response has no `has_more` field.

Complete a list walk within 24 hours of starting it. An older list cursor is still accepted, but it is re-evaluated against the current retention boundary, so sessions whose oldest retained activity is about to age out of the retention period can be skipped.
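
A list walk might look like the following sketch. The URL, headers, and the `data`, `page`, and `next_page` names come from this page. The function names, the 60-second timeout, and resending the original filters with every page are assumptions.

```python
import json
import os
import urllib.parse
import urllib.request
from typing import Callable, Dict, Iterator

LIST_URL = "https://api.anthropic.com/v1/compliance/apps/sessions/local"


def http_fetch_page(query: Dict[str, str]) -> dict:
    """Hypothetical helper: send one list request and decode the JSON body."""
    request = urllib.request.Request(
        f"{LIST_URL}?{urllib.parse.urlencode(query)}",
        headers={
            "x-api-key": os.environ["ANTHROPIC_COMPLIANCE_ACCESS_KEY"],
            "anthropic-version": "2026-10-21",
        },
    )
    # Assumption: 60 seconds is an illustrative timeout.
    with urllib.request.urlopen(request, timeout=60) as response:
        return json.load(response)


def walk_sessions(
    fetch_page: Callable[[Dict[str, str]], dict], params: Dict[str, str]
) -> Iterator[dict]:
    """Hypothetical helper: yield every session, following next_page tokens."""
    page = None
    while True:
        # Assumption: the original filters are resent with each page token.
        query = dict(params)
        if page is not None:
            query["page"] = page
        body = fetch_page(query)
        yield from body["data"]
        page = body["next_page"]
        if page is None:  # There is no has_more field; null ends the walk.
            return
```

Passing the fetcher as an argument, as in `walk_sessions(http_fetch_page, {"limit": "500"})`, keeps the pagination logic testable without network access.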

In each session object, `user.id` is always set and survives account deletion. `user.email_address` is `null` when the user’s account has been deleted or the user is no longer a member of an organization your key can read. `workspace_id` is `null` when the session was not associated with a workspace. Treat `id` values as opaque strings; the format might change without notice.

A local session corresponds to one client session ID: opening a new conversation in the client, or clearing its context, starts a new session record.

For Claude Science, the list can also include separate sessions for the app’s own background work, such as naming the conversation. On newer app versions, that work includes the reviewer and delegation tracks. On older app versions, some of that work appears as extra messages inside the conversation’s own transcript. A Claude Science conversation that continues across some app updates appears as two sessions. These behaviors are expected.

In Claude for Microsoft 365 and the Claude add-ins for Google Docs, Google Sheets, and Google Slides, deleting a conversation removes it only on the client, so the API does not reflect the deletion: local sessions have no `deleted_at` field, and the session stays listed until retention removes it.

Local sessions carry an `updated_at` but no `status`: a local session has no server-side lifecycle status, and retention governs its visibility instead. A local session is captured as the series of Claude API calls (inference calls) that the client makes during the session, and retention applies to each captured call individually. `created_at` is the timestamp of the session’s earliest retained call and `updated_at` is the timestamp of its latest, both in UTC. As older calls age past the retention period, `created_at` advances accordingly; `updated_at` tracks the most recent call and is unaffected. Once every call in a session has aged out, the session is no longer returned. Because `created_at` can shift between runs, deduplicate on `id` when you re-walk the list over time.

To keep transcripts current as sessions gain messages, poll with the `updated_at.gte` filter, overlapping consecutive windows. On the list endpoint, `updated_at` is a lower bound: for a session still active at a page boundary or at the upper end of a `created_at` window, it can momentarily lag the session’s true last activity, and a new call becomes queryable only after the short processing delay noted earlier. Because of that lag, set each run’s `updated_at.gte` a few minutes before your previous run’s start time, not exactly at it. A bound set to the exact previous start time silently and permanently drops a session whose final call was still being indexed at that moment, because once the bound advances past that call, no later run returns it.

Deduplicate the returned sessions on `id`, re-fetch their transcripts, and deduplicate messages on `id`. Retrieving a session, or its messages, always reflects the exact latest retained call, so a periodic reconciliation pass over an older window is a more thorough alternative to widening the overlap.
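
One polling pass with an overlapping window could be sketched as follows. The 5-minute overlap is an assumed reading of “a few minutes”, and `list_sessions`, `list_messages`, and the in-memory `store` are hypothetical stand-ins for your own API client and storage.

```python
from datetime import datetime, timedelta
from typing import Callable, Dict, Iterable

OVERLAP = timedelta(minutes=5)  # Assumption: tune this for your environment.


def poll_once(
    previous_run_start: datetime,
    list_sessions: Callable[[datetime], Iterable[dict]],  # hypothetical: lists with updated_at.gte
    list_messages: Callable[[str], Iterable[dict]],  # hypothetical: reads a full transcript
    store: Dict[str, Dict[str, dict]],  # hypothetical: session id -> message id -> message
) -> int:
    """Run one polling pass and return the number of messages not seen before."""
    # Start the window before the previous run so late-indexed calls are included.
    since = previous_run_start - OVERLAP
    # dict.fromkeys deduplicates session IDs while keeping their order.
    session_ids = dict.fromkeys(s["id"] for s in list_sessions(since))

    new_messages = 0
    for session_id in session_ids:
        known = store.setdefault(session_id, {})
        for message in list_messages(session_id):
            if message["id"] not in known:
                new_messages += 1
            known[message["id"]] = message
    return new_messages
```

Record the start time of each run before it makes its first request, and pass that value as `previous_run_start` on the next run. Because storage is keyed on `id`, sessions returned twice by the overlap cost an extra fetch but create no duplicates.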

The list includes only sessions with at least one captured call. A session that ended before capture started for your organization is not listed. For a session already running at that point, `created_at` is the time of its first captured call. Some messages in a listed session can still be marked as unavailable, for example because Anthropic’s data-handling policies withhold their content (see [Retrieve a local session transcript](https://platform.claude.com/docs/en/manage-claude/compliance-sessions#retrieve-a-local-session-transcript)).

Captured local session content is stored for 6 years from capture by default. An organization can set a finite custom conversation retention period on the [Data and privacy](https://claude.ai/admin-settings/data-privacy-controls) page under **Organization settings** in claude.ai. If the organization that ran the session has set one, that period applies instead, whether it is shorter or longer than the default. Only a period set for chats or for all data applies; periods set for projects or artifacts do not affect local sessions.

A change to that period takes effect in two ways. As soon as the setting changes, the endpoints stop returning activity older than the organization’s current period. Each captured message, however, is stored for the period that was in effect when it was captured. Lengthening the period later therefore does not restore content that has already expired.

In organizations with [HIPAA readiness](https://platform.claude.com/docs/en/manage-claude/api-and-data-retention#hipaa-readiness) enabled, captured local session content is stored for 30 days from capture. If the organization’s custom conversation retention period is shorter, that period applies instead. In these organizations, the 6-year default does not apply.
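
These retention rules can be modeled roughly to estimate how long you have to export content. This sketch is a planning aid, not the server’s logic: the function names, approximating 6 years as 2,190 days, and treating the boundary as exclusive are all assumptions.

```python
from datetime import timedelta
from typing import Optional

DEFAULT_PERIOD = timedelta(days=6 * 365)  # Assumption: ignores leap days.
HIPAA_PERIOD = timedelta(days=30)


def storage_period(custom: Optional[timedelta], hipaa: bool) -> timedelta:
    """Hypothetical helper: the period that applies under the given settings.

    custom is the finite period set for chats or for all data, or None if unset.
    """
    if hipaa:
        # 30 days, unless the custom period is shorter.
        return HIPAA_PERIOD if custom is None else min(custom, HIPAA_PERIOD)
    # A custom period replaces the default, whether shorter or longer.
    return DEFAULT_PERIOD if custom is None else custom


def likely_returned(
    age: timedelta, period_at_capture: timedelta, period_now: timedelta
) -> bool:
    """Hypothetical helper: content must be within both periods to be returned."""
    # Assumption: content exactly at the boundary is treated as expired.
    return age < min(period_at_capture, period_now)
```

For example, a message captured under a 90-day period and now 120 days old is not returned even if the period has since been lengthened to a year.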

To fetch one session’s metadata directly, pass its ID to `GET /v1/compliance/apps/sessions/local/{session_id}`. The response is the same session object the list endpoint returns, with no envelope and no transcript content. A malformed session ID returns [400 Bad Request](https://platform.claude.com/docs/en/manage-claude/compliance-errors#400-bad-request). A single [404 Not Found](https://platform.claude.com/docs/en/manage-claude/compliance-errors#404-not-found) covers four cases that the response does not distinguish:

* The session is not in an organization your key can read (including sessions under another parent organization).
* The session does not exist.
* Zero data retention is in effect for the session.
* Every call in the session has aged past retention.
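
Because these four cases share one response, a handler should not record a 404 as “deleted” or “never existed”. The following sketch classifies retrieve responses. The status codes and the `Local sessions are not available.` message come from this page; the function name, the outcome labels, and extracting `message` from the error body beforehand are assumptions.

```python
UNAVAILABLE_MESSAGE = "Local sessions are not available."


def classify_retrieve(status: int, message: str = "") -> str:
    """Hypothetical helper: turn a retrieve response into an outcome label.

    Assumption: the caller has already extracted message from the error body.
    """
    if status == 200:
        return "found"
    if status == 400:
        return "malformed_id"
    if status == 404:
        if message == UNAVAILABLE_MESSAGE:
            # Applies to the whole parent organization, not just this session.
            return "local_sessions_unavailable"
        # Unreadable, nonexistent, ZDR, or aged out: the response does not say which.
        return "not_visible"
    if status in (429, 503):
        return "retry_later"
    return "unexpected"
```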

`product_surface` (string or `null`) tells you which product the session came from. It is `null` if the product was not recorded. Otherwise, it is one of these values:

* `cowork`: Cowork in Claude Desktop on the user’s machine
* `claude_code`: Claude Code
* `claude_science`: Claude Science
* `claude_in_chrome`: the built-in chat in the Claude in Chrome browser extension
* `office_agents/excel`, `office_agents/powerpoint`, `office_agents/word`, or `office_agents/outlook`: Claude for Microsoft 365 in Excel, PowerPoint, Word, or Outlook
* `office_agents/google_docs`, `office_agents/google_sheets`, or `office_agents/google_slides`: the Claude add-in for Google Docs, Google Sheets, or Google Slides
* `office_agents`: Claude for Microsoft 365 or one of the Google add-ins, when the app was not recorded

If a session shows `office_agents` on its own, nothing else in the response tells you which of these products it came from. Do not assume it is Claude for Microsoft 365.

The value comes from the session’s most recent activity, so it can change over time. The API started recording the Google values on October 5, 2026. A Google add-in session whose most recent activity occurred on or before that date can show `office_agents`. If the user works in that session again, it switches to the matching Google value.

<Note>
  **Build forward-compatible handlers.** Pass through unrecognized `product_surface` values, and ignore fields your handler does not expect, so your integration keeps working as new product surfaces ship.
</Note>
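
A forward-compatible handler might read only the fields it needs and keep unknown values intact, as in this sketch. The `product_surface` values come from the preceding list; the display labels and the function names are hypothetical.

```python
from typing import Optional

# Hypothetical display labels for the documented values.
LABELS = {
    "cowork": "Cowork in Claude Desktop",
    "claude_code": "Claude Code",
    "claude_science": "Claude Science",
    "claude_in_chrome": "Claude in Chrome",
    "office_agents/excel": "Claude for Microsoft 365 (Excel)",
    "office_agents/powerpoint": "Claude for Microsoft 365 (PowerPoint)",
    "office_agents/word": "Claude for Microsoft 365 (Word)",
    "office_agents/outlook": "Claude for Microsoft 365 (Outlook)",
    "office_agents/google_docs": "Claude add-in for Google Docs",
    "office_agents/google_sheets": "Claude add-in for Google Sheets",
    "office_agents/google_slides": "Claude add-in for Google Slides",
    # The bare value is ambiguous, so the label names neither vendor alone.
    "office_agents": "Microsoft 365 or Google add-in (app not recorded)",
}


def surface_label(surface: Optional[str]) -> str:
    """Hypothetical helper: label known values and pass unknown ones through."""
    if surface is None:
        return "Not recorded"
    return LABELS.get(surface, surface)


def summarize(session: dict) -> dict:
    """Hypothetical helper: copy the needed fields and ignore everything else."""
    surface = session.get("product_surface")
    return {
        "id": session["id"],
        "product_surface": surface,
        "product": surface_label(surface),
    }
```

Because the value can change with later activity, overwrite the stored `product_surface` each time you see the session again.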

### Tags on a local session

Users can set tags, such as a cost code, on a local Claude Code or Cowork session that isn’t in a claude.ai project. Tags are available to [eligible Claude Enterprise organizations](https://support.claude.com/en/articles/18251257-track-spend-by-cost-code-with-project-tags).

All three local session endpoints return the session’s tags in a `tags` object. The object has the same format as a [chat’s `tags` object](https://platform.claude.com/docs/en/manage-claude/compliance-content-data#tags-on-a-chat). If the API can’t read one session’s tags, the whole request returns a 503 error. Retry it with backoff, as [Local sessions temporarily unavailable](https://platform.claude.com/docs/en/manage-claude/compliance-errors#local-sessions-temporarily-unavailable) describes.

`tags` holds the tags sent with the session’s latest retained Claude API call, so a tag change appears only after the session’s next call. `tags` is `{}` in cases such as these:

* The latest call had no tags or was made in a claude.ai project.
* The session’s organization isn’t eligible for tags.
* The session’s organization uses a [customer-managed encryption key](https://platform.claude.com/docs/en/manage-claude/cmek).

The [Activity Feed](https://platform.claude.com/docs/en/manage-claude/compliance-activity-feed) doesn’t record tag changes on local sessions. To keep tags current, poll with overlapping `updated_at.gte` windows, as [Sessions on users’ machines (local sessions)](https://platform.claude.com/docs/en/manage-claude/compliance-sessions#retrieve-local-sessions) describes.
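
If you need a history of tag changes, one option is to compare each polled session with the tags you last saw. This is a minimal sketch; `record_tag_changes` and the `last_seen` store are hypothetical.

```python
from typing import Dict, Iterable, List, Optional, Tuple


def record_tag_changes(
    last_seen: Dict[str, dict],  # hypothetical store: session id -> tags
    sessions: Iterable[dict],
) -> List[Tuple[str, Optional[dict], dict]]:
    """Return (session id, previous tags, current tags) for each observed change."""
    changes = []
    for session in sessions:
        previous = last_seen.get(session["id"])  # None on first sighting
        current = dict(session["tags"])
        if previous != current:
            changes.append((session["id"], previous, current))
            last_seen[session["id"]] = current
    return changes
```

This approach sees only the tags present at each poll, so a value that is set and replaced between two polls goes unrecorded. A change to `{}` is also not proof that the user removed the tags, because `{}` has several causes.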

### Retrieve a local session transcript

The messages endpoint returns the session’s transcript, reconstructed from the captured Claude API calls: user prompts, assistant text, tool calls, and the text portions of tool results, all returned as they were sent apart from size truncation. Nothing masks URLs, credentials, or personal data in that content, so treat transcripts as sensitive. The transcript omits or replaces the following:

* Thinking blocks are never included.
* The request’s system prompt is never returned. A marker message reading `[system prompt content not shown]` stands in for it (normally once for each session; a session with no available content carries no marker).
* Tool definitions and MCP server configuration are not part of the transcript.
* Images, PDFs, and other binary or structured blocks are not returned. Each appears as a `text` block reading `[<block type> content not shown]` (for example, `[image content not shown]`) with `truncated` set to `true`. Non-text items inside a tool result, such as [web search](https://platform.claude.com/docs/en/agents-and-tools/tool-use/web-search-tool) results or the output of the [code execution tool](https://platform.claude.com/docs/en/agents-and-tools/tool-use/code-execution-tool), are replaced by one `[N non-text item(s) not shown]` entry, and the tool result block’s `truncated` is `true`. The matching tool call, with the search query or the code in its `input`, is still returned.
* Citation metadata on `text` blocks, such as the source citations on an answer that draws on web search results, is omitted. The text itself is returned, and the block carries `truncated` set to `true`.
* [Connector text kept in a file](https://platform.claude.com/docs/en/manage-claude/compliance-sessions#connector-text-in-files) is not returned with the connector call. The call’s `input` shows only a reference to the file, and a saved result shows only the file’s path and a short preview.
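
An export can flag where content was withheld by matching these placeholders. The following sketch is a heuristic: the placeholder text and block fields come from this page, while the function name and the regular expressions are the example's own.

```python
import re
from typing import List

CONTENT_MARKER = re.compile(r"\[.+ content not shown\]")
NON_TEXT_MARKER = re.compile(r"\[\d+ non-text item\(s\) not shown\]")


def find_placeholders(block: dict) -> List[str]:
    """Hypothetical helper: return the placeholder strings in one content block."""
    # Placeholders come with truncated set to true, which filters out
    # untruncated text that happens to contain the same wording.
    if not block.get("truncated"):
        return []
    if block["type"] == "text":
        return [block["text"]] if CONTENT_MARKER.fullmatch(block["text"]) else []
    if block["type"] == "tool_result":
        return [
            entry["text"]
            for entry in block["content"]
            if NON_TEXT_MARKER.fullmatch(entry["text"])
        ]
    return []
```

A block with `truncated` set to `true` and no placeholder was flagged for some other reason, for example size truncation, omitted citation metadata, or because it is the bracketed explanatory text that starts a marker or client-asserted message.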

Project instruction files such as `CLAUDE.md` appear as ordinary user-role content. Skill content appears when the client sends it as message content, and it is not distinguished from other user text. For a coverage summary, see the [Compliance API FAQ](https://platform.claude.com/docs/en/manage-claude/compliance-faq#data-coverage-and-retention); for a table comparing local sessions with remote sessions and OpenTelemetry logging, see [Endpoint families and coverage](https://platform.claude.com/docs/en/manage-claude/compliance-sessions#endpoint-families-and-coverage).

The following request retrieves the first page of one session’s transcript.

```bash cURL
curl --fail-with-body -sS \
  "https://api.anthropic.com/v1/compliance/apps/sessions/local/clls_01HxKpLmNoPqRsTuVwXyZaBc/messages" \
  -H "x-api-key: $ANTHROPIC_COMPLIANCE_ACCESS_KEY" \
  -H "anthropic-version: 2026-10-21"
```

```json Response
{
  "session": {
    "type": "compliance_local_session",
    "id": "clls_01HxKpLmNoPqRsTuVwXyZaBc",
    "organization_uuid": "9a1e0000-0000-0000-0000-000000000000",
    "workspace_id": "wrkspc_01SvYKoWVRVHoEbwESNvzYdR",
    "user": {
      "id": "user_01GpKpLmNoPqRsTuVwXyZaBc",
      "email_address": null
    },
    "product_surface": "cowork",
    "created_at": "2026-07-09T14:02:11Z",
    "updated_at": "2026-07-09T14:02:38Z",
    "tags": {
      "cost_code": "CC-4410"
    }
  },
  "data": [
    {
      "type": "compliance_local_session_message",
      "id": "clsm_01J4KpLmNoPqRsTuVwXyZaBa",
      "role": "user",
      "model": null,
      "created_at": "2026-07-09T14:02:11Z",
      "provenance": {
        "type": "synthetic_marker"
      },
      "content": [
        {
          "type": "text",
          "text": "[system prompt content not shown]",
          "truncated": true
        }
      ]
    },
    {
      "type": "compliance_local_session_message",
      "id": "clsm_01J4KpLmNoPqRsTuVwXyZaBc",
      "role": "user",
      "model": null,
      "created_at": "2026-07-09T14:02:11Z",
      "provenance": null,
      "content": [
        {
          "type": "text",
          "text": "Fix the failing test in tests/auth_test.py",
          "truncated": false
        }
      ]
    },
    {
      "type": "compliance_local_session_message",
      "id": "clsm_01J4KpLmNoPqRsTuVwXyZaBd",
      "role": "assistant",
      "model": "claude-opus-5-6",
      "created_at": "2026-07-09T14:02:11Z",
      "provenance": null,
      "content": [
        {
          "type": "text",
          "text": "I'll read the test file first.",
          "truncated": false
        },
        {
          "type": "tool_use",
          "id": "toolu_01AbCdEfGhIjKlMnOpQrSt",
          "name": "Read",
          "input": "{\"file_path\":\"tests/auth_test.py\"}",
          "truncated": false
        }
      ]
    },
    {
      "type": "compliance_local_session_message",
      "id": "clsm_01J4KpLmNoPqRsTuVwXyZaBe",
      "role": "user",
      "model": null,
      "created_at": "2026-07-09T14:02:38Z",
      "provenance": null,
      "content": [
        {
          "type": "tool_result",
          "tool_use_id": "toolu_01AbCdEfGhIjKlMnOpQrSt",
          "name": "Read",
          "is_error": false,
          "content": [
            {
              "type": "text",
              "text": "def test_login_expiry():\n    ..."
            }
          ],
          "truncated": false
        }
      ]
    },
    {
      "type": "compliance_local_session_message",
      "id": "clsm_01J4KpLmNoPqRsTuVwXyZaBf",
      "role": "assistant",
      "model": "claude-opus-5-6",
      "created_at": "2026-07-09T14:02:38Z",
      "provenance": null,
      "content": [
        {
          "type": "text",
          "text": "The test was asserting on a stale expiry timestamp. I've updated it.",
          "truncated": false
        }
      ]
    }
  ],
  "next_page": null
}
```

The response embeds a `session` envelope alongside the paginated `data` array. The first record in this example is the marker that stands in for the request’s system prompt; its `provenance` is described later in this section. On this endpoint `user.email_address` is always `null`: the messages endpoint does not resolve email addresses, so a `null` here does not mean the user’s account was deleted. To attribute a session to an email address, join `user.id` against the [list endpoint](https://platform.claude.com/docs/en/manage-claude/compliance-sessions#retrieve-local-sessions) or the retrieve endpoint (`GET /v1/compliance/apps/sessions/local/{session_id}`).
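
The join might look like the following sketch, which builds a lookup from list results. The field names come from the example responses; the function names are hypothetical.

```python
from typing import Dict, Iterable, Optional


def email_index(listed_sessions: Iterable[dict]) -> Dict[str, str]:
    """Hypothetical helper: map user.id to email from list or retrieve results."""
    index = {}
    for session in listed_sessions:
        email = session["user"]["email_address"]
        if email is not None:
            index[session["user"]["id"]] = email
    return index


def transcript_email(transcript: dict, index: Dict[str, str]) -> Optional[str]:
    """Hypothetical helper: resolve the email for a messages response."""
    # The envelope's own email_address is always null, so join on user.id.
    return index.get(transcript["session"]["user"]["id"])
```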

Messages are returned oldest first by default; pass `order=desc` to reverse. Pagination uses the same `page`/`next_page` scheme as the list endpoint, with a `limit` default of 100 and a max of 1,000. A page can end early when the response reaches its size limit, so a page with fewer than `limit` messages does not mean you have reached the end; keep paginating until `next_page` is `null`.

Page cursors are bound to the session and sort order they were issued under, and a walk’s cursors expire 24 hours after its first page: an expired cursor returns [400 Bad Request](https://platform.claude.com/docs/en/manage-claude/compliance-errors#400-bad-request) telling you to restart without the `page` parameter, and the restarted walk reflects the current retention boundary. A cursor issued for a different session or `order` also returns 400, as an invalid cursor.
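
A walk over one transcript can be sketched as follows. The sketch assumes `jq` and assumes that the messages path is the retrieve endpoint's path followed by `/messages`. The function name is hypothetical.

```bash
# Hypothetical helper: print every message in a local session, one JSON object per line.
# Assumption: the messages path is /sessions/local/{session_id}/messages.
fetch_local_transcript() {
  local page="" body
  local url="https://api.anthropic.com/v1/compliance/apps/sessions/local/$1/messages"
  while :; do
    # The page parameter is sent only after the first request.
    body=$(curl --fail-with-body -sS -G "$url" \
      -H "x-api-key: $ANTHROPIC_COMPLIANCE_ACCESS_KEY" \
      -H "anthropic-version: 2026-10-21" \
      --data-urlencode "limit=1000" \
      ${page:+--data-urlencode "page=$page"}) || {
      printf '%s\n' "$body" >&2
      return 1
    }
    printf '%s' "$body" | jq -c '.data[]'
    # Stop on a null next_page, never on a short page.
    page=$(printf '%s' "$body" | jq -r '.next_page // empty')
    [ -n "$page" ] || break
  done
}
```

If the function fails on an expired cursor, discard its partial output and call it again. Each call starts without `page`, so a second call is a restarted walk.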

On a very large session, the messages endpoint can return a 400 with a message saying that the page is too large to read; see [Transcript page too large](https://platform.claude.com/docs/en/manage-claude/compliance-errors#transcript-page-too-large). Do not retry that request. If it used `order=desc`, read that session oldest first from its first page instead, with no `order` and no `page`, and set your client’s request timeout to at least 5 minutes. If an oldest-first page returns the same error, follow the steps in that entry of the errors guide.

On a very large session, the messages endpoint might also return a 429 whose `error.details.error_code` is `transcript_read_server_busy`. This error does not mean that your organization exceeded a rate limit. Unlike the 400, it should be retried: wait the number of seconds in the `retry-after` header, then send the same request again, unchanged (with the same `page` value, if it had one). See [Server busy reading large transcripts](https://platform.claude.com/docs/en/manage-claude/compliance-errors#server-busy-reading-large-transcripts).
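
One way to apply this rule is the following sketch, which assumes `jq`. The function name and the limit of five attempts are assumptions for illustration, not values that the API defines. If the `retry-after` header is absent, the sketch falls back to exponential backoff (start at 1 second, double up to 60 seconds).

```bash
# Hypothetical helper: fetch one page, retrying only the server-busy 429.
# $1: full request URL, query string included. $2: file that receives the body.
# Prints the final HTTP status code.
get_page_with_busy_retry() {
  local headers http_status code delay attempt backoff=1
  headers=$(mktemp)
  for attempt in 1 2 3 4 5; do  # Assumption: five attempts at most.
    http_status=$(curl -sS "$1" -D "$headers" -o "$2" -w '%{http_code}' \
      -H "x-api-key: $ANTHROPIC_COMPLIANCE_ACCESS_KEY" \
      -H "anthropic-version: 2026-10-21")
    # Any other status, including the page-too-large 400, ends the loop.
    [ "$http_status" = "429" ] || break
    code=$(jq -r '.error.details.error_code // empty' "$2")
    [ "$code" = "transcript_read_server_busy" ] || break
    [ "$attempt" -lt 5 ] || break
    # Header names are case-insensitive, and header lines end in CRLF.
    delay=$(tr -d '\r' <"$headers" | awk 'tolower($1) == "retry-after:" { print $2 }')
    sleep "${delay:-$backoff}"  # Exponential backoff when the header is absent.
    backoff=$((backoff * 2 > 60 ? 60 : backoff * 2))
  done
  rm -f "$headers"
  printf '%s\n' "$http_status"
}
```

Passing the complete URL as one argument keeps every retry identical to the first request, including its `page` value.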

Each message carries a `role` (`user` or `assistant`) and a `content` array of `text`, `tool_use`, and `tool_result` blocks. It also carries a `model`: on an assistant turn captured from the Claude API, this is the model that served the turn. The `model` is `null` on user messages and on any assistant message whose `provenance` is set, because client-asserted history and synthetic markers were not produced by a model and the serving model is unknown for unavailable content.

* A `text` block carries `text` and `truncated`.
* A `tool_use` block carries `id`, `name`, `input`, and `truncated`, where `input` is a JSON-encoded string rather than an object.
* A `tool_result` block carries `tool_use_id`, `name`, `is_error`, a `content` array of `text` entries, and `truncated`.

MCP tool calls and results, and most server tool calls and results, are normalized into these same `tool_use` and `tool_result` shapes; any other block type appears as a `[<block type> content not shown]` placeholder.

A message `id` is stable while the turn is retained. Every message reconstructed from the same inference call carries that call’s timestamp, so consecutive messages often share a `created_at` value; preserve the returned order rather than re-sorting by timestamp.

Each message also carries a `provenance` field describing how its content was captured. `provenance` is `null` for verified content captured by the Claude API, which is the common case. Otherwise it is an object whose `type` marks the exception:

* `content_unavailable` means the content cannot be returned. The `content` array is empty, and `provenance.reason` states why:
  * `not_captured` means no content is available for the turn. It does not prove that no record was stored: content that Anthropic’s data-handling policies withhold from the Compliance API is reported with the same reason, and so are individual turns within an otherwise captured session that are unavailable for such reasons. An unusable customer-managed key is the one exception and returns [503 Service Unavailable](https://platform.claude.com/docs/en/manage-claude/compliance-errors#local-sessions-temporarily-unavailable) instead.
  * `client_aborted` means the client closed the connection or canceled the request before the response completed, so the turn’s response was not captured; any partial output already streamed to the client is not included, and this reason applies to assistant-role turns only.
  * `cmek_key_revoked` is reserved for content encrypted under your organization’s customer-managed key when that key is unavailable (for example, revoked). It is not currently returned, because an unusable key produces a 503 instead, but handle it for forward compatibility.
  * `retention_elapsed` means the content aged past retention.
  * `oversize` means a single message exceeded the per-message size bound; the message is still returned, with an empty `content` array.
* `client_asserted` marks assistant messages that the client supplied as conversation history and that could not be matched to a captured response; their authorship is not verified.
* `synthetic_marker` marks records generated by the endpoint itself, such as the marker that stands in for the system prompt. When the client rewrites or compacts its conversation history mid-session (for example, after context compaction), the transcript inserts a marker message at that point and continues with the new content the client sent. When your organization has a finite retention period and that new content includes assistant messages, the transcript withholds the new content up to and including its last assistant message (a second marker notes this) and shows only the user messages after that point, followed by the rest of the session.

Marker and client-asserted messages start with a bracketed explanatory `text` block flagged `truncated: true`, for example `[system prompt content not shown]`. Treat these records as present but unavailable or unverified rather than missing, and tolerate unrecognized `provenance` types and reasons.
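
As a minimal sketch, assuming `jq`, an export can label each message by provenance and pass unknown types through instead of failing. The function name and the labels are hypothetical; they are not API values.

```bash
# Hypothetical helper: read a messages response on stdin and print "id<TAB>label".
# The labels are illustrative. Unrecognized types are kept with an "other:" prefix.
label_messages() {
  jq -r '.data[] | [.id, (
      if .provenance == null then "verified"
      elif .provenance.type == "content_unavailable"
        then "unavailable:" + (.provenance.reason // "unknown")
      elif .provenance.type == "client_asserted" then "unverified"
      elif .provenance.type == "synthetic_marker" then "marker"
      else "other:" + (.provenance.type // "unknown")
      end
    )] | @tsv'
}
```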

Two parameters cap how many bytes of each tool block are returned: `tool_use_input_max_bytes` and `tool_result_max_bytes`, both defaulting to 10,000 bytes. Pass `-1` for the server maximum (about 1 MiB for each string); `0` returns [400 Bad Request](https://platform.claude.com/docs/en/manage-claude/compliance-errors#400-bad-request), and values above the maximum are clamped to it. A string that exceeds either cap is cut on a character boundary and has an in-band suffix appended (for example, `…[truncated; pass tool_result_max_bytes=-1 for the server max]`), and its block carries `"truncated": true`. A truncated `tool_use` `input` is therefore not valid JSON, so parse tool inputs only from untruncated blocks (or raise the cap and refetch). Blocks of type `text` are always capped at the same server maximum of about 1 MiB; no parameter raises it, and a `text` block cut at that bound also carries `"truncated": true`.
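
The following sketch, which assumes `jq`, decodes `input` only when the block is untruncated and flags the other blocks. The function name and the `refetch` output field are hypothetical.

```bash
# Hypothetical helper: read a messages response on stdin and print one object per tool call.
# Untruncated inputs are decoded from their JSON string form.
# Truncated inputs are not valid JSON, so they get an illustrative "refetch" flag instead.
parsed_tool_inputs() {
  jq -c '.data[].content[]
    | select(.type == "tool_use")
    | if .truncated then {id, name, refetch: true}
      else {id, name, input: (.input | fromjson)}
      end'
}
```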

Claude Science calls connectors (MCP servers) from code that it runs through its `repl` tool, not as separately named tools, so no block in a Claude Science transcript is named after a connector. Each connector call appears in the code inside a `repl` `tool_use` block’s `input` (for example, a `host.mcp("<server>", "<tool>", ...)` call), and connector output appears in the matching `tool_result` only where that code printed it. Cowork and Claude Code sessions differ: they call each connector tool under its own `mcp__<server>__<tool>` name, which is the `name` of the `tool_use` block. To monitor connector use in Claude Science sessions, parse the `input` string and match on the code it contains rather than on a tool name. Pass `tool_use_input_max_bytes=-1` for these sessions so that a long code input is returned up to the server maximum instead of being cut at the 10,000-byte default before the connector call appears.
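
A rough way to cover both styles is the following sketch. It assumes `jq`, server names that contain no double underscore, and `host.mcp` calls whose first two arguments are double-quoted literals. It searches every string in the decoded `input`, so it does not depend on which key holds the code. The function name is hypothetical.

```bash
# Hypothetical helper: read a messages response on stdin and print "server/tool" per call.
# Assumption: host.mcp calls use double-quoted literals for the server and tool names.
# Assumption: server names do not contain "__".
connector_calls() {
  # A truncated repl input cannot be decoded, so it is reported for a refetch.
  jq -r --arg re 'host\.mcp\(\s*"([^"]+)"\s*,\s*"([^"]+)"' '
    .data[].content[]
    | select(.type == "tool_use")
    | if (.name | startswith("mcp__"))
        then .name | ltrimstr("mcp__") | sub("__"; "/")
      elif .name == "repl" and .truncated then "refetch " + .id
      elif .name == "repl"
        then .input | fromjson | .. | strings | scan($re) | join("/")
      else empty
      end'
}
```

A pattern match misses calls whose names are built from variables, so treat the output as a starting point for review rather than a complete record.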

Transcript content honors the retention period described under [Sessions on users’ machines](https://platform.claude.com/docs/en/manage-claude/compliance-sessions#retrieve-local-sessions). When a session’s earliest calls have aged past it, the transcript starts with a single `content_unavailable` placeholder with `reason` of `retention_elapsed`, and the retained messages follow. When every call in a session has aged out, the messages endpoint returns [404 Not Found](https://platform.claude.com/docs/en/manage-claude/compliance-errors#404-not-found), as it does for sessions in organizations your key cannot read, sessions that do not exist, and sessions for which zero data retention is in effect. A malformed session ID returns [400 Bad Request](https://platform.claude.com/docs/en/manage-claude/compliance-errors#400-bad-request).

## Sessions in the cloud (remote sessions)

Cowork sessions started on claude.ai web or mobile and Claude Tag sessions started in Slack run in the cloud in Anthropic-managed environments; Claude Tag sessions can also run on a self-hosted runner pool. The Compliance API exposes these remote sessions through two endpoints: `GET /v1/compliance/apps/sessions/remote` lists session metadata, and `GET /v1/compliance/apps/sessions/remote/{session_id}/messages` returns one session’s transcript. Both require the `read:compliance_user_data` scope, and both count against the shared Compliance API rate limit plus a second request budget specific to these endpoints; see [429 Too Many Requests](https://platform.claude.com/docs/en/manage-claude/compliance-errors#429-too-many-requests).

The list endpoint defaults to organization-wide scope: leave off `organization_ids[]` to include every claude.ai organization your key can read, or pass up to 500 values to narrow the scope. To scope the list to specific users instead, pass 1–10 `user_ids[]` values. Obtain the IDs from [List organization users](https://platform.claude.com/docs/en/manage-claude/compliance-org-data#list-organization-users). The filter matches the session’s owning user, so agent-owned sessions, including agent-owned Claude Tag sessions, are excluded whenever `user_ids[]` is set. Bound the results in time with `created_at` range parameters (`gte`, `gt`, `lt`, `lte`, in RFC 3339 format). There is no `scheduled_task_id` filter. To list sessions by their latest activity instead, see [Poll for sessions with new activity](https://platform.claude.com/docs/en/manage-claude/compliance-sessions#poll-for-sessions-with-new-activity). The following request lists sessions created since a given date.

```bash cURL
curl --fail-with-body -sS -G \
  "https://api.anthropic.com/v1/compliance/apps/sessions/remote" \
  -H "x-api-key: $ANTHROPIC_COMPLIANCE_ACCESS_KEY" \
  -H "anthropic-version: 2026-10-21" \
  --data-urlencode "created_at.gte=2026-06-01T00:00:00Z" \
  --data-urlencode "limit=100"
```

```json Response
{
  "data": [
    {
      "id": "cse_01WpQrStUvXyZaBcDeFgHjK6",
      "organization_uuid": "91012d09-e48b-438e-a489-1bebfd8fa6f9",
      "user": {
        "id": "user_01WxYzAbCdEfGhJkMnPqRsTu",
        "email_address": "user@example.com"
      },
      "agent_id": null,
      "started_by_user": null,
      "status": "active",
      "created_at": "2026-07-01T17:04:05Z",
      "updated_at": "2026-07-01T18:00:41Z",
      "product_surface": "cowork_remote",
      "claude_project_id": "claude_proj_01KGp4eZNug9ri4kE35RSppq",
      "scheduled_task_id": null,
      "tags": {}
    },
    {
      "id": "cse_01TkNpRsUvWxYzAbCdEfGhJ4",
      "organization_uuid": "91012d09-e48b-438e-a489-1bebfd8fa6f9",
      "user": {
        "id": "user_01WxYzAbCdEfGhJkMnPqRsTu",
        "email_address": "user@example.com"
      },
      "agent_id": null,
      "started_by_user": null,
      "status": "archived",
      "created_at": "2026-06-28T09:15:22Z",
      "updated_at": "2026-06-28T09:47:10Z",
      "product_surface": "cowork_remote",
      "claude_project_id": null,
      "scheduled_task_id": "trig_01HnRsTuVwXyZaBcDeFgHjK7",
      "tags": {
        "cost_code": "CC-4410"
      }
    }
  ],
  "next_page": "page_AAEfMk93cXpYdGxrZXk"
}
```

By default (`order_by=created_at`), results are sorted in reverse chronological order (newest first) by `created_at`. Each response holds at most `limit` results (default 100, max 500). The endpoint paginates with `page` and `next_page` tokens (see [Paginate results](https://platform.claude.com/docs/en/manage-claude/compliance-activity-feed#paginate-results)): pass the response’s `next_page` value back as the `page` query parameter on the next request, and stop when `next_page` is `null`.
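
The loop can be sketched as follows, assuming `jq`. The function name is hypothetical. Any arguments you pass are forwarded to `curl` on every page, so the filters stay the same for the whole walk.

```bash
# Hypothetical helper: print every remote session, one JSON object per line.
# Extra arguments (for example, filters) are repeated on each request.
list_remote_sessions() {
  local page="" body
  while :; do
    body=$(curl --fail-with-body -sS -G \
      "https://api.anthropic.com/v1/compliance/apps/sessions/remote" \
      -H "x-api-key: $ANTHROPIC_COMPLIANCE_ACCESS_KEY" \
      -H "anthropic-version: 2026-10-21" \
      --data-urlencode "limit=500" "$@" \
      ${page:+--data-urlencode "page=$page"}) || {
      printf '%s\n' "$body" >&2
      return 1
    }
    printf '%s' "$body" | jq -c '.data[]'
    # An empty value here means next_page was null.
    page=$(printf '%s' "$body" | jq -r '.next_page // empty')
    [ -n "$page" ] || break
  done
}
```

For example, `list_remote_sessions --data-urlencode "user_ids[]=user_01WxYzAbCdEfGhJkMnPqRsTu"` lists the sessions that one user owns.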

A session is owned by either a user or an agent, never both. For user-owned sessions, `user` carries the owner’s ID and email address (`email_address` is `null` when the user is no longer a member of an organization your key can read) and `agent_id` is `null`. For agent-owned sessions (for example, a Claude Tag session started by a Slack mention), `user` is `null` and `agent_id` carries the agent’s ID (prefix `cagt_`). On those sessions, `started_by_user` identifies the human who started the session when one is recorded, so it can be `null` on a Claude Tag session. On user-owned sessions, `started_by_user` is `null`.
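
As a minimal sketch, assuming `jq`, an export can reduce these fields to an owner and an accountable person. The function name and the `owner_type`, `owner_id`, and `human` output fields are hypothetical. The sketch copies `started_by_user` as is and makes no assumption about its shape.

```bash
# Hypothetical helper: read a list response on stdin and print one object per session.
# "human" is the owning user, else the recorded starter, else null.
session_owners() {
  jq -c '.data[] | {
    id,
    owner_type: (if .agent_id != null then "agent" else "user" end),
    owner_id: (.agent_id // .user.id),
    human: (.user // .started_by_user)
  }'
}
```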

Each run of a Cowork scheduled task in the cloud takes place in a session that has the same owner as the task. When a user creates the task in Cowork, those sessions are user-owned: `user` identifies that user, and `agent_id` and `started_by_user` are `null`. A `user_ids[]` filter that names that user matches these sessions. A run can start a new session or continue an existing one. When a run continues an existing session, that session’s `created_at` is when the session began, not when the run took place.

`scheduled_task_id` (prefix `trig_`) is the ID of the task whose run started the session; the task might no longer exist. It is `null` when no task is recorded, even if a task started or ran in the session. A run that continues an existing session does not change the session’s `scheduled_task_id`. No session field carries the task’s name or schedule.

`claude_project_id` is the ID of the [claude.ai project](https://platform.claude.com/docs/en/manage-claude/compliance-content-data#retrieve-projects-and-attachments) the session belongs to (prefix `claude_proj_` or, in the new projects experience, `chan_`), or `null` when the session is not in a project. It can also be `null` for a session that remains after its project in the new projects experience is deleted. See [Content the delete can leave](https://platform.claude.com/docs/en/manage-claude/compliance-content-data#content-the-delete-can-leave).

`status` is one of `pending`, `active`, `paused`, `archived`, or `failed`. A session is `pending` while it is being provisioned; a `pending` session has no transcript yet, and the messages endpoint returns 404 for it until provisioning completes. Sessions that have been deleted are never returned.

`product_surface` (string or `null`) identifies the product that created the session:

* `claude_projects` is for sessions in the new projects experience. See [List a project’s sessions](https://platform.claude.com/docs/en/manage-claude/compliance-sessions#list-a-projects-sessions).
* `cowork_remote` is for Cowork sessions in the cloud, including sessions started on claude.ai web or mobile and cloud runs of Cowork scheduled tasks.
* `claude_tag` is for Claude Tag sessions started in Slack.

To retrieve a chat in the unified Claude experience, including the part that ran in the cloud, use the chat endpoints ([Get chat messages](https://platform.claude.com/docs/en/api/compliance/apps/chats/messages/list)). The remote session list also returns the sessions that such a chat continues in, as `cowork_remote`, so an export of both chats and remote sessions contains most of that work twice. Each record can hold content that the other does not, so keep both. For example, user messages in the remote session do not include attached files or long pasted text, and they usually do not indicate that this content exists. The chat lists it in `files`. For content that the chat does not include, see [What chat messages do not return](https://platform.claude.com/docs/en/manage-claude/compliance-content-data#what-chat-messages-do-not-return).

<Note>
  **Build forward-compatible handlers.** Pass through unrecognized `status` and `product_surface` values, and ignore fields your handler does not expect, so your integration keeps working as new statuses and product surfaces ship.
</Note>

### Tags on a remote session

Users can set tags, such as a cost code, on a session that they own and that isn’t in a project. Tags are available to [eligible Claude Enterprise organizations](https://support.claude.com/en/articles/18251257-track-spend-by-cost-code-with-project-tags).

Both remote session endpoints return the session’s tags in a `tags` object. The object has the same format as a [chat’s `tags` object](https://platform.claude.com/docs/en/manage-claude/compliance-content-data#tags-on-a-chat). If the API can’t read one session’s tags, the whole request returns a 503 error. Retry the request with backoff, as described under [500 Internal Server Error](https://platform.claude.com/docs/en/manage-claude/compliance-errors#500-internal-server-error).

A session with no tags has `{}`. A session can also have `{}` in cases such as these:

* The session is in a project.
* The session is stored under a [customer-managed encryption key](https://platform.claude.com/docs/en/manage-claude/cmek).
* The session’s organization isn’t eligible for tags.

To get one session’s current tags, read `session.tags` in its [transcript response](https://platform.claude.com/docs/en/manage-claude/compliance-sessions#retrieve-a-remote-session-transcript). In that response, `claude_project_id` is always `null`. If `tags` is `{}`, use the list endpoint to see whether the session is in a project.

Polling by `updated_at` can miss a tag change. To follow tag changes, read the `ccr_session_tags_updated` activity in the [Activity Feed](https://platform.claude.com/docs/en/manage-claude/compliance-activity-feed). This activity has the following limits:

* The activity lists the IDs of the tag keys that changed, never a tag key’s text or a value. To read a tag key’s text, see [Tags on a chat](https://platform.claude.com/docs/en/manage-claude/compliance-content-data#tags-on-a-chat).
* Moving the session into or out of a project doesn’t record the activity.
* When a chat continues in a session, a tag change on that session records `claude_chat_tags_updated` instead.

### List a project’s sessions

In the [new projects experience](https://platform.claude.com/docs/en/manage-claude/compliance-content-data#the-new-projects-experience), a project’s conversation and each of its threads run as one or more remote sessions. On each one, `product_surface` is `claude_projects` and `claude_project_id` is the project’s ID. `user` identifies the project’s owner, and `agent_id` is `null`. A thread that runs on a user’s machine can also be returned as a local session, and no field links the two.

The remote session list returns these sessions, but it can leave some out:

* With or without a project filter, the list can leave out sessions that started before November 13, 2026.
* Without the filter, the list also leaves out sessions that started before the Compliance API covered these projects for your organization. Use the filter to list those.
* Without the filter, the list also leaves out runs of the project’s Claude Code scheduled tasks that have a session of their own.

To list only the sessions of specific projects, pass 1–10 `project_ids[]` values. The filter takes only the IDs of projects in the new projects experience (`is_coordinated` is `true`), which you can get from [List projects](https://platform.claude.com/docs/en/api/compliance/apps/projects/list). The request must cover exactly one organization: if your key can read several, pass the project’s `organization_uuid` as the only `organization_ids[]` value. You cannot combine the filter with `user_ids[]`. The filter accepts projects that together hold up to 5,000 sessions. A request that breaks one of these rules returns a 400. See [Invalid project filter](https://platform.claude.com/docs/en/manage-claude/compliance-errors#invalid-project-filter). The following request lists one project’s sessions.

```bash cURL
curl --fail-with-body -sS -G \
  "https://api.anthropic.com/v1/compliance/apps/sessions/remote" \
  -H "x-api-key: $ANTHROPIC_COMPLIANCE_ACCESS_KEY" \
  -H "anthropic-version: 2026-10-21" \
  --data-urlencode "organization_ids[]=91012d09-e48b-438e-a489-1bebfd8fa6f9" \
  --data-urlencode "project_ids[]=chan_01Hq7ZkXw3Tn5vB8mRc2LdPy"
```

```json Response
{
  "data": [
    {
      "id": "cse_01RmTvWxYzAbCdEfGhJkMnP8",
      "organization_uuid": "91012d09-e48b-438e-a489-1bebfd8fa6f9",
      "user": {
        "id": "user_01WxYzAbCdEfGhJkMnPqRsTu",
        "email_address": "user@example.com"
      },
      "agent_id": null,
      "started_by_user": null,
      "status": "active",
      "created_at": "2026-12-01T16:20:11Z",
      "updated_at": "2026-12-01T16:42:57Z",
      "product_surface": "claude_projects",
      "claude_project_id": "chan_01Hq7ZkXw3Tn5vB8mRc2LdPy",
      "scheduled_task_id": null,
      "tags": {}
    }
  ],
  "next_page": null
}
```

The filter returns scheduled task runs that take place in the project conversation or a thread.

The filter can also return runs of the project’s scheduled tasks that have their own session, if those runs started on or after November 24, 2026. In addition, it returns most sessions that moved into the project from a classic project. These sessions keep their own `product_surface`, such as `cowork_remote`, or `null` for a run of a Claude Code scheduled task.

Apart from threads on a user’s machine, the filter does not return sessions that one of the project’s sessions starts for a user. The project’s `chats_count` does not count them either.

### Poll for sessions with new activity

To keep an export current, list every session once in the default order. Then, poll with `order_by=updated_at` and `updated_at.gte` (or `updated_at.gt`) to list the sessions that were active since a given time, least recently active first. On this endpoint, `updated_at` is the time of a session’s latest transcript activity. The list can include sessions that were last active shortly before the time you pass. The following request lists sessions with activity since a given time.

```bash cURL
curl --fail-with-body -sS -G \
  "https://api.anthropic.com/v1/compliance/apps/sessions/remote" \
  -H "x-api-key: $ANTHROPIC_COMPLIANCE_ACCESS_KEY" \
  -H "anthropic-version: 2026-10-21" \
  --data-urlencode "order_by=updated_at" \
  --data-urlencode "updated_at.gte=2026-12-03T08:00:00Z" \
  --data-urlencode "limit=500"
```

Each entry has the same fields as in the default order. Do the following on each run:

* **Start about 2 hours before your last completed run started.** A run is complete when it reaches a `null` `next_page` and you have fetched its transcripts. Count the first listing in the default order as a run. Record when each run starts, and set the next run’s `updated_at.gte` to about 2 hours before the last completed run’s start. Don’t use the latest `updated_at` that you received. `updated_at` can trail the activity (by 1 hour or more in a long turn), and times can be stored out of order: one session’s earlier time can be stored after another session’s later time.
* **Follow `next_page` until it is `null`,** with the same parameters on every page. The list follows new activity and ends when it reaches the present.
* **Deduplicate on `id`.** Overlapping runs return a session more than once, and so can one run if the session is active during it. Keep the latest entry, fetch the session’s transcript again even if its `updated_at` has not changed, and deduplicate its messages on `id`.
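
The session deduplication step can be sketched as follows. It assumes `jq` and input with one session object per line, in the order you received them. The function name is hypothetical.

```bash
# Hypothetical helper: keep the most recently received entry for each session id.
# Assumption: stdin holds one session object per line, in the order received.
latest_session_entries() {
  # A later entry overwrites an earlier one that has the same id.
  jq -cs 'reduce .[] as $s ({}; .[$s.id] = $s) | .[]'
}
```

Fetch the transcript of every session in the output, whether or not its `updated_at` changed.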

On the first page, `updated_at.gte` or `updated_at.gt` must be within the last 30 days. After a longer break, list every session in the default order once, then poll again.
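
The 2-hour overlap and the 30-day limit together decide how the next run starts. The following minimal sketch assumes `jq` and run start times recorded in UTC without fractional seconds. The function name and its output format are hypothetical.

```bash
# Hypothetical helper: choose between a poll and a full listing.
# $1: start time of the last completed run. $2: current time (defaults to now).
# Assumption: both times look like 2026-12-03T10:00:00Z.
plan_next_run() {
  # Prints "poll <updated_at.gte value>", or "full" when that value is 30 days old or more.
  jq -rn --arg last "$1" --arg now "${2:-$(date -u +%Y-%m-%dT%H:%M:%SZ)}" '
    (($last | fromdateiso8601) - 2 * 3600) as $since
    | if ($now | fromdateiso8601) - $since >= 30 * 86400 then "full"
      else "poll " + ($since | todate)
      end'
}
```

For example, a last run that started at `2026-12-03T10:00:00Z` gives an `updated_at.gte` of `2026-12-03T08:00:00Z`.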

Also list every session in the default order from time to time. In rare cases, a session’s activity time is recorded late or not at all, and the poll misses that activity with no error. Fetching a session’s transcript does not depend on that time. Neither a status change nor a deletion advances `updated_at`, so the poll does not report those events either.

With `order_by=updated_at`, the only other filter that you can use is `organization_ids[]`, and `updated_at.*` filters work only with `order_by=updated_at`. A request that breaks one of these rules returns a 400. See [Invalid remote session order or filter](https://platform.claude.com/docs/en/manage-claude/compliance-errors#invalid-remote-session-order-or-filter). These requests also have a rate limit of their own. See [429 Too Many Requests](https://platform.claude.com/docs/en/manage-claude/compliance-errors#429-too-many-requests).

### Retrieve a remote session transcript

The messages endpoint returns the session’s transcript: user prompts, assistant responses, and tool calls and results. Thinking blocks and images are not included. For a coverage summary, see the [Compliance API FAQ](https://platform.claude.com/docs/en/manage-claude/compliance-faq#data-coverage-and-retention); for a table comparing remote sessions with local sessions and Cowork’s OpenTelemetry logging, see [Endpoint families and coverage](https://platform.claude.com/docs/en/manage-claude/compliance-sessions#endpoint-families-and-coverage).

A transcript does not include every message that Claude received, and not every `user` message is from a person. See [What remote session transcripts leave out](https://platform.claude.com/docs/en/manage-claude/compliance-sessions#remote-transcript-gaps).

```bash cURL
curl --fail-with-body -sS \
  "https://api.anthropic.com/v1/compliance/apps/sessions/remote/cse_01WpQrStUvXyZaBcDeFgHjK6/messages" \
  -H "x-api-key: $ANTHROPIC_COMPLIANCE_ACCESS_KEY" \
  -H "anthropic-version: 2026-10-21"
```

```json Response
{
  "session": {
    "id": "cse_01WpQrStUvXyZaBcDeFgHjK6",
    "organization_uuid": "91012d09-e48b-438e-a489-1bebfd8fa6f9",
    "user": {
      "id": "user_01WxYzAbCdEfGhJkMnPqRsTu",
      "email_address": null
    },
    "agent_id": null,
    "started_by_user": null,
    "status": "active",
    "created_at": "2026-07-01T17:04:05Z",
    "updated_at": "2026-07-01T18:00:41Z",
    "product_surface": "cowork_remote",
    "claude_project_id": null,
    "scheduled_task_id": null,
    "tags": {}
  },
  "data": [
    {
      "id": "csev_01HjKmNpQrStUvWxYzAbCdE2",
      "role": "user",
      "created_at": "2026-07-01T17:04:05Z",
      "content": [
        {
          "type": "text",
          "text": "Summarize the customer feedback in the attached spreadsheet.",
          "truncated": false
        }
      ],
      "sent_by_user_id": null,
      "content_unavailable": false
    },
    {
      "id": "csev_01BcDeFgHjKmNpQrStUvWxY4",
      "role": "assistant",
      "created_at": "2026-07-01T17:04:06Z",
      "content": [
        {
          "type": "text",
          "text": "I'll start by reading the spreadsheet...",
          "truncated": false
        }
      ],
      "sent_by_user_id": null,
      "content_unavailable": false
    }
  ],
  "next_page": null
}
```

The response embeds a `session` envelope alongside the paginated `data` array. On this endpoint, the envelope always has `user.email_address`, `started_by_user`, and `claude_project_id` set to `null`; get those values from the list endpoint instead. The envelope’s `scheduled_task_id` has the same value as on the list endpoint.

Messages are returned oldest first by default; pass `order=desc` to reverse. Pagination uses the same `page`/`next_page` scheme as the list endpoint, with a `limit` default of 100 and a max of 1,000. A page can end early when the response reaches its size limit, so a page with fewer than `limit` messages does not mean you have reached the end; keep paginating until `next_page` is `null`.

Each message carries a `role` (`user` or `assistant`) and a `content` array of `text`, `tool_use`, and `tool_result` blocks. Message `created_at` values are commit timestamps: consecutive messages can share a timestamp or slightly invert, so preserve the returned order rather than re-sorting by `created_at`. On agent-owned sessions, `sent_by_user_id` records the user who sent a given user message when one is attributable; it is `null` otherwise, including on all assistant messages. When a message’s content cannot be returned at all (for example, it exceeds size bounds), the message carries `content_unavailable` set to `true`.
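
When you combine messages from more than one fetch, remove duplicates without sorting. The following sketch assumes `jq` and input with one message object per line. The function name is hypothetical, and keeping the first copy of each message is a choice made for illustration.

```bash
# Hypothetical helper: drop repeated message ids while preserving input order.
# Assumption: stdin holds one message object per line, in the order returned.
dedupe_messages() {
  # Emit a message only the first time its id appears. Nothing is sorted.
  jq -cn 'foreach inputs as $m ({seen: {}};
    .is_new = (.seen[$m.id] | not) | .seen[$m.id] = true;
    select(.is_new) | $m)'
}
```

The sketch avoids `unique_by(.id)` because that filter sorts its output and would lose the returned order.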

Two parameters cap how many bytes of each tool block are returned: `tool_use_input_max_bytes` and `tool_result_max_bytes`, both defaulting to 10,000 bytes. Pass `-1` for the server maximum (about 1 MiB for each string); `0` returns [400 Bad Request](https://platform.claude.com/docs/en/manage-claude/compliance-errors#400-bad-request). A block cut off by either cap carries `"truncated": true`, and a truncated `tool_use` input is not valid JSON, so parse tool inputs only from untruncated blocks (or raise the cap and refetch).
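
A refetch with both caps raised can look like the following sketch. The function name is hypothetical, and the sketch requests only the first page.

```bash
# Hypothetical helper: fetch the first page of a remote transcript
# with both tool caps set to the server maximum. $1: session ID.
fetch_remote_page_uncapped() {
  curl --fail-with-body -sS -G \
    "https://api.anthropic.com/v1/compliance/apps/sessions/remote/$1/messages" \
    -H "x-api-key: $ANTHROPIC_COMPLIANCE_ACCESS_KEY" \
    -H "anthropic-version: 2026-10-21" \
    --data-urlencode "tool_use_input_max_bytes=-1" \
    --data-urlencode "tool_result_max_bytes=-1"
}
```

A string longer than the server maximum is still cut, so check `truncated` again after the refetch.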

The messages endpoint returns [404 Not Found](https://platform.claude.com/docs/en/manage-claude/compliance-errors#404-not-found) for `pending` sessions, sessions that do not exist or have been deleted, and sessions in organizations your key cannot read.

### Connector text kept in a file

In some organizations, Claude can pass connector text through a file instead of writing it in the conversation. When it does, the `tool_result` block normally ends with extra `text` entries that hold the text, so scan both tool inputs and tool results.

* **Text sent to a connector:** The `tool_use` block’s `input` holds `sha256:<hash>:<path>` in place of a long text argument. The result ends with one entry for each such reference: the line `[Text from file sha256:<hash>:<path>]`, then the text. The entry can be missing, for example when the call was denied or the user stopped Claude while it was running. It can also be missing when the text was edited before it was sent or the session ran on a self-hosted runner pool. File uploads and attachments use the same kind of reference but get no entry.
* **Connector result saved to a file:** The result holds the file’s path and a short preview. It ends with one or more entries, each with the line `[Text from file <path>]` and then saved text. These entries can be missing, for example when the result was too long to show in the conversation.

Each entry is truncated to 10,000 bytes by default. To get more, pass `tool_result_max_bytes=-1`. For [chat messages](https://platform.claude.com/docs/en/api/compliance/apps/chats/messages/list), the default is 10,000 characters, and the parameter is `tool_result_max_chars`.

A tool can return text that looks like an entry. To confirm sent text, take an untruncated entry and compare the SHA-256 hash of the UTF-8 text after its first line with the hash in `input`. Saved text has no hash to check.

Local session transcripts do not include these entries.

### What remote session transcripts leave out

In Claude Tag, messages from other Claude sessions and other bots’ Slack posts can reach a session outside a person’s turn. Most come back as `user` messages with a `delivery` object that says how each arrived and, where recorded, who sent it.

A transcript has these limits:

* In any remote session, a `user` message can include [text that Anthropic adds for Claude](https://platform.claude.com/docs/en/manage-claude/compliance-sessions#text-that-anthropic-adds). The transcript leaves out some of that text.
* Not every `user` message is from a person, even when it has no `delivery` object. Posts that an app makes through a person’s Slack account can appear as `user` messages. So can Claude’s answers from that person’s own session.
* Claude doesn’t receive every Slack post, so keep your Slack history if you need every post.

### Text that Anthropic adds to user messages

In any remote session, Anthropic’s servers can add text for Claude to a `user` message. The transcript leaves out some of that text and doesn’t always mark the rest. In Claude Tag and the [new projects experience](https://platform.claude.com/docs/en/manage-claude/compliance-content-data#the-new-projects-experience), some added text sits between XML-style tags inside a `text` block:

* **`<system-note>`** holds a note for Claude, such as how to handle the message or what changed in the session.
* **`<session-context nonce="...">`** holds instructions and context for the session, such as a project’s instructions and memory. It usually opens the first `user` message, and it can be the whole message. Its closing tag repeats the `nonce` attribute.

The transcript can leave out some or all of the text between tags that Anthropic added, and no field marks the omission. The tags stay, so a transcript can show an empty pair, such as `<system-note></system-note>`.

A person can also type these tags into a message, so the tags alone don’t prove who wrote the text. Nor does an empty pair prove that text was left out. When you scan or review a transcript, include the text between the tags.
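
The following minimal sketch lists the tagged spans for a reviewer but runs the scan over the whole `text` block, tags included. It assumes that the closing tag is written as `</session-context nonce="...">`. The account-number pattern, function names, and sample text are hypothetical.

```python
import re

# Assumption: the closing session-context tag has this exact form.
TAG_PAIR = re.compile(
    r"<system-note>(?P<note>.*?)</system-note>"
    r'|<session-context nonce="(?P<nonce>[^"]*)">(?P<context>.*?)'
    r'</session-context nonce="(?P=nonce)">',
    re.DOTALL,
)

# Hypothetical DLP rule.
ACCOUNT_NUMBER = re.compile(r"\bACCT-\d{6}\b")


def tagged_spans(text: str) -> list:
    """List outermost tag pairs. A match says nothing about who wrote the text."""
    spans = []
    for match in TAG_PAIR.finditer(text):
        if match.group("nonce") is None:
            tag, body = "system-note", match.group("note")
        else:
            tag, body = "session-context", match.group("context")
        spans.append({"tag": tag, "empty": body.strip() == ""})
    return spans


def scan(text: str) -> list:
    """Scan the full text, including anything between tags."""
    return ACCOUNT_NUMBER.findall(text)


sample = (
    '<session-context nonce="n1">Use ACCT-123456</session-context nonce="n1">'
    "<system-note></system-note>Hello"
)
print(tagged_spans(sample))
print(scan(sample))  # ['ACCT-123456']
```

The pattern uses a backreference, so a `session-context` pair matches only when both tags carry the same `nonce`.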

## Claude Duet sessions

The [remote session endpoints](https://platform.claude.com/docs/en/manage-claude/compliance-sessions#retrieve-remote-sessions) return Claude Duet sessions, in beta, with `product_surface` set to `claude_duet`. Their transcripts leave out some content, including the following:

* Claude’s side of voice calls
* Memory, internal tools, and many other tools’ inputs and results
* Helpline and election information banners
* Claude’s earlier turns in a session that was moved from another product

A Claude Duet session can gain messages without its `updated_at` changing, so refetch its transcript periodically.
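
An incremental export that refetches only the sessions that an `updated_at` poll returns therefore needs an exception for Claude Duet. The following is a minimal sketch. It refetches every session that the poll returned, even if its `updated_at` has not changed, and deduplicates messages on `id`. The function names and sample values are hypothetical.

```python
def needs_refetch(session: dict, polled_ids: set) -> bool:
    """Decide whether to fetch the transcript again on this export run."""
    if session["product_surface"] == "claude_duet":
        # updated_at can stay the same while messages are added.
        return True
    # Refetch each session the poll returned, even if updated_at has not changed.
    return session["id"] in polled_ids


def new_messages(stored: list, fetched: list) -> list:
    """Return fetched messages that are not stored yet, in fetched order."""
    # Deduplicate messages on "id".
    seen = {message["id"] for message in stored}
    return [message for message in fetched if message["id"] not in seen]


duet = {"id": "s1", "product_surface": "claude_duet"}
print(needs_refetch(duet, set()))  # True
print(new_messages([{"id": "m1"}], [{"id": "m1"}, {"id": "m2"}]))  # [{'id': 'm2'}]
```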

## Claude in Chrome conversations

[Claude in Chrome](https://support.claude.com/en/articles/12012173-get-started-with-claude-in-chrome) is a browser extension that lets users talk to Claude in a side panel. The panel has more than one version; the version that runs conversations on the user’s machine is called the classic side panel. The extension also has scheduled shortcuts: saved prompts that run on a schedule.

The following table lists the three kinds of Claude in Chrome conversation. Your organization can have more than one kind, so export all three.

| Kind | How the conversation ran | Endpoints that return it |
| ----- | ----- | ----- |
| Local session | On the user’s machine, in the classic side panel or from a scheduled shortcut | [Local session endpoints](https://platform.claude.com/docs/en/manage-claude/compliance-sessions#retrieve-local-sessions). The session’s `product_surface` is `claude_in_chrome`. |
| Remote session | In the side panel, as a Cowork session in the cloud | [Remote session endpoints](https://platform.claude.com/docs/en/manage-claude/compliance-sessions#retrieve-remote-sessions). The session’s `product_surface` is `cowork_remote`. |
| Chat | In the side panel, as a chat in the [unified Claude experience](https://support.claude.com/en/articles/17444462-set-up-and-manage-the-new-unified-claude-experience-for-your-enterprise-organization) | [Chat endpoints](https://platform.claude.com/docs/en/manage-claude/compliance-content-data#retrieve-chats-and-messages) |

When you set up your export:

* **Run it on a regular schedule.** Retention can remove conversations from the Compliance API before you export them. After a user deletes a remote session or a chat, the API no longer returns its message content (see [Retention and deletion](https://platform.claude.com/docs/en/manage-claude/compliance-sessions#retention-and-deletion)).
* **Retrieve all `cowork_remote` sessions and all chats.** No field on a remote session or a chat identifies it as a Claude in Chrome conversation.
* **Do not discard a remote session or a chat as a duplicate.** A chat can continue in a remote session, and each can hold content that the other does not.
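
The selection rules above can be sketched as follows. The sketch assumes that you have already fetched every page of the three lists and that each record has an `id` field. The function name, kind labels, and sample records are hypothetical.

```python
def select_for_chrome_export(local_sessions: list, remote_sessions: list, chats: list) -> list:
    """Return (kind, id) pairs that can hold Claude in Chrome conversations."""
    # Assumption: every record has an "id" field.
    selected = [
        ("local", s["id"])
        for s in local_sessions
        if s["product_surface"] == "claude_in_chrome"
    ]
    # No field marks a remote session as Claude in Chrome, so keep all cowork_remote ones.
    selected += [
        ("remote", s["id"])
        for s in remote_sessions
        if s["product_surface"] == "cowork_remote"
    ]
    # The same applies to chats. Nothing is deduplicated across kinds.
    selected += [("chat", c["id"]) for c in chats]
    return selected


plan = select_for_chrome_export(
    local_sessions=[{"id": "l1", "product_surface": "claude_in_chrome"}],
    remote_sessions=[
        {"id": "r1", "product_surface": "cowork_remote"},
        {"id": "r2", "product_surface": "claude_duet"},
    ],
    chats=[{"id": "c1"}],
)
print(plan)  # [('local', 'l1'), ('remote', 'r1'), ('chat', 'c1')]
```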

Claude in Chrome’s local sessions are not captured while [HIPAA readiness](https://platform.claude.com/docs/en/manage-claude/api-and-data-retention#hipaa-readiness) is enabled for the organization or while [zero data retention (ZDR)](https://platform.claude.com/docs/en/manage-claude/api-and-data-retention#zero-data-retention-zdr-scope) is in effect for those sessions. Once captured, a local session is not removed when the user deletes the conversation or the scheduled shortcut that started it.

## Retention and deletion

The session endpoints are read-only; local and remote sessions cannot be deleted through them. Local session transcripts are retained for 6 years by default. If your organization sets a finite custom conversation retention period, they are retained for that period instead. In organizations with HIPAA readiness enabled, they are retained for 30 days. For details, see [Sessions on users’ machines](https://platform.claude.com/docs/en/manage-claude/compliance-sessions#retrieve-local-sessions).
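
The following minimal sketch picks the local retention period so that you can size your export schedule. With HIPAA readiness enabled, the period is 30 days, or the custom period if that is shorter. The sketch takes the custom period in days. The function and parameter names are hypothetical.

```python
from typing import Optional, Tuple


def local_retention(hipaa_readiness: bool, custom_days: Optional[int]) -> Tuple[int, str]:
    """Return the retention period for local transcripts as (amount, unit)."""
    # With HIPAA readiness: 30 days, or the custom period if it is shorter.
    if hipaa_readiness:
        if custom_days is not None:
            return min(30, custom_days), "days"
        return 30, "days"
    # Pass a finite custom period in days; None means none is set.
    if custom_days is not None:
        return custom_days, "days"
    return 6, "years"


print(local_retention(False, None))  # (6, 'years')
print(local_retention(False, 90))  # (90, 'days')
```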

Remote session transcripts (such as those from Cowork in the cloud) have no default retention period. Sessions in the cloud that Claude starts from a chat are deleted with the chat, including when the chat is deleted under your organization’s custom conversation retention period.

Deleting a scheduled task also deletes the sessions that its runs started. See [Limits for scheduled tasks](https://platform.claude.com/docs/en/manage-claude/compliance-sessions#limits-for-scheduled-tasks).

When a user deletes a project in the [new projects experience](https://platform.claude.com/docs/en/manage-claude/compliance-content-data#the-new-projects-experience), the sessions of its conversation and threads are deleted with it.

Deleting such a project through the Compliance API also deletes its remote sessions. See [Delete a project or file in the new projects experience](https://platform.claude.com/docs/en/manage-claude/compliance-content-data#delete-a-project-or-file-in-the-new-projects-experience).

Claude Tag session transcripts also have no default retention period. They are deleted in these cases:

* The channel is removed from Claude Tag (except for [what a channel removal leaves](https://platform.claude.com/docs/en/manage-claude/claude-tag-api/remove-a-channel#after-removal)).
* The channel is deleted in Slack.
* The Slack workspace or Enterprise Grid is disconnected.
* The Slack app is uninstalled from a workspace.

Removing the organization-wide installation from an Enterprise Grid does not delete these transcripts. Before you remove a channel or disconnect a workspace, export any Claude Tag transcript you must keep.
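
If you automate Slack administration, a guard can block a deleting action until the export is complete. The following is a minimal sketch. The action names, the function name, and the session IDs are hypothetical, and it assumes that you track which transcripts you must keep and which you have exported.

```python
# Hypothetical names for the four cases that delete Claude Tag transcripts.
DELETING_ACTIONS = {
    "remove_channel_from_claude_tag",
    "delete_channel_in_slack",
    "disconnect_workspace_or_grid",
    "uninstall_app_from_workspace",
}


def unexported_at_risk(action: str, must_keep: set, exported: set) -> list:
    """Return must-keep session IDs that are not exported yet, if `action` deletes transcripts."""
    if action not in DELETING_ACTIONS:
        return []
    # Assumption: must_keep holds only sessions that this action affects.
    return sorted(must_keep - exported)


blocked_by = unexported_at_risk("delete_channel_in_slack", {"s1", "s2"}, {"s1"})
print(blocked_by)  # ['s2']
```

Proceed with the action only when the returned list is empty.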

The remote session endpoints do not return a session after it is deleted, and its transcript is not recoverable through the Compliance API. To learn how session retention relates to Anthropic’s other retention arrangements, see [API and data retention](https://platform.claude.com/docs/en/manage-claude/api-and-data-retention).

## Limits for scheduled tasks

The remote session list returns cloud runs of Cowork scheduled tasks, including tasks that users create in the unified Claude experience. These limits apply:

* **Claude Code tasks:** The list does not return most runs of [Claude Code cloud scheduled tasks](https://code.claude.com/docs/en/routines). A user creates such a task, for example, by adding a repository, a GitHub event trigger, or an API trigger in the scheduled task form. The list can return a run that belongs to a project in the new projects experience. See [List a project’s sessions](https://platform.claude.com/docs/en/manage-claude/compliance-sessions#list-a-projects-sessions).
* **Managing tasks:** No Compliance API endpoint lists, retrieves, or deletes scheduled tasks.
* **Changes to tasks:** The [Activity Feed](https://platform.claude.com/docs/en/manage-claude/compliance-activity-feed) does not record when a user creates, edits, or deletes a task.
* **Deleted tasks:** When a user deletes a task, the sessions that its runs started are deleted and cannot be recovered through the Compliance API. The Activity Feed does not record those deletions.

A user can delete a task at any time, so schedule regular exports of the transcripts that you must keep.
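
Because the Activity Feed does not record these deletions, one option is to keep an archive that never removes files and to report sessions that the API no longer returns. The following is a minimal sketch. It assumes that each run fetches the same complete set of sessions and that session IDs are safe to use as file names. The function name and sample data are hypothetical.

```python
import json
import tempfile
from pathlib import Path


def export_run(archive: Path, transcripts: dict) -> list:
    """Save fetched transcripts and return archived IDs missing from this run."""
    archive.mkdir(parents=True, exist_ok=True)
    for session_id, messages in transcripts.items():
        # Assumption: session IDs are safe to use as file names.
        path = archive / f"{session_id}.json"
        path.write_text(json.dumps(messages), encoding="utf-8")

    # Files from earlier runs stay in place, so deleted sessions are preserved.
    archived = {path.stem for path in archive.glob("*.json")}
    return sorted(archived - set(transcripts))


with tempfile.TemporaryDirectory() as tmp:
    first = export_run(Path(tmp), {"s1": [], "s2": []})
    second = export_run(Path(tmp), {"s1": []})

print(first)  # []
print(second)  # ['s2']
```

A missing ID suggests a deletion but does not say what caused it, and a session that is created and deleted between two runs never reaches the archive.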

## Next steps

<CardGroup cols={2}>
  <Card title="Retrieve and delete chats, files, and projects" href="https://platform.claude.com/docs/en/manage-claude/compliance-content-data">
    Access claude.ai chat content, file attachments, and projects with the same Compliance Access Key.
  </Card>

  <Card title="Compliance API FAQ" href="https://platform.claude.com/docs/en/manage-claude/compliance-faq#data-coverage-and-retention">
    A field-by-field summary of what session transcripts include, and other common questions.
  </Card>

  <Card title="Handle Compliance API errors" href="https://platform.claude.com/docs/en/manage-claude/compliance-errors">
    Verbatim error payloads and the fix for each.
  </Card>

  <Card title="API reference" href="https://platform.claude.com/docs/en/api/compliance/apps">
    Endpoint paths, parameters, and response schemas for the Compliance API.
  </Card>
</CardGroup>