---
title: Set up the Compliance API
url: https://platform.claude.com/docs/en/manage-claude/compliance-api-access
description: Enable the Compliance API for your organization, then create a Compliance Access Key (with scoped permissions) or an Admin API key, and learn which to use.
---

<Note>
  Claude Enterprise organizations and eligible standalone Claude Console organizations have self-service access to the Compliance API. This page describes how to enable the Compliance API for your organization and create API keys.
</Note>

<Check>
  **Required role:** organization admin (Claude Console), primary owner or organization owner (claude.ai), or parent organization owner (admin.claude.com).
</Check>

The Compliance API uses two key types, and which one you create depends on which Claude product your organization uses:

* **Compliance Access Keys:** Primary owners and organization owners create these in claude.ai. A new key covers one organization unless you create it at admin.claude.com.
* **Console Admin API keys:** Organization admins create these in the Claude Console.

## Which key do you need?

| Key type | Created in | Used for | Works with the Compliance API? |
| ----- | ----- | ----- | ----- |
| **Compliance Access Key** (`sk-ant-api01-...`) | [API settings](https://claude.ai/admin-settings/api-access) page in claude.ai (**API** under **Organization settings**) | Activity Feed, chats, files, projects, sessions (in apps such as Cowork and Claude Code), users, organization metadata, and organization settings | Yes (all endpoints except parts of the Safety Cases API) |
| **Console Admin API key** (`sk-ant-admin01-...`) | [Admin keys](https://platform.claude.com/keys/admin-keys) page in the Claude Console | The [Admin API](https://platform.claude.com/docs/en/manage-claude/admin-api) and the Compliance API Activity Feed | The [Activity Feed](https://platform.claude.com/docs/en/manage-claude/compliance-activity-feed) and Safety Cases.<br />For Safety Cases, create the key while the [Safety Cases API](https://platform.claude.com/docs/en/manage-claude/enterprise-frontier-safeguards/safety-cases-api#get-access) is available. |
| **Analytics API key** | [API settings](https://claude.ai/admin-settings/api-access) page in claude.ai (**API** under **Organization settings**) | The Claude Enterprise Analytics API (see [Analytics APIs](https://platform.claude.com/docs/en/manage-claude/analytics-api)) | No |
| **Claude API key** (`sk-ant-api03-...`) | [API keys](https://platform.claude.com/keys/api-keys) page in the Claude Console | Calling Claude models through the [Claude API](https://platform.claude.com/docs/en/api/overview) | No |

To [read a flagged message](https://platform.claude.com/docs/en/manage-claude/enterprise-frontier-safeguards/safety-cases-api#read-a-message), use an access token instead of a key.
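
If a script receives a key from configuration, it can check the prefix first and catch the wrong key type before making a request. The following is a minimal sketch that uses only the prefixes in the table. The function name `key_type` and its output labels are hypothetical. The table lists no prefix for Analytics API keys, so the sketch can't identify them.

```bash
# Hypothetical helper: print a label for a key, based only on its prefix.
key_type() {
  case "$1" in
    sk-ant-api01-*)   echo "compliance-access-key" ;; # access depends on the scopes selected
    sk-ant-admin01-*) echo "console-admin-key" ;;     # Activity Feed and Safety Cases
    sk-ant-api03-*)   echo "claude-api-key" ;;        # doesn't work with the Compliance API
    *)                echo "unknown" ;;
  esac
}

# Placeholder value, not a real key.
key_type "sk-ant-admin01-example" # prints console-admin-key
```

The prefix narrows down the key type, but it doesn't show which scopes the key carries.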

A Claude Enterprise tenant has one **parent organization** that centralizes identity, SSO, and SCIM for every workload organization beneath it. These workload organizations are the parent’s **linked organizations**.

<Warning>
  **Claude Enterprise parent organizations do not appear in Claude Console (`platform.claude.com`).** The parent carries no workloads, no Claude API keys, and no Admin API keys. Create Compliance Access Keys in claude.ai **Organization settings**, not in Claude Console.
</Warning>

## Set up the Compliance API

Setup starts with enabling the Compliance API. What comes next depends on your organization:

* **Claude Enterprise organizations:** Create a Compliance Access Key in claude.ai. The following steps cover this path from start to finish.
* **Standalone Claude Console organizations on the Claude API:** After the first step, [create a new Admin API key](https://platform.claude.com/docs/en/manage-claude/compliance-api-access#create-an-admin-api-key). Admin API keys can read the [Activity Feed](https://platform.claude.com/docs/en/manage-claude/compliance-activity-feed).
* **Claude Models on Google Cloud (Anthropic managed) and Claude Platform on AWS organizations:** Complete only the first step. You don’t create either key.
* **Linked Claude Console organizations that have accepted the Enterprise Frontier Safeguards and Enterprise Data Controls terms:** Skip these steps. See [Linked Claude Console organizations with Enterprise Frontier Safeguards](https://platform.claude.com/docs/en/manage-claude/compliance-api-access#linked-organizations-with-efs).

Accepting the Enterprise Frontier Safeguards (EFS) and Enterprise Data Controls terms turns on the Compliance API for your organization.

<Warning>
  A Compliance Access Key with `read:compliance_user_data` can read every chat, file, project, and session transcript in every organization that the key covers, including content the primary owner has not seen. A key with `delete:compliance_user_data` can permanently delete chats, files, projects, and code artifacts. Treat Compliance Access Keys like production database credentials: store them in a secrets manager, never in source control or SIEM forwarder configuration. Treat Console Admin API keys the same way.
</Warning>

<Steps>
  <Step title="Enable the Compliance API">
    Enabling the Compliance API starts activity recording and, for Claude Enterprise organizations, transcript capture for [local sessions](https://platform.claude.com/docs/en/manage-claude/compliance-sessions#retrieve-local-sessions) (sessions on users’ machines). Where you enable it depends on how your organization is set up:

    * **Claude Enterprise organizations:** The primary owner enables the Compliance API on the [API settings](https://claude.ai/admin-settings/api-access) page in claude.ai (**API** under **Organization settings**). If your parent organization is enrolled in [Centralized Management](https://support.claude.com/en/articles/18232924-get-started-with-centralized-management), a parent organization owner enables it on the [API keys page of admin.claude.com](https://admin.claude.com/api-keys) instead. Enablement occurs at the parent organization level and cascades to every linked organization, both claude.ai and Claude Console.
    * **Standalone Claude Console organizations:** An organization admin turns on the **Compliance API** toggle on the [Compliance](https://platform.claude.com/data-controls/compliance) page (`platform.claude.com/data-controls/compliance`) in the Claude Console. The change takes effect immediately.
    * **Claude Console organizations linked to a parent organization, without EFS:** There is nothing to turn on in Claude Console. Ask whoever manages your parent organization to enable the Compliance API, or contact your account team.
    * **Claude Platform on AWS organizations:** With the Admin role, [open the Claude Console](https://platform.claude.com/docs/en/build-with-claude/claude-platform-on-aws#using-the-claude-console). Then, turn on the **Compliance API** toggle on the [Compliance](https://platform.claude.com/data-controls/compliance) page. You can also call [Update Compliance Settings](https://platform.claude.com/docs/en/api/organization/compliance_settings/update) with AWS credentials. Either way, your IAM principal needs the `UpdateComplianceSettings` action on `Resource: "*"`.
    * **Claude Models on Google Cloud (Anthropic managed) organizations:** With the `roles/claude.admin` IAM role, [open the Claude Console from the Google Cloud console](https://platform.claude.com/docs/en/build-with-claude/claude-models-on-google-cloud/anthropic-managed#using-the-claude-console). Then, turn on the **Compliance API** toggle on the [Compliance](https://platform.claude.com/data-controls/compliance) page.

    For a Claude Console organization on the Claude API, the **Compliance** page might show a page-not-found error or lack the **Compliance API** section. If so, check that you have the admin role and that your organization has no parent organization. If both are true and the problem persists, your organization might not be eligible for self-service enablement. Contact your account team or [Anthropic support](https://support.claude.com).

    The remaining steps provision Compliance Access Keys, which are available only to organizations that are part of a Claude Enterprise tenant. The following organizations skip those steps after enablement:

    * **Standalone Claude Console organizations on the Claude API:** [Create a new Admin API key](https://platform.claude.com/docs/en/manage-claude/compliance-api-access#create-an-admin-api-key) instead.
    * **Claude Models on Google Cloud (Anthropic managed) organizations:** To read the Activity Feed, send requests to the [base URL without the workspace](https://platform.claude.com/docs/en/build-with-claude/claude-models-on-google-cloud/anthropic-managed#making-requests) with [Google Cloud credentials](https://platform.claude.com/docs/en/build-with-claude/claude-models-on-google-cloud/anthropic-managed#authentication). Append `/v1/compliance/activities` to that URL.
    * **Claude Platform on AWS organizations:** To read the Activity Feed, use [AWS credentials](https://platform.claude.com/docs/en/build-with-claude/claude-platform-on-aws#authentication). The calling principal needs the [`ListComplianceActivities` IAM action](https://platform.claude.com/docs/en/api/claude-platform-on-aws-iam-actions#compliance).
  </Step>

  <Step title="Decide the key’s scope">
    A key’s access is set when it is created. Decide which organizations the key covers:

    * A key for the **parent organization** can access every organization under the parent organization. To create one, follow [Keys under Centralized Management](https://platform.claude.com/docs/en/manage-claude/admin-api-keys#keys-under-centralized-management) instead of the next steps.
    * A key for a **single organization** can access that organization only.
  </Step>

  <Step title="Sign in with the matching role">
    Sign in to claude.ai. The organization’s primary owner or an organization owner can create the key.

    If the **API** page in the next step is not visible, or compliance scopes are unavailable when you create a key, there are two possible causes: your role cannot create Compliance Access Keys, or the Compliance API has not been enabled for your organization (return to the first step).
  </Step>

  <Step title="Open API settings">
    Go to the [API settings](https://claude.ai/admin-settings/api-access) page in claude.ai (**API** under **Organization settings**) and find the **Keys** section.
  </Step>

  <Step title="Create the key">
    Click **Create key**, name the key, and select one or more scopes from the following table. Click **Create**.

    | Scope | Grants |
    | ----- | ----- |
    | `read:compliance_activities` | Read the Activity Feed. A key covering the parent organization reads events for the parent organization and all linked organizations. |
    | `read:compliance_user_data` | Read user chats, messages, files, projects, session metadata and transcripts, organization users, user preferences, and group members. Combined with `read:compliance_org_data`, also read the user ID of whoever made a [Security posture attestation](https://platform.claude.com/docs/en/manage-claude/compliance-security-posture/results-reference#who-attested-and-comments), where the endpoint returns it. |
    | `delete:compliance_user_data` | Delete user chats, files, projects, and code artifacts. |
    | `read:compliance_org_data` | Read organization metadata (names, types, roles, and groups) and the effective settings in force for organizations under the parent organization. Also read an organization’s [Security posture](https://platform.claude.com/docs/en/manage-claude/compliance-security-posture/results-reference): the current results of most of its security controls, with the attestations that the response shows. User listings and group membership require `read:compliance_user_data`. |

    Through the Admin API, `read:compliance_org_data` also reads your organization’s plugins and plugin marketplaces, including members’ personal plugins and their files (see [Access to members’ plugin files](https://platform.claude.com/docs/en/manage-claude/plugins-api#access-to-members-plugin-files)). It also reads your organization’s connectors and members’ connector requests (in beta). These reads identify members: they carry user IDs, and some carry names and email addresses. See [Read plugins and plugin marketplaces](https://platform.claude.com/docs/en/manage-claude/compliance-org-data#read-plugins-and-plugin-marketplaces) and [Read connectors and connector requests](https://platform.claude.com/docs/en/manage-claude/compliance-org-data#read-connectors-and-connector-requests).

    Choose the smallest scope set that your integration needs:

    * An audit pipeline that reads only the Activity Feed needs only `read:compliance_activities`.
    * An eDiscovery tool that reads chats and files but never deletes them does not need `delete:compliance_user_data`.
    * If your workflow both reads and deletes, use **two keys** with separate scopes so a leaked read key cannot delete data.

    Compliance Access Key scopes are immutable after creation. To change scopes, create a new key with the scopes you want, then delete the old one.
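
    Because you can't edit scopes later, it can help to check a planned scope list before you create the key. The following is a minimal sketch of the two-key rule. The function name `check_scope_plan` is hypothetical, and the check runs locally without calling the API.

    ```bash
    # Hypothetical helper: fail if one key would hold both read and delete scopes.
    check_scope_plan() {
      local scope has_read=0 has_delete=0
      for scope in "$@"; do
        case "$scope" in
          read:*)   has_read=1 ;;
          delete:*) has_delete=1 ;;
        esac
      done
      if [ "$has_read" -eq 1 ] && [ "$has_delete" -eq 1 ]; then
        echo "split into two keys"
        return 1
      fi
      echo "ok"
    }

    check_scope_plan read:compliance_activities read:compliance_user_data # prints ok
    ```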
  </Step>

  <Step title="Copy and store the secret">
    Copy the displayed secret key (starting with `sk-ant-api01-`) and store it in your secrets manager. The full secret is displayed only once.
  </Step>

  <Step title="Export the key for the examples in this guide">
    Set the key as an environment variable so the shell samples in this guide can read it:

    ```bash
    export ANTHROPIC_COMPLIANCE_ACCESS_KEY=sk-ant-api01-...
    ```
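
    Typing the key on the command line can leave it in your shell history. One way to avoid that is to read it from a silent prompt, as in this minimal Bash sketch. The function name `load_compliance_key` is hypothetical.

    ```bash
    # Hypothetical helper: read the key without echoing it, then export it.
    load_compliance_key() {
      local key
      read -r -s -p "Compliance Access Key: " key
      echo >&2 # end the prompt line, because -s suppresses the typed newline
      case "$key" in
        sk-ant-api01-*) export ANTHROPIC_COMPLIANCE_ACCESS_KEY="$key" ;;
        *) echo "unexpected key prefix, nothing exported" >&2; return 1 ;;
      esac
    }
    ```

    Run `load_compliance_key` and paste the key, or redirect your secrets manager's output into it.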
  </Step>
</Steps>
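
To confirm that setup worked, you can send one request to the Activity Feed and look at the status code. The following is a minimal sketch for a key with `read:compliance_activities`. The base URL `https://api.anthropic.com` and the `x-api-key` and `anthropic-version` headers match the examples on the [Activity Feed](https://platform.claude.com/docs/en/manage-claude/compliance-activity-feed) page. The function names are hypothetical.

```bash
BASE_URL="${BASE_URL:-https://api.anthropic.com}"

# Hypothetical helper: print the HTTP status of an Activity Feed request.
feed_status() {
  # The key goes in the x-api-key header.
  # Passing the header on stdin (@-) keeps the key out of curl's arguments.
  printf 'x-api-key: %s\n' "$1" |
    curl --silent --output /dev/null --write-out '%{http_code}' \
      --header 'anthropic-version: 2026-10-21' \
      --header @- "$BASE_URL/v1/compliance/activities"
}

# Hypothetical helper: suggest a likely cause for a status code.
explain_status() {
  case "$1" in
    200) echo "ok" ;;
    400) echo "Compliance API might not be enabled" ;;
    403) echo "key might lack read:compliance_activities" ;;
    *)   echo "unexpected status: $1" ;;
  esac
}
```

Run it with `explain_status "$(feed_status "$ANTHROPIC_COMPLIANCE_ACCESS_KEY")"`. The status code only hints at the cause, so read the response body to confirm it.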

## Create an Admin API key

<Note>
  The Compliance API must already be [enabled for your Claude Console organization](https://platform.claude.com/docs/en/manage-claude/compliance-api-access#set-up-the-compliance-api) before an Admin API key can call the Activity Feed.
</Note>

Follow the steps in [Create a key for a Claude Console organization](https://platform.claude.com/docs/en/manage-claude/admin-api-keys#create-a-key-for-a-claude-console-organization) on the Admin API keys and tokens page. Then, set the key as an environment variable:

```bash
export ANTHROPIC_ADMIN_KEY=sk-ant-admin01-...
```

The distinct variable name keeps the Admin API key from overwriting a Compliance Access Key if you provision both. The cURL examples in this guide read the key from `$ANTHROPIC_COMPLIANCE_ACCESS_KEY`; substitute `$ANTHROPIC_ADMIN_KEY` when calling the [Activity Feed](https://platform.claude.com/docs/en/manage-claude/compliance-activity-feed) with an Admin API key.
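
If you saved an Activity Feed example as a script, you can make that substitution without editing the script. The following minimal sketch swaps the variable inside a subshell, so your Compliance Access Key stays unchanged afterward. The function name `with_admin_key` is hypothetical.

```bash
# Hypothetical helper: run a command with the Admin API key substituted.
# The parentheses run the body in a subshell, so the override doesn't persist.
with_admin_key() (
  export ANTHROPIC_COMPLIANCE_ACCESS_KEY="${ANTHROPIC_ADMIN_KEY:?set ANTHROPIC_ADMIN_KEY first}"
  "$@"
)
```

For example, run `with_admin_key bash query-feed.sh`, where `query-feed.sh` is a hypothetical script. Pass a script or function rather than an inline `curl` command, because your shell expands the variable in an inline command before the swap happens.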

A Console Admin API key gets its Compliance API scopes when you create it and never gains more:

| What the key reaches | When you must create the key |
| ----- | ----- |
| The Activity Feed, with `read:compliance_activities` | While the [Compliance API is on](https://platform.claude.com/docs/en/manage-claude/compliance-api-access#set-up-the-compliance-api) for the organization |
| Safety Cases and Safety Notices | While the [Safety Cases API](https://platform.claude.com/docs/en/manage-claude/enterprise-frontier-safeguards/safety-cases-api#get-access) is available to the organization |

An endpoint that needs any other scope returns [403 Forbidden](https://platform.claude.com/docs/en/manage-claude/compliance-errors#403-forbidden).

For the same key’s role in managing your Claude Console organization, see [Admin API](https://platform.claude.com/docs/en/manage-claude/admin-api).

## Linked Claude Console organizations with Enterprise Frontier Safeguards

When a linked Claude Console organization accepts the [EFS and Enterprise Data Controls terms](https://platform.claude.com/docs/en/manage-claude/enterprise-frontier-safeguards/setup-console#get-access), the Compliance API turns on and starts recording that organization’s activity. This enablement doesn’t extend to the parent organization or to the parent’s other linked organizations. You can’t [turn off the Compliance API](https://platform.claude.com/docs/en/manage-claude/compliance-api-access#turn-off-the-compliance-api) yourself.

To read your organization’s activity, [create a new Console Admin API key](https://platform.claude.com/docs/en/manage-claude/compliance-api-access#create-an-admin-api-key) after you accept the terms. The new key is restricted to your organization, so it can’t read the other organizations under the parent. An older key can fail with [Insufficient scope: Activity Feed](https://platform.claude.com/docs/en/manage-claude/compliance-errors#insufficient-scope-activity-feed) or [Key not restricted to the organization](https://platform.claude.com/docs/en/manage-claude/compliance-errors#key-not-restricted-to-the-organization).

To confirm that the Compliance API is on, open the [Compliance](https://platform.claude.com/data-controls/compliance) page in the Claude Console, where the **Compliance API** toggle is locked on. You can also call the Admin API’s [Get Compliance Settings](https://platform.claude.com/docs/en/api/organization/compliance_settings/retrieve) endpoint with the key. In the response, `state.type` is `enabled`.
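
To script that check, you can test the `state.type` field of the response. The following is a minimal sketch that assumes `jq` is installed and that `state` is a top-level field of the response body. It reads the body from standard input, so take the request itself from the endpoint reference. The function name `compliance_enabled` is hypothetical.

```bash
# Hypothetical helper: succeed only if the JSON on stdin has state.type "enabled".
# Assumption: "state" is a top-level field of the response.
compliance_enabled() {
  # --exit-status makes jq return nonzero when the comparison is false.
  jq --exit-status '.state.type == "enabled"' > /dev/null
}
```

For example, run `compliance_enabled < settings.json && echo "Compliance API is on"`, where `settings.json` is a hypothetical file that holds the saved response.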

### While the parent organization’s Compliance API is off

Only the following Compliance API endpoints work, and only with a credential restricted to your organization:

| Feature | Endpoints |
| ----- | ----- |
| [Activity Feed](https://platform.claude.com/docs/en/manage-claude/compliance-activity-feed), including [Access Transparency](https://platform.claude.com/docs/en/manage-claude/access-transparency) events | `GET /v1/compliance/activities` |
| [Transparency log](https://platform.claude.com/docs/en/manage-claude/access-transparency-log#transparency-log-endpoints) | The endpoints under `/v1/compliance/transparency_log/` |
| [Safety Cases and Safety Notices](https://platform.claude.com/docs/en/manage-claude/enterprise-frontier-safeguards/safety-cases-api#get-access) | The endpoints under `/v1/compliance/review/cases` and `/v1/compliance/review/notices` |
| [Flagged messages](https://platform.claude.com/docs/en/manage-claude/enterprise-frontier-safeguards/safety-cases-api#read-a-message) | `GET /v1/compliance/review/items/{item_id}` |

Every other endpoint, such as those for users, groups, roles, chats, files, and projects, returns an error. A Console Admin API key gets a [403 error](https://platform.claude.com/docs/en/manage-claude/compliance-errors#403-forbidden), because it can’t carry those endpoints’ scopes. A key with the right scopes gets the 400 error [Compliance API not enabled](https://platform.claude.com/docs/en/manage-claude/compliance-errors#compliance-api-not-enabled).
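
An integration can encode the table as an allowlist and skip requests that would fail in this state. The following is a minimal sketch that uses only the paths in the table. The function name `works_while_parent_off` is hypothetical, and it doesn't check the credential, which must still be restricted to your organization.

```bash
# Hypothetical helper: succeed if the method and path match the table.
works_while_parent_off() {
  local method="$1"
  local path="${2%%\?*}" # drop any query string

  # Endpoints listed with a specific method.
  case "$method $path" in
    "GET /v1/compliance/activities") return 0 ;;
    "GET /v1/compliance/review/items/"?*) return 0 ;;
  esac

  # Endpoint families listed by path prefix.
  # Assumption: the bare cases and notices paths belong to their families.
  case "$path" in
    /v1/compliance/transparency_log/*) return 0 ;;
    /v1/compliance/review/cases | /v1/compliance/review/cases/*) return 0 ;;
    /v1/compliance/review/notices | /v1/compliance/review/notices/*) return 0 ;;
  esac
  return 1
}

works_while_parent_off GET /v1/compliance/activities && echo "available" # prints available
```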

Activities that belong to the parent organization, such as your members’ sign-ins and group changes, aren’t recorded.

### If the parent organization turns on the Compliance API

Activity recording starts for every linked organization. A key for the parent organization can then read your organization’s activities, including earlier ones.

## Check your key’s scopes

To find out which scopes an existing key carries, check one of the following:

* **Key prefix.** The prefix shows the key’s type:

  * `sk-ant-admin01-` is a Console Admin API key. Its scopes depend on [when you created the Admin API key](https://platform.claude.com/docs/en/manage-claude/compliance-api-access#create-an-admin-api-key).
  * `sk-ant-api01-` is an [Enterprise Admin API key](https://platform.claude.com/docs/en/manage-claude/admin-api-keys#create-a-key-for-a-claude-enterprise-organization), with the scopes you selected when you created it. One that holds only Compliance API scopes is also called a Compliance Access Key.

* **Settings UI.** For a Compliance Access Key, open the **Keys** section of the [API settings](https://claude.ai/admin-settings/api-access) page in claude.ai (**API** under **Organization settings**). The **Scopes** column lists each key’s scopes. Console Admin API keys, listed on the [Admin keys](https://platform.claude.com/keys/admin-keys) page (`platform.claude.com/keys/admin-keys`) in the Claude Console, have no selectable scopes.

* **Error responses.** A call that exceeds the key’s scopes returns a 403 with a message in the format `Missing required scopes. Got: [<scopes the key carries>] Needed one of: [<scopes the endpoint accepts>]` (`Needed: [...]` on the delete endpoints). See [Handle Compliance API errors](https://platform.claude.com/docs/en/manage-claude/compliance-errors#403-forbidden) for the full error catalog.

```json
{
  "error": {
    "type": "permission_error",
    "message": "Missing required scopes. Got: ['read:compliance_activities'] Needed one of: ['read:compliance_user_data', 'read:org_audit']"
  }
}
```
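
To log the mismatch in a readable form, you can extract both scope lists from the message. The following is a minimal sketch that assumes the message keeps the format shown here. The function names are hypothetical. Treat the output as a diagnostic aid, because message wording can change.

```bash
# Hypothetical helper: turn "'a', 'b'" into one scope per line.
split_scopes() { tr -d "' " | tr ',' '\n'; }

# Hypothetical helper: print the scopes the key carries.
scopes_got() {
  sed -n 's/.*Got: \[\([^]]*\)\].*/\1/p' | split_scopes
}

# Hypothetical helper: print the scopes the endpoint accepts.
# The pattern matches both "Needed one of:" and "Needed:".
scopes_needed() {
  sed -n 's/.*Needed[^:]*: \[\([^]]*\)\].*/\1/p' | split_scopes
}

message="Missing required scopes. Got: ['read:compliance_activities'] Needed one of: ['read:compliance_user_data', 'read:org_audit']"
printf '%s\n' "$message" | scopes_got # prints read:compliance_activities
```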

## Manage and rotate keys

Delete a Compliance Access Key in the **Keys** section of the [API settings](https://claude.ai/admin-settings/api-access) page in claude.ai (**API** under **Organization settings**). Delete a Console Admin API key from the [Admin keys](https://platform.claude.com/keys/admin-keys) page (`platform.claude.com/keys/admin-keys`) in the Claude Console.

Deleting a key takes effect on the next request: there is no grace period. Compliance Access Keys do not expire on their own.

To rotate a key without an outage:

1. Create a new key with the same scopes.

   * To replace a key that reads other organizations too, see [Keys under Centralized Management](https://platform.claude.com/docs/en/manage-claude/admin-api-keys#keys-under-centralized-management).
   * A Console Admin API key also gets the scopes for Safety Cases if you create it while the Safety Cases API is available.

2. Update your integration to use the new key.

3. Verify the integration succeeds with the new key.

4. Delete the old key.
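
The verification step can act as a gate: delete the old key only after the new key succeeds on every path your integration reads. The following is a minimal sketch of that gate. It uses the base URL `https://api.anthropic.com` and the `x-api-key` and `anthropic-version` headers, and the function name `verify_new_key` is hypothetical.

```bash
BASE_URL="${BASE_URL:-https://api.anthropic.com}"

# Hypothetical helper: succeed only if every GET request returns 200.
# Usage: verify_new_key KEY PATH [PATH...]
verify_new_key() {
  local key="$1" path status
  shift
  [ "$#" -gt 0 ] || return 2 # checking no paths proves nothing
  for path in "$@"; do
    # The key goes in the x-api-key header.
    status=$(printf 'x-api-key: %s\n' "$key" |
      curl --silent --output /dev/null --write-out '%{http_code}' \
        --header 'anthropic-version: 2026-10-21' \
        --header @- "$BASE_URL$path")
    if [ "$status" != "200" ]; then
      echo "keep the old key: $path returned $status"
      return 1
    fi
  done
  echo "new key verified"
}
```

For example, run `verify_new_key "$NEW_KEY" /v1/compliance/activities`, where `NEW_KEY` is a hypothetical variable that holds the new key. The sketch sends only read requests, so confirm `delete:compliance_user_data` in the **Scopes** column instead.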

Pagination cursors stored before a rotation remain valid: cursors are scoped to the organization, not the key.

If a Compliance Access Key or an Admin API key leaks:

1. Delete the key immediately.

2. Audit the [Activity Feed](https://platform.claude.com/docs/en/manage-claude/compliance-activity-feed) for `compliance_api_accessed` activities by the compromised key.

3. Rotate any downstream credentials that the leaked key could reach.

For the audit, pass `activity_types[]=compliance_api_accessed` to scope the query. Then, in your client, keep the activities whose `actor.type` is `api_actor` and whose `actor.api_key_id` matches the compromised key. See [Understand the Activity object](https://platform.claude.com/docs/en/manage-claude/compliance-activity-feed#understand-the-activity-object) for the actor schema.

An Admin API key’s calls to the Admin API appear under other activity types. To find them, query without that filter, and keep the activities whose `actor.type` is `admin_api_key_actor` and whose `actor.admin_api_key_id` matches the key. This ID has a different prefix from the key’s `api_key_id`.

Some calls to the Compliance API, including some that succeed, leave no activity in the Activity Feed. The absence of `compliance_api_accessed` activity for a key therefore does not prove that the key was unused.
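
The audit query and both client-side filters might look like the following minimal sketch, which requires `jq` and fetches only the first page of results. The base URL, the `x-api-key` and `anthropic-version` headers, and the top-level `data` array in the response match the Activity Feed page. The function names are hypothetical.

```bash
BASE_URL="${BASE_URL:-https://api.anthropic.com}"

# Hypothetical helper: fetch one page of compliance_api_accessed activities.
fetch_access_events() {
  # The key goes in the x-api-key header.
  printf 'x-api-key: %s\n' "$1" |
    curl --silent --show-error --fail --get --globoff --header @- \
      --header 'anthropic-version: 2026-10-21' \
      --data-urlencode 'activity_types[]=compliance_api_accessed' \
      "$BASE_URL/v1/compliance/activities"
}

# Hypothetical helper: keep Compliance API calls made by one key.
# Activities are in the top-level "data" array.
by_api_key() {
  jq --arg id "$1" '[.data[]
    | select(.actor.type == "api_actor" and .actor.api_key_id == $id)]'
}

# Hypothetical helper: keep Admin API calls made by one key.
# Feed it a response from a query without the activity type filter.
by_admin_key() {
  jq --arg id "$1" '[.data[]
    | select(.actor.type == "admin_api_key_actor" and .actor.admin_api_key_id == $id)]'
}
```

For example, run `fetch_access_events "$AUDIT_KEY" | by_api_key "$LEAKED_KEY_ID"`. Both variables are hypothetical: `AUDIT_KEY` is a different key with `read:compliance_activities`, because the leaked key is already deleted. A complete audit must follow the pagination cursors through every page.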

## Turn off the Compliance API

<Warning>
  Activity and transcripts that aren’t captured while the Compliance API is off can’t be recovered later.
</Warning>

To turn off the Compliance API, use the same **Compliance API** toggle as in [Set up the Compliance API](https://platform.claude.com/docs/en/manage-claude/compliance-api-access#set-up-the-compliance-api). Turning it off affects each kind of data differently:

| Data | While the Compliance API is off | After it’s back on |
| ----- | ----- | ----- |
| [Activity Feed](https://platform.claude.com/docs/en/manage-claude/compliance-activity-feed) events | New activity isn’t recorded. Earlier events aren’t deleted. | Recording resumes from that point. |
| [Access Transparency](https://platform.claude.com/docs/en/manage-claude/access-transparency) events, if your organization is enrolled | Events are recorded, but you can’t read them. | The Activity Feed returns them. |
| [Local session](https://platform.claude.com/docs/en/manage-claude/compliance-sessions#retrieve-local-sessions) transcripts, for Claude Enterprise organizations | Transcript content isn’t captured. | Capture resumes from that point. |
| Plugins, connectors, and connector requests | Keys can’t use `read:compliance_org_data` to read them through the Admin API. | Keys can read them again. |

A Claude Console organization with [Enterprise Frontier Safeguards](https://platform.claude.com/docs/en/manage-claude/enterprise-frontier-safeguards/overview) can’t turn off the Compliance API itself, because Safety Cases and Access Transparency need it. Turning it off for a parent organization leaves it on for [linked Claude Console organizations with Enterprise Frontier Safeguards](https://platform.claude.com/docs/en/manage-claude/compliance-api-access#linked-organizations-with-efs).

If you can’t turn off the Compliance API, ask your Anthropic account team or [Anthropic support](https://support.claude.com).

## Next steps

<CardGroup cols={2}>
  <Card title="Query the Activity Feed" href="https://platform.claude.com/docs/en/manage-claude/compliance-activity-feed">
    Read organization-wide activity events with any key that has `read:compliance_activities`.
  </Card>

  <Card title="Retrieve and delete chats, files, and projects" href="https://platform.claude.com/docs/en/manage-claude/compliance-content-data">
    Use a Compliance Access Key with `read:compliance_user_data` to retrieve claude.ai chats, files, and projects, and `delete:compliance_user_data` to delete them.
  </Card>

  <Card title="Retrieve session transcripts" href="https://platform.claude.com/docs/en/manage-claude/compliance-sessions">
    Use a Compliance Access Key with `read:compliance_user_data` to list the sessions your users run in Claude apps and agents, such as Cowork and Claude Code, and retrieve their transcripts.
  </Card>
</CardGroup>
