---
title: Handle Compliance API errors
url: https://platform.claude.com/docs/en/manage-claude/compliance-errors
description: Compliance API error responses by HTTP status code, with the cause and fix for each.
---

<Note>
  To enable the Compliance API, see [Set up the Compliance API](https://platform.claude.com/docs/en/manage-claude/compliance-api-access).
</Note>

This page lists common Compliance API error responses by HTTP status code, with the cause and the fix for each.

The Compliance API returns errors in the standard format described in [Claude API errors](https://platform.claude.com/docs/en/api/errors): a non-2xx status code, a `request-id` response header, and a JSON body with an `error` object containing `type` and `message`. Include the `request-id` header value when you escalate to support.

```json
{
  "error": {
    "type": "permission_error",
    "message": "Missing required scopes. Got: ['read:compliance_activities'] Needed one of: ['read:compliance_user_data', 'read:org_audit']"
  }
}
```

On this page, local sessions run on users’ machines and remote sessions run in the cloud; see [Retrieve session transcripts](https://platform.claude.com/docs/en/manage-claude/compliance-sessions).

Match on the HTTP status code and `error.type`, not on the message string. Messages are stable enough to copy into runbooks but might be reworded over time; the status codes and type values are part of the API contract. A few responses that share a status code and type are told apart by an error code in `error.details.error_code` when the response carries one, and otherwise by their message; each is called out where it applies.
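
A minimal sketch of this matching rule: it reads the status, type, error code, and request ID out of a response so that later logic does not have to parse the message. The `ApiError` and `parse_error` names are hypothetical, and the sketch assumes the body is JSON in the format shown earlier on this page.

```python
import json
from dataclasses import dataclass
from typing import Mapping, Optional


@dataclass(frozen=True)
class ApiError:  # Hypothetical container for the fields worth matching on.
    status: int
    type: str
    message: str
    error_code: Optional[str]
    request_id: Optional[str]


def parse_error(status: int, headers: Mapping[str, str], body: str) -> ApiError:
    # Assumption: the body is JSON with a top-level "error" object.
    error = json.loads(body)["error"]
    # Only some responses carry error.details.error_code.
    details = error.get("details") or {}
    # HTTP header names are case-insensitive, so normalize them before lookup.
    lowered = {name.lower(): value for name, value in headers.items()}
    return ApiError(
        status=status,
        type=error["type"],
        message=error["message"],
        error_code=details.get("error_code"),
        request_id=lowered.get("request-id"),
    )
```

Branch on `status`, `type`, and `error_code` first. Log `message` and `request_id` so that you have them when you escalate.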

The following table tells you whether to retry. Each section after the table shows the verbatim error message, its cause, and the fix.

| Status | Retry? | When |
| ----- | ----- | ----- |
| [400 Bad Request](https://platform.claude.com/docs/en/manage-claude/compliance-errors#400-bad-request) | No | Fix the request, or enable the Compliance API if the message says it is not enabled, then resend. If `error.details.error_code` is `transcript_page_read_limit_exceeded` (the message says a page of a session’s transcript is too large to read), do not resend the same request; [Transcript page too large](https://platform.claude.com/docs/en/manage-claude/compliance-errors#transcript-page-too-large) says what to do instead. If that code is `api_key_not_restricted_to_organization`, create a new key, as [Key not restricted to the organization](https://platform.claude.com/docs/en/manage-claude/compliance-errors#key-not-restricted-to-the-organization) says. |
| [401 Unauthorized](https://platform.claude.com/docs/en/manage-claude/compliance-errors#401-unauthorized) | No | The key is not recognized, has been deactivated, or has expired; re-enable or replace it, then resend. |
| [403 Forbidden](https://platform.claude.com/docs/en/manage-claude/compliance-errors#403-forbidden) | No | Create a key that carries the missing scope or use the right key type, then resend. For a 403 from a project or file delete, see also [Delete refused by organization settings](https://platform.claude.com/docs/en/manage-claude/compliance-errors#delete-refused-by-organization-settings). |
| [404 Not Found](https://platform.claude.com/docs/en/manage-claude/compliance-errors#404-not-found) | Usually no | A message that names a resource usually means it was deleted or never existed; remove it from your queue. For the exceptions, see [404s that mean something else](https://platform.claude.com/docs/en/manage-claude/compliance-errors#404-not-found). |
| [409 Conflict](https://platform.claude.com/docs/en/manage-claude/compliance-errors#409-conflict) | No | The request conflicts with the resource’s current state; resolve the conflict (for example, by detaching child resources), then resend. |
| [429 Too Many Requests](https://platform.claude.com/docs/en/manage-claude/compliance-errors#429-too-many-requests) | Yes, after `retry-after` | Wait the seconds in `retry-after`, then retry; do not advance your cursor. |
| [500 Internal Server Error](https://platform.claude.com/docs/en/manage-claude/compliance-errors#500-internal-server-error) | Depends on `x-should-retry` | Check the `x-should-retry` response header before retrying. |
| [502, 503, 504, 529](https://platform.claude.com/docs/en/manage-claude/compliance-errors#500-internal-server-error) | Yes, with backoff | These errors are transient. Retry with exponential backoff, but not when `x-should-retry` is `false`. For the exceptions, see [Local sessions temporarily unavailable](https://platform.claude.com/docs/en/manage-claude/compliance-errors#local-sessions-temporarily-unavailable), [Delete not run](https://platform.claude.com/docs/en/manage-claude/compliance-errors#delete-not-run), and [Security posture errors](https://platform.claude.com/docs/en/manage-claude/compliance-security-posture/results-reference#handle-errors). |
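
The retry column can be sketched as a function that returns how long to wait, or `None` when the request should not be resent unchanged. The `retry_delay` name is hypothetical. The one-second base and the 60-second cap are the backoff values given later on this page. A 500 without `x-should-retry: false` is transient, so it is retried. The sketch does not cover the exceptions linked in the last row.

```python
from typing import Mapping, Optional

BASE_SECONDS = 1.0  # Starting backoff delay.
CAP_SECONDS = 60.0  # Longest backoff delay.


def retry_delay(status: int, headers: Mapping[str, str], attempt: int) -> Optional[float]:
    """Return seconds to wait before retrying, or None to stop. attempt starts at 0."""
    lowered = {name.lower(): value for name, value in headers.items()}
    backoff = min(CAP_SECONDS, BASE_SECONDS * 2**attempt)
    should_retry = lowered.get("x-should-retry", "").lower()

    if status == 429:
        # Honor retry-after (in seconds); fall back to backoff if it is missing.
        retry_after = lowered.get("retry-after")
        return float(retry_after) if retry_after is not None else backoff
    if status == 500:
        # A 500 is transient unless it carries x-should-retry: false.
        return None if should_retry == "false" else backoff
    if status in (502, 503, 504, 529):
        # Transient errors: retry unless the server says not to.
        return None if should_retry == "false" else backoff
    # 400, 401, 403, 404, and 409 need a fix or a decision before resending.
    return None
```

On a retry, resend with the same cursor you used for the failed request.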

## 400 Bad Request

The request was syntactically valid, but the server rejected a parameter or a header, or the Compliance API is not enabled for the organization. Fix the cause named in the message and resend. One 400 is different: [Transcript page too large](https://platform.claude.com/docs/en/manage-claude/compliance-errors#transcript-page-too-large). The local session messages endpoint can return it for a page of a very large session, even when every parameter is valid. The entry for that error says what to do instead of resending.

### Compliance API not enabled

**Type:** `invalid_request_error`

```text wrap
Compliance API is not enabled for this organization
```

**Cause:** The key is valid, but the Compliance API is not enabled for the organization or parent organization the key belongs to. Every endpoint returns this response until the API is enabled, and again if an administrator turns the API off.

The exception is a [linked Claude Console organization with Enterprise Frontier Safeguards](https://platform.claude.com/docs/en/manage-claude/compliance-api-access#linked-organizations-with-efs). While its parent organization’s Compliance API is off, the endpoints listed there keep working for it.

**Fix:** Enable the Compliance API by following [Set up the Compliance API](https://platform.claude.com/docs/en/manage-claude/compliance-api-access#set-up-the-compliance-api), then resend the request.

### Key not restricted to the organization

**Type:** `invalid_request_error`

**Error code:** `api_key_not_restricted_to_organization`, returned in `error.details.error_code`

```text wrap
The Compliance API is on for this organization and off for its parent organization, and this key is not restricted to this organization. Create a new key restricted to this organization.
```

**Cause:** The key was created in a [linked Claude Console organization with Enterprise Frontier Safeguards](https://platform.claude.com/docs/en/manage-claude/compliance-api-access#linked-organizations-with-efs) before the Compliance API turned on for that organization alone. Such a key can cover every organization under the parent.

**Fix:** [Create a new Console Admin API key](https://platform.claude.com/docs/en/manage-claude/compliance-api-access#create-an-admin-api-key) in that organization, then resend the request. The new key is restricted to that organization.

### Missing or invalid version header

**Type:** `invalid_request_error`

```text wrap
anthropic-version: header is required
```

```text wrap
anthropic-version: "2026-10" is not a valid version
```

**Cause:** The first message means that the request omits the `anthropic-version` header. Only some endpoints return it, such as the [Security posture endpoint](https://platform.claude.com/docs/en/manage-claude/compliance-security-posture/results-reference#request). For what the other endpoints do, see [Versioning](https://platform.claude.com/docs/en/manage-claude/compliance-api#versioning). The second message means that the header value is empty or is not an available version. Every endpoint returns the second message for such a value, and the message repeats the value sent.

**Fix:** On every request, set `anthropic-version` to a version listed in [API versions](https://platform.claude.com/docs/en/api/versioning).
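
One way to avoid both messages is to build every request through a single helper that always sets the header. In this sketch, `build_request` is a hypothetical name, and `2026-10-21` is the latest version listed on the API versions page.

```python
from urllib.request import Request

BASE_URL = "https://api.anthropic.com"
API_VERSION = "2026-10-21"  # A version from the API versions page.


def build_request(path: str, api_key: str, method: str = "GET") -> Request:
    """Build (but do not send) a request that always carries both headers."""
    headers = {"x-api-key": api_key, "anthropic-version": API_VERSION}
    return Request(BASE_URL + path, headers=headers, method=method)
```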

### Unknown query parameter

**Type:** `invalid_request_error`

```text wrap
Unknown query parameter: 'created_at[gte]'. Did you mean 'created_at.gte'?
```

**Cause:** The request included a query parameter that the endpoint does not define; the Compliance API rejects unrecognized parameters rather than ignoring them. The message names the parameter and, for near misses such as bracket notation in place of a dot or a missing `[]` suffix, suggests the defined name.

**Fix:** Use the parameter names shown on the endpoint’s [Compliance API reference](https://platform.claude.com/docs/en/api/compliance) page. Range filters use dot notation (for example, `created_at.gte`), array filters take a `[]` suffix (for example, `activity_types[]`), and the pagination parameters are `after_id`, `before_id`, or `page`, depending on the endpoint. The [Safety Cases API](https://platform.claude.com/docs/en/manage-claude/enterprise-frontier-safeguards/safety-cases-api) is the exception: its range filters use brackets (for example, `updated_at[gte]`).
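
The naming rules above can be sketched as a small query builder. The `build_query` name is hypothetical, and the sketch assumes that an array filter is sent by repeating the `[]` parameter once per value.

```python
from typing import Mapping, Sequence
from urllib.parse import urlencode


def build_query(
    ranges: Mapping[str, Mapping[str, str]],
    arrays: Mapping[str, Sequence[str]],
    bracket_ranges: bool = False,
) -> str:
    """Encode range and array filters; set bracket_ranges for the Safety Cases API."""
    pairs = []
    for field, bounds in ranges.items():
        for op, value in bounds.items():
            # created_at.gte by default, updated_at[gte] on the Safety Cases API.
            name = f"{field}[{op}]" if bracket_ranges else f"{field}.{op}"
            pairs.append((name, value))
    for field, values in arrays.items():
        # Assumption: one repeated "name[]" parameter per array value.
        pairs.extend((f"{field}[]", value) for value in values)
    # urlencode percent-encodes the brackets and any reserved characters in values.
    return urlencode(pairs)
```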

### Invalid parameter value

**Type:** `invalid_request_error`

```text wrap
limit: Input should be less than or equal to 1000
```

```text wrap
created_at.gte: Input should be a valid datetime or date, invalid character in year
```

```text wrap
activity_types[].0: Input is not one of the permitted values.
```

**Cause:** A query parameter’s value failed validation. The message starts with the parameter name (followed by the element’s position for an array parameter), then states the constraint that failed. Three common cases are shown: a `limit` above the endpoint’s maximum (the number in the message is that endpoint’s maximum), a `created_at.*` or `updated_at.*` value that cannot be parsed as a date or timestamp, and an `activity_types[]` value that is not a supported activity type.

**Fix:** Correct the parameter named in the message. Each list endpoint has its own `limit` range; see the parameter constraints on the corresponding [Compliance API reference](https://platform.claude.com/docs/en/api/compliance) page. Send timestamps in RFC 3339 format with an explicit UTC offset, for example, `2024-03-01T00:00:00Z` or `2024-03-01T00:00:00+00:00`; the local session list rejects a timestamp without an offset (`created_at.gte: Input should have timezone info`). For the supported `activity_types[]` values, see [Query compliance activities](https://platform.claude.com/docs/en/api/compliance/activities/list).

The local session list (`GET /v1/compliance/apps/sessions/local`) also returns a 400 `invalid_request_error` when you supply a lower bound (`created_at.gte` or `created_at.gt`) and an upper bound (`created_at.lt` or `created_at.lte`) and the upper bound is not after the lower bound. Equal bounds are allowed only for `created_at.gte` with `created_at.lte`. The message names the two parameters, for example:

```text wrap
created_at.lt must be strictly after created_at.gte.
```

```text wrap
created_at.lte must be at or after created_at.gte.
```

Send an upper bound later than the lower bound, or omit one of the bounds.
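
A client can catch both the missing-offset error and the bound-order error before sending the request. This is a sketch under the rules described above; `created_at_filter` is a hypothetical helper.

```python
from datetime import datetime
from typing import Dict


def created_at_filter(
    lower: datetime, upper: datetime, lower_op: str = "gte", upper_op: str = "lt"
) -> Dict[str, str]:
    """Return created_at.* parameters, or raise ValueError if the API would reject them."""
    for value in (lower, upper):
        # A naive datetime has no UTC offset, which the local session list rejects.
        if value.utcoffset() is None:
            raise ValueError("timestamps need an explicit UTC offset")
    # Equal bounds are valid only for the gte + lte pair.
    equal_allowed = lower_op == "gte" and upper_op == "lte"
    if upper < lower or (upper == lower and not equal_allowed):
        raise ValueError(f"created_at.{upper_op} is not after created_at.{lower_op}")
    return {
        f"created_at.{lower_op}": lower.isoformat(),
        f"created_at.{upper_op}": upper.isoformat(),
    }
```

URL-encode the returned values. An unencoded `+` in an offset such as `+00:00` is commonly decoded as a space in a query string.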

The session transcript endpoints (`GET /v1/compliance/apps/sessions/local/{session_id}/messages` and `GET /v1/compliance/apps/sessions/remote/{session_id}/messages`) validate their truncation parameters the same way: `tool_use_input_max_bytes` and `tool_result_max_bytes` each accept a positive byte count or `-1` (the server maximum), so a value such as `0` returns the same 400 `invalid_request_error`.
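
A short sketch of the same check on the client side, using a hypothetical `truncation_params` helper that omits any parameter you leave unset:

```python
from typing import Dict, Optional


def truncation_params(
    tool_use_input_max_bytes: Optional[int] = None,
    tool_result_max_bytes: Optional[int] = None,
) -> Dict[str, int]:
    candidates = {
        "tool_use_input_max_bytes": tool_use_input_max_bytes,
        "tool_result_max_bytes": tool_result_max_bytes,
    }
    params = {}
    for name, value in candidates.items():
        if value is None:
            continue  # Not set: leave the parameter out of the request.
        # Valid values are a positive byte count or -1 (the server maximum).
        if value != -1 and value <= 0:
            raise ValueError(f"{name} must be positive or -1")
        params[name] = value
    return params
```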

### Invalid pagination cursor

**Type:** `invalid_request_error`

```text wrap
Invalid activity_id format: 'activity_invalid123'
```

```text wrap
Invalid pagination cursor for 'after_id'
```

**Cause:** A pagination cursor could not be decoded. On the Activity Feed, an `after_id` or `before_id` value that is neither a cursor the API issued nor a well-formed activity ID returns the first body, which echoes the value sent. On the chat and chat message endpoints, an `after_id` or `before_id` value that cannot be decoded returns the second body, which names the parameter.

**Fix:** Treat pagination cursors as opaque strings. Always copy the `first_id` or `last_id` value returned by the previous page; stop when `has_more` is `false`. Do not construct cursors from object IDs.

The directory, project, and session endpoints (organizations, users, roles, role permissions, groups, group members, projects, project attachments, local and remote sessions, and session messages) paginate with an opaque `page` token rather than `after_id` and `before_id`. The same advice applies: pass the `next_page` value from the previous response unchanged, and stop when `has_more` is `false` (or, on the session endpoints, which return no `has_more`, when `next_page` is `null`). A malformed `page` token returns the same 400 `invalid_request_error` as a malformed `after_id` or `before_id`, with a message specific to the endpoint.
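
The two pagination styles can be sketched as generators that only ever copy cursors from the previous response. Here `fetch` is a hypothetical callable that sends one request and returns the decoded JSON. The `data` field name and the pairing of `after_id` with `last_id` are assumptions; check them against the endpoint’s reference page.

```python
from typing import Any, Callable, Dict, Iterator

Page = Dict[str, Any]
Fetch = Callable[[Dict[str, Any]], Page]  # Hypothetical: one request per call.


def walk_id_cursor(fetch: Fetch, params: Dict[str, Any]) -> Iterator[Any]:
    """Paginate an endpoint that uses after_id and before_id."""
    params = dict(params)
    while True:
        page = fetch(dict(params))
        yield from page["data"]  # Assumption: items are under "data".
        if not page["has_more"]:
            return
        # Assumption: last_id feeds after_id. Copy it unchanged.
        params["after_id"] = page["last_id"]


def walk_page_token(fetch: Fetch, params: Dict[str, Any]) -> Iterator[Any]:
    """Paginate an endpoint that uses an opaque page token."""
    params = dict(params)
    while True:
        page = fetch(dict(params))
        yield from page["data"]  # Assumption: items are under "data".
        next_page = page.get("next_page")
        # Session endpoints return no has_more, so a null next_page also ends the walk.
        if page.get("has_more") is False or next_page is None:
            return
        params["page"] = next_page
```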

The two paginated local session endpoints (the list and the messages endpoint) return the following 400 `invalid_request_error` for any `page` value they cannot decode. Examples include a token truncated or altered after you stored it, and one issued by a different endpoint or under a different parent organization. On the local session messages endpoint (`GET /v1/compliance/apps/sessions/local/{session_id}/messages`), each `page` cursor is also bound to the session and `order` it was issued for, so a cursor issued for a different session or sort order returns the same body:

```text wrap
The page parameter is not a valid cursor for this request.
```

Cursors on the messages endpoint also expire 24 hours after the walk (one pass through the pages) began. An expired cursor returns:

```text wrap
The page cursor has expired. Restart the walk without a page parameter; results will reflect the current retention boundary.
```

For an invalid `page` cursor, resend the unmodified `next_page` value from the previous response to the endpoint and session that issued it. For an expired cursor, restart without a `page` parameter; the new walk reflects the retention boundary in effect when it starts, so messages that aged out of the retention period in the meantime are no longer returned (see [Retrieve a local session transcript](https://platform.claude.com/docs/en/manage-claude/compliance-sessions#retrieve-a-local-session-transcript)).
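
A minimal sketch of the restart after an expired cursor. `fetch_page`, `BadRequest`, the `data` field, and the one-restart limit are assumptions. It matches on message text because this page lists no error code for the expired-cursor response, so update the substring if the message is reworded.

```python
from typing import Any, Callable, Dict, List, Optional


class BadRequest(Exception):
    """Hypothetical: raised for a 400, with error.message as the exception text."""


def read_transcript(
    fetch_page: Callable[[Optional[str]], Dict[str, Any]], max_restarts: int = 1
) -> List[Any]:
    restarts = 0
    messages: List[Any] = []
    page: Optional[str] = None
    while True:
        try:
            response = fetch_page(page)
        except BadRequest as err:
            # Re-raise other 400s, and give up once the restart budget is spent.
            if "cursor has expired" not in str(err) or restarts >= max_restarts:
                raise
            restarts += 1
            # Start a new walk; drop earlier pages so no message is counted twice.
            messages, page = [], None
            continue
        messages.extend(response["data"])  # Assumption: items are under "data".
        page = response["next_page"]
        if page is None:
            return messages
```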

### Invalid project filter

**Type:** `invalid_request_error`

```text wrap
project_ids[] holds a value that is not a valid project id.
```

```text wrap
project_ids[] does not take this kind of project yet. Each session names its project in claude_project_id.
```

```text wrap
project_ids[] cannot be combined with user_ids[].
```

```text wrap
project_ids[] requires exactly one organization_ids[] value.
```

```text wrap
The projects in project_ids[] have too many sessions to list by project. Send fewer projects, or list without project_ids[]: each session names its project in claude_project_id.
```

**Cause:** `GET /v1/compliance/apps/sessions/remote` was called with a `project_ids[]` filter that it cannot apply. The second body means that a value is the ID of a classic project. The filter takes only the IDs of projects in the new projects experience. The last body means that the named projects together hold more than 5,000 sessions. When the request names one project, the second sentence of that body starts with `List without project_ids[]`.

**Fix:** Follow the rules in [List a project’s sessions](https://platform.claude.com/docs/en/manage-claude/compliance-sessions#list-a-projects-sessions). Two of the bodies have their own fix:

* For the second body, list without the filter and match on each session’s `claude_project_id`.
* For the last body, do the same, or send fewer projects.

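The list without the filter leaves out some sessions; [List a project’s sessions](https://platform.claude.com/docs/en/manage-claude/compliance-sessions#list-a-projects-sessions) explains which.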
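
The fallback can be sketched as follows. `list_sessions` is a hypothetical callable that walks every page of the remote session list, and `BadRequest` is a hypothetical exception for a 400. The message substrings come from the bodies above and might need updating if they are reworded.

```python
from typing import Any, Callable, Dict, Iterable, List, Sequence

# Substrings of the two messages that call for client-side filtering.
FALLBACK_MARKERS = ("does not take this kind of project", "too many sessions")


class BadRequest(Exception):
    """Hypothetical: raised for a 400, with error.message as the exception text."""


def sessions_for_projects(
    list_sessions: Callable[[Dict[str, Any]], Iterable[Dict[str, Any]]],
    organization_id: str,
    project_ids: Sequence[str],
) -> List[Dict[str, Any]]:
    # project_ids[] needs exactly one organization_ids[] value and no user_ids[].
    base = {"organization_ids[]": [organization_id]}
    try:
        return list(list_sessions({**base, "project_ids[]": list(project_ids)}))
    except BadRequest as err:
        if not any(marker in str(err) for marker in FALLBACK_MARKERS):
            raise
    # Fallback: list without the filter, then match locally. This can miss sessions.
    wanted = set(project_ids)
    return [s for s in list_sessions(base) if s.get("claude_project_id") in wanted]
```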

### Invalid remote session order or filter

**Type:** `invalid_request_error`

```text wrap
order_by=updated_at requires updated_at.gte or updated_at.gt, and allows no other filter except organization_ids[].
```

```text wrap
With order_by=updated_at, updated_at.gte or updated_at.gt must be within the last 30 days. To read older sessions, use order_by=created_at.
```

```text wrap
updated_at filters require order_by=updated_at, which takes updated_at.gte and updated_at.gt.
```

**Cause:** `GET /v1/compliance/apps/sessions/remote` was called with a filter that its `order_by` value does not allow, or with `order_by=updated_at` and either no `updated_at.gte` or `updated_at.gt` bound or a first-page bound more than 30 days in the past.

**Fix:** Follow the rules in [Poll for sessions with new activity](https://platform.claude.com/docs/en/manage-claude/compliance-sessions#poll-for-sessions-with-new-activity). To read older sessions, list in the default order. Upper bounds (`updated_at.lt` and `updated_at.lte`) are not available.
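
A sketch of first-page parameters that satisfy these constraints, using a hypothetical `updated_since_params` helper. It assumes the client clock is close to the server’s, so a bound right at the 30-day edge might still be rejected.

```python
from datetime import datetime, timedelta, timezone
from typing import Any, Dict, Optional, Sequence

MAX_LOOKBACK = timedelta(days=30)


def updated_since_params(
    since: datetime,
    organization_ids: Sequence[str] = (),
    now: Optional[datetime] = None,
) -> Dict[str, Any]:
    """Build first-page parameters for order_by=updated_at."""
    now = now or datetime.now(timezone.utc)
    if since.utcoffset() is None:
        raise ValueError("since needs an explicit UTC offset")
    # Assumption: the local clock approximates the server's 30-day check.
    if now - since > MAX_LOOKBACK:
        raise ValueError("bound is older than 30 days; use order_by=created_at")
    params: Dict[str, Any] = {"order_by": "updated_at", "updated_at.gte": since.isoformat()}
    # organization_ids[] is the only other filter this order allows.
    if organization_ids:
        params["organization_ids[]"] = list(organization_ids)
    return params
```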

### Invalid file ID

**Type:** `invalid_request_error`

```text wrap
Invalid claude_gen_file_id format: 'claude_chat_01H5CWunD7RpVJ5bHa8RCkja'
```

```text wrap
Invalid claude_file_id format: 'claude_gen_file_01TbR8wAcCeFhJkLnPqStUvX'
```

**Cause:** The ID in the path is not in the form the endpoint accepts:

* **Generated-file endpoints** (`/v1/compliance/apps/chats/generated-files/*`) return the first body. They accept every ID in a chat message’s `generated_files` array.
* **File endpoints** (`/v1/compliance/apps/chats/files/*`) return the second body. They accept the IDs in the `files` array and the IDs of project files, including `claude_proj_file_...` IDs. Of the two ID forms in `generated_files`, they accept `claude_file_...` and reject `claude_gen_file_...`.

**Fix:** Follow the step that matches your request:

* **Getting content or metadata:** Send every ID from `generated_files` to the generated-file endpoints. For other IDs, see [Retrieve files and artifacts](https://platform.claude.com/docs/en/manage-claude/compliance-content-data#retrieve-files-and-artifacts).
* **Deleting a generated file:** You can’t delete a file with a `claude_gen_file_...` ID on its own. For a file with a `claude_file_...` ID, follow the steps in [Content that remains after a delete](https://platform.claude.com/docs/en/manage-claude/compliance-content-data#content-that-remains-after-a-delete).
* **Already using the right endpoint:** The ID was truncated or altered. Copy it again from the response that returned it.
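
Because a `claude_file_...` ID can appear in either array, routing by where the ID came from is safer than routing by prefix alone. A minimal sketch, in which the function names and the `source` labels are hypothetical and only the base paths come from this page:

```python
GENERATED_BASE = "/v1/compliance/apps/chats/generated-files"
FILES_BASE = "/v1/compliance/apps/chats/files"


def read_base_path(file_id: str, source: str) -> str:
    """Pick the endpoint family for content or metadata. source labels are hypothetical."""
    if source == "generated_files":
        # Generated-file endpoints accept every ID in this array.
        return GENERATED_BASE
    if source in ("files", "project_files"):
        if file_id.startswith("claude_gen_file_"):
            raise ValueError("file endpoints reject claude_gen_file_ IDs")
        return FILES_BASE
    # Other sources, such as artifacts, are outside this sketch.
    raise ValueError(f"unhandled source: {source}")


def cannot_delete_alone(file_id: str) -> bool:
    """True for IDs that cannot be deleted on their own."""
    return file_id.startswith("claude_gen_file_")
```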

### Transcript page too large

**Type:** `invalid_request_error`

**Error code:** `transcript_page_read_limit_exceeded`, returned in `error.details.error_code`

```text wrap
This page of the session's transcript is too large to read, and retrying will not help. If you are reading newest first (order=desc), read this session oldest first instead: omit the order and page parameters, then follow next_page.
```

**Cause:** `GET /v1/compliance/apps/sessions/local/{session_id}/messages` can return this error for a page of a very large session; no other endpoint returns it. It shares the `invalid_request_error` type with the other 400s, so identify it by its error code, not by the message text, which might be reworded.

**Fix:** Do not retry the request. If it used `order=desc`, read that session oldest first instead:

* Restart the session’s walk (one pass through its pages; see [Retrieve a local session transcript](https://platform.claude.com/docs/en/manage-claude/compliance-sessions#retrieve-a-local-session-transcript)) without `order` (or with `order=asc`) and without `page`, and follow `next_page` until it is `null`. Messages you already stored from the newest-first read keep the same `id`, so deduplicate on `id`.
* Set your client’s request timeout to at least 5 minutes for this walk.

Lowering `limit` is not a reliable way to avoid this error.

If an oldest-first request returns this error, do not retry it either. Keep the pages you have already read, record the session as incomplete, continue with the rest of your export, and contact your Anthropic representative with the `request-id` response header.
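
The full recovery path can be sketched as one loop that falls back to oldest first, deduplicates on `id`, and records an incomplete export instead of retrying. `fetch_page`, `ApiError`, `Export`, the `data` field, and the 60-second timeout for the newest-first read are assumptions.

```python
from dataclasses import dataclass
from typing import Any, Callable, Dict, Optional

TOO_LARGE = "transcript_page_read_limit_exceeded"


class ApiError(Exception):  # Hypothetical: carries the fields parsed from a response.
    def __init__(self, error_code: Optional[str], request_id: Optional[str]):
        super().__init__(error_code)
        self.error_code = error_code
        self.request_id = request_id


@dataclass
class Export:
    messages: Dict[str, Any]  # Keyed by message id, which deduplicates rereads.
    complete: bool
    request_id: Optional[str] = None  # Set when the export needs escalation.


def export_session(fetch_page: Callable[..., Dict[str, Any]], order: str = "desc") -> Export:
    stored: Dict[str, Any] = {}
    page: Optional[str] = None
    while True:
        # At least 5 minutes for the oldest-first walk; 60 s is an assumed default.
        timeout = 300 if order == "asc" else 60
        try:
            response = fetch_page(order=order, page=page, timeout=timeout)
        except ApiError as err:
            if err.error_code != TOO_LARGE:
                raise
            if order == "asc":
                # No further fallback: keep what was read and mark it incomplete.
                return Export(stored, complete=False, request_id=err.request_id)
            order, page = "asc", None  # Restart the walk oldest first.
            continue
        for message in response["data"]:  # Assumption: items are under "data".
            stored.setdefault(message["id"], message)
        page = response["next_page"]
        if page is None:
            return Export(stored, complete=True)
```

After a fallback, `messages` mixes entries from both walks, so sort them before you write the transcript out.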

## 401 Unauthorized

The request carried a Compliance Access Key (`sk-ant-api01-...`) or Admin API key (`sk-ant-admin01-...`) that does not authenticate. On every endpoint except organization settings and Security posture, a request that carries no key, or a key of another type, returns a 404 instead (see [Request not authenticated](https://platform.claude.com/docs/en/manage-claude/compliance-errors#request-not-authenticated)). A valid key with the wrong scopes returns [403 Forbidden](https://platform.claude.com/docs/en/manage-claude/compliance-errors#403-forbidden).

A flagged message read that sends an access token needs no key. It returns a 401 error when the token is invalid, expired, or revoked. For the fix, see [A message read returns a 401 error](https://platform.claude.com/docs/en/manage-claude/enterprise-frontier-safeguards/safety-cases-api-troubleshooting#read-401).

### Invalid, deactivated, or expired API key

**Type:** `authentication_error`

```text wrap
API key is invalid.
```

```text wrap
API key has been deactivated.
```

```text wrap
API key has expired.
```

**Cause:** `API key is invalid.` means the value sent does not match a usable key, for example because it was truncated or altered when it was stored. `API key has been deactivated.` means the key has been disabled or deleted. `API key has expired.` means a Console Admin API key’s expiration date has passed; Compliance Access Keys are not created with one.

**Fix:** Handle each message as follows:

* For `API key is invalid.`, compare the value your client sends with the secret you stored when you created the key. The full secret is shown only once, so if your stored copy is wrong, create a new key.
* For `API key has been deactivated.`, re-enable the key if it was only disabled. Re-enable a Compliance Access Key on the [API settings](https://claude.ai/admin-settings/api-access) page in claude.ai (**API** under **Organization settings**). Re-enable a Console Admin API key on the [Admin keys](https://platform.claude.com/keys/admin-keys) page (`platform.claude.com/keys/admin-keys`) in the Claude Console. If your parent organization is enrolled in [Centralized Management](https://support.claude.com/en/articles/18232924-get-started-with-centralized-management), a parent organization owner re-enables a key that works across all organizations. The owner does this on the [API keys page of admin.claude.com](https://admin.claude.com/api-keys). A deleted key cannot be restored, so create a new key.
* For `API key has expired.`, create a new key.

To switch your integration to a new key, see [Manage and rotate keys](https://platform.claude.com/docs/en/manage-claude/compliance-api-access#manage-and-rotate-keys).
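
All three messages share a status and type, so an integration can only tell them apart by text. A minimal sketch that turns them into operator hints, where `key_hint` and the hint wording are hypothetical and an unrecognized message falls back to a generic hint:

```python
# Messages from this page mapped to hypothetical operator-facing hints.
KEY_HINTS = {
    "API key is invalid.": "Compare the sent value with the stored secret; create a new key if the copy is wrong.",
    "API key has been deactivated.": "Re-enable the key if it was disabled; create a new key if it was deleted.",
    "API key has expired.": "Create a new key.",
}
DEFAULT_HINT = "Check the key, then re-enable or replace it."


def key_hint(message: str) -> str:
    """Return a hint for a 401 authentication_error. None of these cases is retryable as is."""
    # Fall back to a generic hint in case the message has been reworded.
    return KEY_HINTS.get(message.strip(), DEFAULT_HINT)
```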

## 403 Forbidden

In most cases, the key in `x-api-key` is valid but does not carry a scope the endpoint accepts. The message lists the key’s scopes and the scopes the endpoint accepts, so you can compare them without opening the Claude Console or claude.ai:

* **`Got:`** The key carries these scopes.
* **`Needed one of:`** A read endpoint accepts any one of these scopes.
* **`Needed:`** A delete endpoint requires this scope.

On a read endpoint, the `Needed one of:` list also includes `read:org_audit`. This read-only audit scope covers every Compliance API read endpoint (see [Enterprise Admin API key scopes](https://platform.claude.com/docs/en/manage-claude/enterprise-admin-api-key-scopes#across-several-apis)).

A Compliance Access Key’s scopes can’t change after it’s created. To add a scope, create a new key.
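
For logs and alerts, the scope lists can be pulled out of the message. This sketch is for diagnostics only, because the message might be reworded; `parse_scopes` is a hypothetical helper, and it assumes the lists keep the quoted, bracketed form shown on this page.

```python
import ast
import re
from typing import Any, Dict, Optional

# Assumption: both lists keep the ['a', 'b'] form shown in the examples.
SCOPE_PATTERN = re.compile(r"Got: (\[.*?\]) Needed( one of)?: (\[.*?\])")


def parse_scopes(message: str) -> Optional[Dict[str, Any]]:
    """Return the scope lists, or None when the message is not in the expected form."""
    match = SCOPE_PATTERN.search(message)
    if match is None:
        return None
    return {
        "got": ast.literal_eval(match.group(1)),
        "needed": ast.literal_eval(match.group(3)),
        # True for "Needed one of:" (read), False for "Needed:" (delete).
        "any_of": match.group(2) is not None,
    }
```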

A standalone Claude Console organization is one with no parent organization. It cannot create a Compliance Access Key, so fixes that require one do not apply to it. With a Console Admin API key created while the Compliance API was enabled, it can query the Activity Feed.

On the Safety Cases API, the fix depends on what you requested:

* **Safety Cases:** Create a [Console Admin API key](https://platform.claude.com/docs/en/manage-claude/compliance-api-access#create-an-admin-api-key) while that API is available to your organization. An earlier key gets a 403 error.
* **A flagged message:** This error can have other causes and messages. See [A message read returns a 403 error](https://platform.claude.com/docs/en/manage-claude/enterprise-frontier-safeguards/safety-cases-api-troubleshooting#read-403).

On a project in the new projects experience, the project and file deletes can also return a 403 that is not about scope. It usually carries an error code. See [Delete refused by organization settings](https://platform.claude.com/docs/en/manage-claude/compliance-errors#delete-refused-by-organization-settings).

### Insufficient scope: Activity Feed

**Type:** `permission_error`

```text wrap
Missing required scopes. Got: ['read:compliance_user_data'] Needed one of: ['read:compliance_activities', 'read:org_audit']
```

**Cause:** A key without `read:compliance_activities` was used to call `GET /v1/compliance/activities`. There are two common paths to this error:

* A Compliance Access Key (`sk-ant-api01-...`) was created without the `read:compliance_activities` scope.
* A Claude Console Admin API key (`sk-ant-admin01-...`) was created while the Compliance API was not enabled for the organization. Keys created while the Compliance API was not enabled do not carry the scope; see [Set up the Compliance API](https://platform.claude.com/docs/en/manage-claude/compliance-api-access#set-up-the-compliance-api).

**Fix:** Compliance Access Key scopes are immutable after creation. Create a new key that includes `read:compliance_activities`, or use a Claude Console Admin API key. See [Which key do you need?](https://platform.claude.com/docs/en/manage-claude/compliance-api-access#which-key-do-you-need) for the conditions under which an Admin API key carries this scope.

### Insufficient scope: organization data

**Type:** `permission_error`

```text wrap
Missing required scopes. Got: ['read:compliance_user_data'] Needed one of: ['read:compliance_org_data', 'read:org_audit']
```

**Cause:** A key without `read:compliance_org_data` was used to call an organizations, roles, groups, or effective-settings endpoint, or the Security posture endpoint. There are two common paths to this error:

* A Compliance Access Key (`sk-ant-api01-...`) was created without the `read:compliance_org_data` scope.
* A Console Admin API key (`sk-ant-admin01-...`) was used. A key created on the [Admin keys](https://platform.claude.com/keys/admin-keys) page in the Claude Console can’t hold `read:compliance_org_data`, so it can’t read organization metadata.

**Fix:** [Create a new Compliance Access Key](https://platform.claude.com/docs/en/manage-claude/compliance-api-access#set-up-the-compliance-api) with `read:compliance_org_data` selected.

### Retired scope: organization settings

**Type:** `permission_error`

```text wrap
Missing required scopes. Got: ['read:compliance_org_settings'] Needed one of: ['read:compliance_org_data', 'read:org_audit']
```

**Cause:** The `read:compliance_org_settings` scope is retired and does not authorize any request. `GET /v1/compliance/organizations/{organization_id}/settings` requires `read:compliance_org_data`, the same scope as the other organization endpoints. A Compliance Access Key that carries only `read:compliance_org_settings` returns this error on every call to the settings endpoint. You cannot select or grant the retired scope when you create a key.

**Fix:** Compliance Access Key scopes are immutable after creation. [Create a new Compliance Access Key](https://platform.claude.com/docs/en/manage-claude/compliance-api-access#set-up-the-compliance-api) with `read:compliance_org_data` selected, update your integration to use it, then delete the old key. A key that already carries `read:compliance_org_data` is unaffected by the retirement.

### Insufficient scope: user data

**Type:** `permission_error`

```text wrap
Missing required scopes. Got: ['read:compliance_activities'] Needed one of: ['read:compliance_user_data', 'read:org_audit']
```

**Cause:** A key without `read:compliance_user_data` was used to call a chats, messages, files, artifacts, projects, sessions, organization users, user preferences, or group-members endpoint. There are two common paths to this error:

* A Compliance Access Key (`sk-ant-api01-...`) was created without the `read:compliance_user_data` scope.
* A Console Admin API key (`sk-ant-admin01-...`) was used. A key created on the [Admin keys](https://platform.claude.com/keys/admin-keys) page in the Claude Console can’t hold `read:compliance_user_data`.

**Fix:** Use a [Compliance Access Key](https://platform.claude.com/docs/en/manage-claude/compliance-api-access#set-up-the-compliance-api) created in claude.ai with `read:compliance_user_data` selected. If the request really should be Activity Feed only, point the Admin API key at `GET /v1/compliance/activities` instead.

### Insufficient scope: delete

**Type:** `permission_error`

```text wrap
Missing required scopes. Got: ['read:compliance_user_data'] Needed: ['delete:compliance_user_data']
```

**Cause:** A Compliance Access Key without `delete:compliance_user_data` was used to call a `DELETE` endpoint on chats, files, projects, or code artifacts.

**Fix:** [Create a new Compliance Access Key](https://platform.claude.com/docs/en/manage-claude/compliance-api-access#set-up-the-compliance-api) with `delete:compliance_user_data` selected. The delete scope is separate from `read:compliance_user_data` so that read-only audit keys cannot delete content.
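
Taken together, the scope errors above suggest a startup check that compares the scopes you recorded when you created a key with the calls a job will make. A minimal sketch, in which the family labels and `missing_families` are hypothetical and the scopes come from the messages on this page:

```python
from typing import Iterable, List

# Hypothetical family labels; any one scope in a set is enough for that family.
ACCEPTED_SCOPES = {
    "activities": {"read:compliance_activities", "read:org_audit"},
    "org_data": {"read:compliance_org_data", "read:org_audit"},
    "user_data": {"read:compliance_user_data", "read:org_audit"},
    "delete": {"delete:compliance_user_data"},
}


def missing_families(key_scopes: Iterable[str], families: Iterable[str]) -> List[str]:
    """Return the endpoint families that would fail with a scope-related 403."""
    held = set(key_scopes)
    # A family is missing when the key holds none of its accepted scopes.
    return [family for family in families if held.isdisjoint(ACCEPTED_SCOPES[family])]
```

The retired `read:compliance_org_settings` scope appears in no set, so a key that carries only that scope fails the check for every family.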

### Delete refused by organization settings

**Type:** `permission_error`

**Error code:** `organization_requires_own_api_key` or `organization_compliance_restricted`, returned in `error.details.error_code`

```text wrap
The project's organization has compliance settings under which only an API key created in that organization can delete this kind of project. Nothing was deleted.
```

```text wrap
One of the organizations your API key reaches has compliance settings that do not allow this kind of project to be deleted through the Compliance API, so this request cannot tell whether the project exists. Nothing was deleted.
```

**Cause:** An organization’s compliance settings, not the key’s scopes, blocked the delete. This can happen with either of these calls:

* `DELETE /v1/compliance/apps/projects/{project_id}` on a project in the new projects experience
* `DELETE /v1/compliance/apps/chats/files/{claude_file_id}` on one of that project’s files

The messages shown come from the project delete. The file delete words them differently, so identify each response by its error code.

A 403 with no error code can have a message that begins `Your API key can delete this kind of`. That message means the key can delete only in its own organization, and that organization does not hold the project.

Where a key can delete projects in the new projects experience depends on the key:

* A Compliance Access Key created in claude.ai after June 2026 deletes them only in the organization it was created in.
* Keys [created at admin.claude.com](https://platform.claude.com/docs/en/manage-claude/admin-api-keys#keys-under-centralized-management) and most older keys that work across all organizations can delete them in any organization under your parent organization.

**Fix:** Handle each response as follows:

* For `organization_requires_own_api_key`, send the request with a [Compliance Access Key](https://platform.claude.com/docs/en/manage-claude/compliance-api-access#set-up-the-compliance-api) that covers only the project’s organization.
* For `organization_compliance_restricted`, do not retry. If you need the content deleted, contact your Anthropic representative.
* For the 403 with no error code, send the request with a key that covers only the project’s organization.

The `organization_compliance_restricted` response and the 403 with no error code can also come after an earlier call deleted the project. To check whether it is gone, see [Delete a project or file in the new projects experience](https://platform.claude.com/docs/en/manage-claude/compliance-content-data#delete-a-project-or-file-in-the-new-projects-experience).
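
The handling above can be sketched as one lookup. This minimal sketch assumes a parsed JSON error body; the function name and the returned labels are hypothetical, not API values.

```python
def delete_403_action(body: dict) -> tuple:
    """Return (next_step, may_already_be_deleted) for a 403 from a delete.

    Hypothetical helper: the step labels are illustrative, not API values.
    """
    error = body.get("error", {})
    code = (error.get("details") or {}).get("error_code")

    if code == "organization_requires_own_api_key":
        return "use_single_org_key", False
    if code == "organization_compliance_restricted":
        # Do not retry; an earlier call might have deleted the project.
        return "stop_and_contact_anthropic", True
    # This response has no error code, so the message prefix is the only signal.
    message = error.get("message", "")
    if code is None and message.startswith("Your API key can delete this kind of"):
        return "use_single_org_key", True
    return "other_403", False
```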

## 404 Not Found

A 404 whose message names a resource or a resource type means the ID in the path does not exist or was already deleted. Compliance API deletes are permanent, so a 404 on a previously known ID usually means the content is gone, removed by a Compliance API delete call or a retention policy. For a file or artifact, a user might instead have deleted its chat in claude.ai.

These 404s mean something else:

* **Bare `Not found`:** The request did not authenticate, or the path does not exist. Any endpoint can return it, list endpoints included. See [Request not authenticated](https://platform.claude.com/docs/en/manage-claude/compliance-errors#request-not-authenticated).
* **Bare `Not found` from the Security posture endpoint:** This response is not an authentication failure. The [Security posture results reference](https://platform.claude.com/docs/en/manage-claude/compliance-security-posture/results-reference#handle-errors) lists its causes.
* **`Local sessions are not available.`:** Every local session call returns it, the list included, while the endpoints are unavailable to your parent organization. It does not depend on the session ID and can be temporary. Keep your queued IDs, and see [Local session not found](https://platform.claude.com/docs/en/manage-claude/compliance-errors#local-session-not-found).
* **404 from a `pending` remote session’s messages endpoint:** A session still being provisioned has no transcript yet. Its messages endpoint returns 404 until the session starts. See [Remote session not found](https://platform.claude.com/docs/en/manage-claude/compliance-errors#remote-session-not-found).
* **A file in the new projects experience:** An ID from before the file’s last save usually returns 404 while the file remains. See [File not found](https://platform.claude.com/docs/en/manage-claude/compliance-errors#file-not-found).
* **A project in the new projects experience:** The API doesn’t return every such project, so a 404 doesn’t prove that the project or its files are gone. See [Delete a project or file in the new projects experience](https://platform.claude.com/docs/en/manage-claude/compliance-content-data#delete-a-project-or-file-in-the-new-projects-experience).
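
One way to avoid dropping live IDs is to rule out these exceptions before you treat a 404 as a deletion. This sketch assumes your client already knows the session status and whether a project is in the new projects experience; the function, its parameters, and its labels are hypothetical.

```python
def classify_404(
    path: str,
    message: str,
    resource_id: str = "",
    session_status: str = "",
    in_new_projects: bool = False,
) -> str:
    """Hypothetical triage: only "likely_deleted" suggests the content is gone."""
    if message == "Not found":
        # The same bare body has different causes on Security posture.
        if path.endswith("/security_posture"):
            return "see_security_posture_reference"
        return "check_key_and_path"
    if message == "Local sessions are not available.":
        return "keep_queued"
    if session_status == "pending":
        return "retry_after_session_starts"
    if resource_id.startswith("claude_proj_file_"):
        # Each save assigns a new ID, so this one might be stale.
        return "look_up_current_file_id"
    if in_new_projects:
        return "not_proof_of_deletion"
    return "likely_deleted"
```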

The activity-type strings cited in each Fix, such as `claude_chat_created`, are values you can pass to the Activity Feed `activity_types[]` filter. For every supported value, see [Query compliance activities](https://platform.claude.com/docs/en/api/compliance/activities/list).

### Request not authenticated

**Type:** `not_found_error`

```text wrap
Not found
```

**Cause:** The request did not carry a credential the Compliance API accepts. Either you sent no API key, or the key is not a Compliance Access Key (`sk-ant-api01-...`) or Console Admin API key (`sk-ant-admin01-...`). For example, a Developer API key (`sk-ant-api03-...`) does not work.

The status, type, and message are the same as for a path that does not exist. They do not depend on the endpoint or any resource ID. List endpoints such as `GET /v1/compliance/activities` return this body too.

Two endpoints answer these requests with 401 `authentication_error`: `GET /v1/compliance/organizations/{organization_id}/settings` and the Security posture endpoint, `GET /v1/compliance/organizations/{organization_id}/security_posture`. On every endpoint, a Compliance Access Key or Console Admin API key that does not authenticate returns [401 Unauthorized](https://platform.claude.com/docs/en/manage-claude/compliance-errors#401-unauthorized) instead.

**Fix:** Follow the step for your case:

* **Missing or wrong key:** Send the key in the `x-api-key` header and check that it starts with `sk-ant-api01-` or `sk-ant-admin01-`. See [Which key do you need?](https://platform.claude.com/docs/en/manage-claude/compliance-api-access#which-key-do-you-need) for the key types.
* **Flagged message read:** Instead of a key, send an [access token for flagged messages](https://platform.claude.com/docs/en/manage-claude/enterprise-frontier-safeguards/safety-cases-api#read-a-message). For other causes, see [Every message read returns a 404 error](https://platform.claude.com/docs/en/manage-claude/enterprise-frontier-safeguards/safety-cases-api-troubleshooting#every-read-404).
* **`Not found` on one path while others succeed:** If the header and key are right, check that path against the [Compliance API reference](https://platform.claude.com/docs/en/api/compliance).
* **Security posture endpoint:** See [Errors in the Security posture results reference](https://platform.claude.com/docs/en/manage-claude/compliance-security-posture/results-reference#handle-errors) instead.
* **Transparency log endpoints:** With a valid key, a bare `Not found` can mean that there is no log this key can read. See [Errors in the transparency log guide](https://platform.claude.com/docs/en/manage-claude/access-transparency-log#errors).
* **[Claude Models on Google Cloud (Anthropic managed)](https://platform.claude.com/docs/en/build-with-claude/claude-models-on-google-cloud/anthropic-managed) and [Claude Platform on AWS](https://platform.claude.com/docs/en/build-with-claude/claude-platform-on-aws):** Use the platform’s credentials instead of a key. See [How the Compliance API works](https://platform.claude.com/docs/en/manage-claude/compliance-api#how-the-compliance-api-works).
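
Because a wrong key type looks like a wrong path, a prefix check at startup can catch it before any request goes out. This minimal sketch uses a hypothetical helper, builds only the authentication header, and does not apply to flagged message reads or platform credentials.

```python
# Compliance Access Key and Console Admin API key prefixes.
ACCEPTED_PREFIXES = ("sk-ant-api01-", "sk-ant-admin01-")


def auth_header(api_key: str) -> dict:
    """Hypothetical helper: fail fast on a missing or wrong key type."""
    key = api_key.strip()
    if not key.startswith(ACCEPTED_PREFIXES):
        # Leave the key out of the message so it never reaches logs.
        raise ValueError("not a Compliance Access Key or Console Admin API key")
    return {"x-api-key": key}
```

A matching prefix shows only that the key type is right. The key can still fail to authenticate, which returns 401.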

### Chat not found

**Type:** `not_found_error`

```text wrap
Chat conversation not found: 'claude_chat_01H5CWunD7RpVJ5bHa8RCkja'
```

**Cause:** The chat ID in the path does not match a chat readable through the Compliance API. The chat might have been hard-deleted through a previous Compliance API call or removed by your organization’s retention policy, or it might belong to an organization the calling key cannot read. Chats that a user deleted in claude.ai do not return 404; they remain readable, with `deleted_at` populated, but without their message content.

**Fix:** Confirm the chat ID against a recent `claude_chat_created` or `claude_chat_viewed` activity. If the activity is recent and the read still fails, the chat has been hard-deleted (through this API or by retention-policy expiry) or belongs to an organization outside your key’s scope.

### File not found

**Type:** `not_found_error`

```text wrap
File not found: 0d3b8f72-6c1e-4a59-b2de-7f4c9a1e5b60
```

```text wrap
No file is found with the provided id.
```

**Cause:** The file ID does not exist in an organization your key can read, or the file has been deleted. Deleting a chat in claude.ai usually also deletes the files attached to it, although the chat itself remains listed. For exceptions, see [Content that remains after a delete](https://platform.claude.com/docs/en/manage-claude/compliance-content-data#content-that-remains-after-a-delete).

The body depends on the ID kind:

* **`claude_file_...` ID:** The first body, from both the file endpoints and the generated-file endpoints. It identifies the file by its underlying UUID rather than by the ID sent in the request.
* **`claude_proj_file_...` ID:** The second body. Each save gives the file a new ID, so an ID from before the last save usually returns this body even though the file remains.

**Fix:** Follow the first step that matches your ID:

* **ID from `generated_files`:** Follow the fix in [Generated file or artifact not found](https://platform.claude.com/docs/en/manage-claude/compliance-errors#generated-file-or-artifact-not-found).
* **`claude_proj_file_...` ID:** List the project’s attachments with `GET /v1/compliance/apps/projects/{project_id}/attachments` to find the file’s current ID.
* **`claude_file_...` ID:** Reconcile against recent `claude_file_uploaded` or `claude_file_deleted` activities.

When you reconcile, also check for the chat’s `claude_chat_deleted` activity, because files deleted along with a chat have no `claude_file_deleted` activity. When your organization’s retention policy deletes a chat, the Activity Feed records no `claude_chat_deleted` activity.

If the file was deleted, its content is gone. Its activity records remain in the feed for the 6-year retention window.
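
The ordered steps and the reconciliation rule can be sketched together. This example assumes you have already collected the activity types recorded for the file and its chat; the function name and labels are hypothetical.

```python
def file_404_step(file_id: str, from_generated_files: bool, activity_types: set) -> str:
    """Hypothetical helper: return the first step that matches the ID."""
    if from_generated_files:
        return "follow_generated_file_fix"
    if file_id.startswith("claude_proj_file_"):
        return "list_project_attachments"
    if file_id.startswith("claude_file_"):
        # A file deleted with its chat has only the chat-level activity.
        if activity_types & {"claude_file_deleted", "claude_chat_deleted"}:
            return "deleted"
        # Retention deletes record no claude_chat_deleted activity, so a
        # missing record does not prove that the file still exists.
        return "unconfirmed"
    return "unrecognized_id"
```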

### Generated file or artifact not found

**Type:** `not_found_error`

```text wrap
Generated file not found: 'claude_gen_file_01TbR8wAcCeFhJkLnPqStUvX'
```

```text wrap
Generated file content not found: 'claude_gen_file_01TbR8wAcCeFhJkLnPqStUvX'
```

```text wrap
Artifact version not found: 'claude_artifact_version_01KmNpQrSt3UvWxYz5AbCdEfG'
```

**Cause:** The ID in the path does not match a tool-generated file or artifact version readable through the Compliance API. Generated files and artifacts are usually deleted with the chat they were created in, including when a user deletes the chat in claude.ai. For exceptions, see [Content that remains after a delete](https://platform.claude.com/docs/en/manage-claude/compliance-content-data#content-that-remains-after-a-delete).

The message depends on the endpoint, the ID’s form, and what is missing, but the fix is the same. The endpoints can return these messages:

* **Generated-file metadata endpoint:** `Generated file not found`
* **Generated-file content endpoint:** `Generated file content not found` or `File content not found`
* **Either generated-file endpoint:** [`File not found`](https://platform.claude.com/docs/en/manage-claude/compliance-errors#file-not-found) or [`Chat conversation not found`](https://platform.claude.com/docs/en/manage-claude/compliance-errors#chat-not-found)
* **Either artifact endpoint:** `Artifact version not found`

**Fix:** Use [Get chat messages](https://platform.claude.com/docs/en/api/compliance/apps/chats/messages/list) to look up the chat the ID came from. Then, follow the first step that matches:

* **The chat’s `deleted_at` is populated, or a `claude_chat_deleted` activity names the chat:** The content is gone. Remove the ID from your queue.
* **The lookup returns 404:** See [Chat not found](https://platform.claude.com/docs/en/manage-claude/compliance-errors#chat-not-found). When your organization’s retention policy deletes a chat, the Activity Feed records no `claude_chat_deleted` activity.
* **The chat isn’t deleted:** Confirm the ID against the `generated_files` and `artifacts` arrays on the chat’s messages. If a file is no longer listed, it might have been deleted on its own.
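
The order of these checks matters: a `claude_chat_deleted` activity settles the question even when the lookup returns 404. This sketch assumes you pass in the lookup result and the IDs gathered from the `generated_files` and `artifacts` arrays; all names and labels are hypothetical.

```python
from typing import Optional


def generated_404_step(
    item_id: str,
    lookup_status: int,
    deleted_at: Optional[str],
    chat_deleted_activity: bool,
    listed_ids: set,
) -> str:
    """Hypothetical helper: apply the checks in the documented order."""
    if deleted_at or chat_deleted_activity:
        return "remove_from_queue"
    if lookup_status == 404:
        return "follow_chat_not_found"
    # The chat is live: compare against the IDs its messages still list.
    if item_id not in listed_ids:
        return "possibly_deleted_on_its_own"
    return "still_listed"
```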

### Project not found

**Type:** `not_found_error`

```text wrap
No project is found with the provided id.
```

```text wrap
No project found with provided id, or it has already been deleted.
```

**Cause:** The project ID does not exist or has been deleted. The project detail, attachments, and collaborators endpoints return the first body; `DELETE /v1/compliance/apps/projects/{project_id}` returns the second.

The API doesn’t return every project in the new projects experience, so these errors can also appear for one that still exists.

**Fix:** Reconcile against recent `claude_project_created` or `claude_project_deleted` activities. The Activity Feed continues to expose the project’s lifecycle events even after the project itself is gone. When your organization’s retention policy deletes a project, the Activity Feed records no `claude_project_deleted` activity.

### Project document not found

**Type:** `not_found_error`

```text wrap
No project document found with the provided id.
```

```text wrap
No project document found with the provided id, or it has already been deleted.
```

**Cause:** The project document ID does not exist or has been deleted. The document content and metadata endpoints return the first body; `DELETE /v1/compliance/apps/projects/documents/{document_id}` returns the second. This error applies to text project documents (`claude_proj_doc_...`), not to project files.

**Fix:** Use `GET /v1/compliance/apps/projects/{project_id}/attachments` to list current attachments. If the document is missing, it was deleted. If you need only its metadata, look up its `claude_project_document_uploaded` activity record, which shows who uploaded the document, when, and to which project, but not its name.

### Local session not found

**Type:** `not_found_error`

```text wrap
Local session not found.
```

**Cause:** The session ID passed to `GET /v1/compliance/apps/sessions/local/{session_id}` or `GET /v1/compliance/apps/sessions/local/{session_id}/messages` does not match a local session readable through the Compliance API. Both endpoints return this one message, without distinguishing the cause, in any of the following cases:

* The ID is not a session in an organization your key can read (including IDs that belong to another parent organization).
* The session never existed.
* [Zero data retention](https://platform.claude.com/docs/en/manage-claude/api-and-data-retention#zero-data-retention-zdr-scope) is in effect for the session.
* All of the session’s activity has aged past the retention period that applies to the organization that ran it.

The `Local session not found.` response has no transient form, because local sessions have no provisioning (`pending`) state. Compare [Remote session not found](https://platform.claude.com/docs/en/manage-claude/compliance-errors#remote-session-not-found), where a `pending` session returns 404 until it starts. A session ID that is not a well-formed `clls_` identifier returns [400 Bad Request](https://platform.claude.com/docs/en/manage-claude/compliance-errors#400-bad-request) instead.

The local session endpoints, including the list endpoint, return a different 404 message, `Local sessions are not available.`, while the endpoints themselves are unavailable to your parent organization. That response does not depend on the session ID; no customer-side key, scope, or setting changes it, and it can be temporary. Both responses carry the `not_found_error` type; the message text is what tells them apart.

**Fix:** Confirm the session ID against `GET /v1/compliance/apps/sessions/local`; see [Sessions on users’ machines](https://platform.claude.com/docs/en/manage-claude/compliance-sessions#retrieve-local-sessions). Then, follow the step for your case:

* **The session no longer appears in the list:** Its content has aged past retention (or the session is otherwise no longer in an organization your key can read) and its transcript is not retrievable. Remove the ID from your queue.
* **Every call, including the list, returns `Local sessions are not available.`:** Keep your queued session IDs and retry on your next scheduled run. If the response persists, contact your Anthropic representative and include the `request-id` response header.
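
Because both 404s share a type, a queue worker has to branch on the message. This minimal sketch assumes `listed_ids` comes from a complete walk of the list endpoint; the function name and labels are hypothetical.

```python
def local_404_action(session_id: str, message: str, listed_ids: set) -> str:
    """Hypothetical helper: decide what to do with a queued local session ID."""
    if message == "Local sessions are not available.":
        # Says nothing about this ID, so keep it for the next run.
        return "keep_and_retry_next_run"
    if message == "Local session not found." and session_id not in listed_ids:
        # Assumption: listed_ids covers every page of the list response.
        return "remove_from_queue"
    return "investigate"
```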

### Remote session not found

**Type:** `not_found_error`

```text wrap
Remote session not found.
```

**Cause:** The session ID passed to `GET /v1/compliance/apps/sessions/remote/{session_id}/messages` does not match a session transcript readable through the Compliance API. This occurs in any of the following cases:

* The session ID (`cse_...`) does not exist or the session has been deleted.
* The session belongs to an organization your key cannot read.
* The session’s `status` is still `pending`: a pending session has no transcript yet, so the messages endpoint returns 404 until the session starts.

A session ID that is not a well-formed `cse_` identifier returns [400 Bad Request](https://platform.claude.com/docs/en/manage-claude/compliance-errors#400-bad-request) instead.

**Fix:** Confirm the session ID and its `status` against `GET /v1/compliance/apps/sessions/remote`; see [Sessions in the cloud](https://platform.claude.com/docs/en/manage-claude/compliance-sessions#retrieve-remote-sessions). If the session is `pending`, retry after it leaves that status. If the session no longer appears in the list, it has been deleted and its transcript is not retrievable.
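
The same check can be sketched against the list results. This example assumes you build a map of session ID to `status` from a complete walk of the list endpoint; the function name and labels are hypothetical.

```python
def remote_404_action(session_id: str, status_by_id: dict) -> str:
    """Hypothetical helper: interpret a 404 from the messages endpoint."""
    if session_id not in status_by_id:
        # Assumption: status_by_id covers every page of the list response.
        return "not_retrievable"
    if status_by_id[session_id] == "pending":
        # No transcript exists until the session starts.
        return "retry_after_pending"
    return "investigate"
```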

### Organization, role, or group not found

**Type:** `not_found_error`

```text wrap
The "ce86b5f3-7c16-48b3-a9f3-e1d2c4b8a0f1" organization does not exist or the requester is not authorized to access it.
```

The organization, role, and group endpoints return a 404 `not_found_error` in the standard error format. The organization message names the `org_uuid`; the role and group messages are generic (`Role not found.`, `Group not found.`).

**Cause:** The ID in the path (`org_uuid`, `role_id`, or `group_id`) does not exist or no longer belongs to a tree the calling key can read. Roles and groups can be deleted, and organizations can be unlinked from the parent tree.

**Fix:** Verify the ID against the corresponding list endpoint, and reconcile against recent organization, role, or group activities in the [Activity Feed](https://platform.claude.com/docs/en/manage-claude/compliance-activity-feed).

### Organization settings not available

**Type:** `not_found_error`

```text wrap
organization `91012d09-e48b-438e-a489-1bebfd8fa6f9` not found in this organization's hierarchy
```

**Cause:** `GET /v1/compliance/organizations/{organization_id}/settings` returns this 404 in three cases:

* The `organization_id` is not one of the organizations that your key covers.
* The `organization_id` is not a valid UUID.
* The settings endpoint is not enabled for your parent organization.

The endpoint intentionally returns the same body in all three cases, so a 404 does not reveal whether an organization exists.

**Fix:** Verify the ID against [List organizations](https://platform.claude.com/docs/en/api/compliance/organizations/list). If a known-good organization ID still returns 404, the settings endpoint is not enabled for your parent organization; contact your Anthropic representative.
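
The response does not distinguish the three cases, but your client can narrow them down by elimination. This sketch takes a set of lowercase IDs from List organizations; the function name and labels are hypothetical.

```python
import uuid


def settings_404_cause(organization_id: str, known_org_ids: set) -> str:
    """Hypothetical helper: eliminate the three causes one at a time."""
    normalized = organization_id.lower()
    try:
        uuid.UUID(organization_id)
        valid = True
    except ValueError:
        valid = False
    if not valid:
        return "invalid_uuid"
    if normalized not in known_org_ids:
        return "not_covered_by_key"
    return "endpoint_not_enabled"
```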

## 409 Conflict

The request is well-formed and authorized but conflicts with the resource’s current state. The body carries the `invalid_request_error` type, which 400 responses also use, so distinguish a conflict by the 409 status code rather than by `error.type`.

### Project has attached chats

**Type:** `invalid_request_error`

```text wrap
The "claude_proj_01KGp4eZNug9ri4kE35RSppq" project cannot be deleted as it has chats attached to it. Delete or detach all chats, and try deleting the project again.
```

**Cause:** `DELETE /v1/compliance/apps/projects/{project_id}` was called on a classic project (`is_coordinated` is `false`) that still has chats attached.

**Fix:** List the project’s chats with `GET /v1/compliance/apps/chats?user_ids[]={user_id}&project_ids[]={project_id}`. The `project_ids[]` filter requires at least one `user_ids[]` value; enumerate user IDs through [List organization users](https://platform.claude.com/docs/en/manage-claude/compliance-org-data#list-organization-users). Delete each chat with `DELETE /v1/compliance/apps/chats/{claude_chat_id}`, and then retry the project delete.
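
The sequence can be sketched as follows. `list_chat_ids` and `delete` are hypothetical callables that you supply: the first is assumed to follow pagination and return chat IDs, and the second to raise on a non-2xx response.

```python
from typing import Callable, Iterable
from urllib.parse import urlencode

BASE = "/v1/compliance/apps"


def delete_classic_project(
    project_id: str,
    user_ids: Iterable[str],
    list_chat_ids: Callable[[str], Iterable[str]],  # hypothetical, paginates
    delete: Callable[[str], None],  # hypothetical, raises on failure
) -> int:
    """Delete a project's chats, then the project. Return the chat count."""
    chat_ids = set()
    for user_id in user_ids:
        # project_ids[] requires at least one user_ids[] value.
        query = urlencode(
            {"user_ids[]": user_id, "project_ids[]": project_id}, safe="[]"
        )
        chat_ids.update(list_chat_ids(f"{BASE}/chats?{query}"))
    for chat_id in sorted(chat_ids):
        delete(f"{BASE}/chats/{chat_id}")
    delete(f"{BASE}/projects/{project_id}")
    return len(chat_ids)
```

The sketch collects every chat ID before it deletes anything, so the deletes cannot change a listing that is still being paged. Compliance API deletes are permanent, so review the collected IDs first.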

### Project has sessions this API cannot delete

**Type:** `invalid_request_error`

```text wrap
The "chan_01Hq7ZkXw3Tn5vB8mRc2LdPy" project was not deleted as it has sessions attached to it that this API cannot delete.
```

**Cause:** `DELETE /v1/compliance/apps/projects/{project_id}` was called on a project in the new projects experience. Any of these can cause the error:

* The project holds a session that this endpoint cannot delete. Examples are a thread connected to the owner’s computer and a thread session that another user owns or started.
* A chat is connected to the owner’s computer.
* The project has more than 5,000 sessions.

This request deleted nothing. Sessions that an earlier request for the project deleted stay deleted.

**Fix:** A retry returns the same response until the cause is removed. For a thread connected to the owner’s computer, the owner can do one of these:

* Disconnect the computer from the thread in Claude.
* Resolve the thread.
* Delete the thread.

Then, send the delete again.

In most cases, the owner can delete the project in Claude instead. That delete can also leave some sessions behind.

If neither works, contact your Anthropic representative and include the `request-id` response header.

## 429 Too Many Requests

Requests to the Compliance API are limited to **600 requests per minute for each [parent organization](https://platform.claude.com/docs/en/manage-claude/compliance-api#how-the-compliance-api-works)**. The limit is one budget shared across every key under the parent (Compliance Access Keys and the Admin API keys of all linked organizations) and across every `/v1/compliance/*` endpoint. For a standalone Claude Console organization, which has no parent organization, the 600-request budget applies to the organization itself and is shared across its Admin API keys.

Some requests also count against another limit for each parent organization:

* The remote session endpoints carry a second request budget, and their list has a lower limit for requests with `order_by=updated_at`.
* The Security posture endpoint has a lower limit of its own.

Contact your Anthropic representative if your integration needs a higher limit.

One 429 is different: on a very large session, the local session messages endpoint might return [Server busy reading large transcripts](https://platform.claude.com/docs/en/manage-claude/compliance-errors#server-busy-reading-large-transcripts), which is not a rate limit and not a limit on your organization. Its entry, at the end of this section, says how to identify it and what to do.

Once your API key authenticates, Compliance API responses report the shared budget, so your client can throttle proactively instead of waiting for a 429. Responses from Security posture, and from the remote session list with `order_by=updated_at`, can report their own limit instead, as described later in this section. Each response uses the standard [rate-limit response headers](https://platform.claude.com/docs/en/api/rate-limits#response-headers):

* `anthropic-ratelimit-requests-limit` is the per-minute request budget.
* `anthropic-ratelimit-requests-remaining` is the budget left in the current window.
* `anthropic-ratelimit-requests-reset` is the RFC 3339 timestamp when the window resets and the full budget is restored.

A 429 response also carries a `retry-after` header with the number of seconds to wait before sending the next request. This value might include a small safety margin beyond `anthropic-ratelimit-requests-reset`; honor `retry-after`.

```http
HTTP/1.1 429 Too Many Requests
date: Tue, 21 Apr 2026 14:38:02 GMT
retry-after: 25
anthropic-ratelimit-requests-limit: 600
anthropic-ratelimit-requests-remaining: 0
anthropic-ratelimit-requests-reset: 2026-04-21T14:38:25Z
```

```json
{
  "error": {
    "type": "rate_limit_error",
    "message": "Compliance API rate limit of 600 requests per minute per parent organization has been exceeded. Retry after the time indicated by the retry-after header. Quote the request-id response header when contacting Anthropic support."
  }
}
```
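
The sample headers show the safety margin. This short worked example parses them with the Python standard library, assuming lowercase header names; the variable names are illustrative.

```python
from datetime import datetime
from email.utils import parsedate_to_datetime

# Values copied from the sample 429 response (lowercase names assumed).
headers = {
    "date": "Tue, 21 Apr 2026 14:38:02 GMT",
    "retry-after": "25",
    "anthropic-ratelimit-requests-reset": "2026-04-21T14:38:25Z",
}

sent = parsedate_to_datetime(headers["date"])
# fromisoformat accepts a trailing "Z" only from Python 3.11, so rewrite it.
reset = datetime.fromisoformat(
    headers["anthropic-ratelimit-requests-reset"].replace("Z", "+00:00")
)

until_reset = (reset - sent).total_seconds()  # 23.0
wait = int(headers["retry-after"])  # 25: the value to honor
margin = wait - until_reset  # 2.0
```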

**Cause:** Your requests exhausted one of these limits:

* The shared limit. Your parent organization (or standalone Claude Console organization) sent more than 600 requests to `/v1/compliance/*` in a 1-minute window. The count covers all keys that share its budget.
* The remote session endpoints’ second request budget.
* The remote session list’s limit for `order_by=updated_at`.
* The Security posture endpoint’s own limit.
* A separate delete budget for your parent organization. A project or file delete in the new projects experience can exhaust it.

The rest of this section describes the limits other than the shared one.

**Fix:** Wait the number of seconds in the `retry-after` header, then retry. If the header is absent (for example, stripped by an intermediary), fall back to exponential backoff (start at 1 second, double up to 60 seconds). Do not advance your pagination cursor on a 429: the failed request returned no data, so the cursor from the last successful page is still correct.
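
A minimal sketch of that loop follows. `fetch_page` is a hypothetical callable that returns the status, headers with lowercase names, the page’s items, and the next cursor; the cap on attempts is an assumption, not an API rule.

```python
import time
from typing import Optional


def wait_seconds(retry_after: Optional[str], attempt: int) -> float:
    """Honor retry-after; otherwise wait 1, 2, 4, ... up to 60 seconds."""
    if retry_after is not None:
        return float(retry_after)
    return float(min(60, 2 ** attempt))


def fetch_all(fetch_page, sleep=time.sleep, max_attempts: int = 8):
    """Yield every item. fetch_page and max_attempts are hypothetical."""
    cursor, attempt = None, 0
    while True:
        status, headers, items, next_cursor = fetch_page(cursor)
        if status == 429:
            if attempt + 1 >= max_attempts:
                raise RuntimeError("still rate limited")
            sleep(wait_seconds(headers.get("retry-after"), attempt))
            attempt += 1
            continue  # Same cursor: the failed request returned no data.
        if status != 200:
            raise RuntimeError(f"unexpected status {status}")
        attempt = 0
        yield from items
        if next_cursor is None:
            return
        cursor = next_cursor  # Advance only after a successful page.
```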

Requests that fail authentication (a missing or unrecognized key, or a Claude API key rather than a Compliance Access Key or Admin API key) are rejected before the rate limiter and do not consume quota. A valid key that lacks the endpoint’s required scope consumes one quota unit before the 403 is returned. On Security posture, the scope is checked before the rate limit, so that 403 uses no quota.

The Security posture endpoint also has a lower limit of its own, keyed to your parent organization like the shared limit. A request there that the shared limit lets through also counts against the endpoint’s own limit, so a request that the endpoint’s own limit refuses has still used one request of the shared limit. The endpoint’s `anthropic-ratelimit-requests-*` headers describe the limit that refused the request, or else the one with fewer requests left. A 404 counts against both limits in these cases:

* Security posture isn’t available to the requested organization.
* The Security posture page has been turned off for that organization.
* The endpoint doesn’t serve that organization.

The [local session endpoints](https://platform.claude.com/docs/en/manage-claude/compliance-sessions#retrieve-local-sessions) count only against the shared limit. One 429 comes from no request budget: [Server busy reading large transcripts](https://platform.claude.com/docs/en/manage-claude/compliance-errors#server-busy-reading-large-transcripts), which only the local session messages endpoint returns.

The [remote session endpoints](https://platform.claude.com/docs/en/manage-claude/compliance-sessions#retrieve-remote-sessions) also carry a second request budget, keyed to your parent organization like the shared limit, on top of it. A 429 from that budget carries a `retry-after` header that is always `1` (a minimum wait, not the actual reset time). Any `anthropic-ratelimit-*` headers on that response describe the shared limit rather than this budget, so back off exponentially if the 429 repeats.

A remote session list request with `order_by=updated_at` that the shared limit lets through also counts against a lower limit for that order. Its `anthropic-ratelimit-requests-*` headers describe whichever of these two limits refused the request, or else the one of the two with fewer requests left.

These deletes in the new projects experience also count against a delete budget for your parent organization, on top of the shared limit:

* The project delete (`DELETE /v1/compliance/apps/projects/{project_id}`) on a project in the new projects experience
* The file delete (`DELETE /v1/compliance/apps/chats/files/{claude_file_id}`) on one of its files

A 429 from that budget carries a `retry-after` header of `1`. That is a minimum wait, so back off exponentially if the 429 repeats. For how a project delete proceeds over several calls, see [Delete a project or file in the new projects experience](https://platform.claude.com/docs/en/manage-claude/compliance-content-data#delete-a-project-or-file-in-the-new-projects-experience).
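
When `retry-after` is only a minimum, one option is to treat it as a floor under the backoff schedule. This sketch uses a hypothetical helper and assumes the same 1-to-60-second schedule used elsewhere on this page.

```python
def delay_for_429(retry_after: int, repeats: int) -> int:
    """Hypothetical helper: never wait less than retry-after.

    repeats counts the earlier consecutive 429s for this request.
    """
    backoff = min(60, 2 ** repeats)  # Assumed schedule: 1, 2, 4, ... 60
    return max(retry_after, backoff)


# A budget that always sends retry-after: 1 still gets growing waits.
delays = [delay_for_429(1, n) for n in range(8)]  # [1, 2, 4, 8, 16, 32, 60, 60]
```

Taking the larger value means the client does not need to know which budget refused the request.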

If you poll the [Activity Feed](https://platform.claude.com/docs/en/manage-claude/compliance-activity-feed) on a schedule, budget your aggregate request rate (across all keys, linked organizations, and concurrent workers) below the shared limit. Watch `anthropic-ratelimit-requests-remaining` to slow down before you reach it. See [Design your compliance integration](https://platform.claude.com/docs/en/manage-claude/compliance-integration-patterns#choose-a-feed-consumption-pattern) for choosing between window-polling and cursor-driven ingestion.
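
One simple pacing rule spreads the remaining budget evenly over the time left in the window. This sketch is an illustration, not a prescribed algorithm: the function, `workers`, and `reserve` are hypothetical, and it assumes the headers describe the shared limit.

```python
from datetime import datetime


def pace_delay(headers: dict, now: datetime, workers: int = 1, reserve: int = 0) -> float:
    """Seconds each worker waits before its next request.

    Hypothetical parameters: workers share the budget evenly, and reserve
    requests are left for other keys. now must be timezone-aware.
    """
    remaining = int(headers["anthropic-ratelimit-requests-remaining"])
    reset = datetime.fromisoformat(
        headers["anthropic-ratelimit-requests-reset"].replace("Z", "+00:00")
    )
    seconds_left = max(0.0, (reset - now).total_seconds())
    usable = remaining - reserve
    if usable <= 0:
        return seconds_left  # Nothing to spend: wait for the reset.
    return seconds_left * workers / usable
```

For example, with 100 requests and 30 seconds left, four workers and a reserve of 20 give a delay of 1.5 seconds for each worker.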

### Server busy reading large transcripts

**Type:** `rate_limit_error`

**Error code:** `transcript_read_server_busy`, returned in `error.details.error_code`

```text wrap
Too many large session transcripts are being read at once. This is not a limit on your organization. Retry this request after the number of seconds in the retry-after header.
```

**Cause:** `GET /v1/compliance/apps/sessions/local/{session_id}/messages` might return this 429 for a page of a very large session. Only this endpoint returns this error, and it might occur with either `order` value. It is not a rate limit and not a limit on your organization: it does not mean you exceeded the shared limit or any other request budget. This error shares the 429 status code and the `rate_limit_error` type with the rate-limit responses, so identify it by its error code, not by the message text, which might be reworded.

**Fix:** Wait the number of seconds in the `retry-after` header, then send the same request again, unchanged: keep the same `page` value, or none if the request had none. If the retry returns this error again, wait and retry in the same way. If the `retry-after` header is absent, fall back to exponential backoff (start at 1 second, double up to 60 seconds). If this error keeps recurring across runs, contact your Anthropic representative and include the `request-id` response header.
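
A minimal sketch of this retry follows. `send` is a hypothetical callable that returns the status, headers with lowercase names, and the parsed body; the cap on attempts is an assumption.

```python
import time


def is_server_busy(status: int, body: dict) -> bool:
    """Match on the error code, not on the message text."""
    details = body.get("error", {}).get("details") or {}
    return status == 429 and details.get("error_code") == "transcript_read_server_busy"


def read_messages_page(send, path, params, sleep=time.sleep, max_attempts=5):
    """Resend the same request while the server is busy.

    send and max_attempts are hypothetical. Other responses go to the caller.
    """
    request_id = None
    for attempt in range(max_attempts):
        status, headers, body = send(path, params)  # params never change
        if not is_server_busy(status, body):
            return status, body
        request_id = headers.get("request-id")
        if attempt + 1 < max_attempts:
            retry_after = headers.get("retry-after")
            backoff = min(60, 2 ** attempt)
            sleep(float(retry_after) if retry_after is not None else backoff)
    raise RuntimeError(f"server still busy, request-id: {request_id}")
```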

## 500 Internal Server Error

A 500 from the Compliance API carries an `x-should-retry: false` response header when the failure is deterministic. The Anthropic SDK honors this header automatically. If you use a generic HTTP retry library that retries on every 5xx, suppress retries when `x-should-retry` is `false`; retrying this error fails identically on every attempt.

A 500 without the `x-should-retry: false` header is transient. Retry it with exponential backoff (start at 1 second, double up to 60 seconds). The same applies to 502, 503, 504, and 529 responses, except for these 503s:

* A small set of [local session 503s](https://platform.claude.com/docs/en/manage-claude/compliance-errors#local-sessions-temporarily-unavailable). They depend on an organization’s settings or encryption key rather than on load.
* A 503 whose `error.details.error_code` is `deletion_not_run` and that carries `x-should-retry: false`. See [Delete not run](https://platform.claude.com/docs/en/manage-claude/compliance-errors#delete-not-run).
* A 503 whose code is `organization_data_location_unknown`. See [Delete not run](https://platform.claude.com/docs/en/manage-claude/compliance-errors#delete-not-run).
* A Security posture 503, which can keep recurring for one organization. See [Security posture errors](https://platform.claude.com/docs/en/manage-claude/compliance-security-posture/results-reference#handle-errors).

On the project and file deletes for the new projects experience, a 503 with no error code means that the delete might have run in part or in full. Retry it as you would after a timeout. See [Delete a project or file in the new projects experience](https://platform.claude.com/docs/en/manage-claude/compliance-content-data#delete-a-project-or-file-in-the-new-projects-experience).

See [Claude API errors](https://platform.claude.com/docs/en/api/errors) for the platform-wide retry semantics.
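
If you use a generic HTTP client, the rules above can be sketched as a retry policy. The function name and labels are hypothetical, and header names are assumed to be lowercase.

```python
RETRYABLE_STATUSES = {500, 502, 503, 504, 529}


def server_error_policy(status: int, headers: dict, body: dict, path: str) -> str:
    """Hypothetical helper: decide how to handle a server error."""
    if status not in RETRYABLE_STATUSES:
        return "not_covered"
    # Honor the header on every status in the set. This covers
    # deterministic 500s and the deletion_not_run 503 that carries it.
    if headers.get("x-should-retry") == "false":
        return "do_not_retry"
    if status == 503:
        details = body.get("error", {}).get("details") or {}
        if details.get("error_code") == "organization_data_location_unknown":
            return "see_delete_not_run"
        if path.endswith("/security_posture"):
            return "see_security_posture_errors"
        if path.startswith("/v1/compliance/apps/sessions/local"):
            return "check_message"  # Some local session 503s persist.
    return "retry_with_backoff"
```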

### Local sessions temporarily unavailable

**Type:** `overloaded_error`

```text wrap
The local-sessions index is temporarily unavailable. Try again shortly.
```

```text wrap
Captured content is temporarily unavailable. Try again shortly.
```

```text wrap
The local-sessions index cannot currently evaluate retention overrides for this page. Try again later.
```

```text wrap
The tags of one or more sessions can't be read right now. Try again after the number of seconds in the `Retry-After` header.
```

**Cause:** The [local session endpoints](https://platform.claude.com/docs/en/manage-claude/compliance-sessions#retrieve-local-sessions) return 503 with one of these bodies. All four share the `overloaded_error` type, so this is one of the few errors on this page where you need the message text, not `error.type`, to tell the conditions apart:

* The `index is temporarily unavailable` body means session listings are briefly unavailable because of load or a backend condition. This is transient.
* The `Captured content` body means a session’s transcript content cannot be returned right now. This is usually transient too. In organizations that use [customer-managed encryption keys](https://platform.claude.com/docs/en/manage-claude/cmek), the messages endpoint also returns this body for every page that contains content your customer-managed key cannot decrypt, for example because you disabled, revoked, or destroyed the key, or because the key cannot be reached. In that case the error persists for as long as the key cannot be used. The message text is the same either way, so the only signal that the key is the cause is that the error keeps recurring for that organization. An unusable key is never reported as `not_captured`.
* The `retention overrides` body means a retention or data-handling setting that applies to one or more sessions in the requested range could not be evaluated yet. On the retrieve and messages endpoints it reads `for this session` instead of `for this page`. It depends on the data and settings of the organization that ran the session rather than on load, and it can persist for an extended period.
* The `tags of one or more sessions` body means the API cannot read a [session’s tags](https://platform.claude.com/docs/en/manage-claude/compliance-sessions#tags-on-a-local-session).
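
One way to tell the four bodies apart is to match a short fragment of each message, as in this minimal sketch. The fragments come from the bodies above; the function name and the condition labels are hypothetical.

```python
from typing import Optional

# (message fragment from this page, hypothetical label for the condition)
LOCAL_SESSION_503_MARKERS = (
    ("index is temporarily unavailable", "index_unavailable"),
    ("Captured content", "content_unavailable"),
    # Matches both the `for this page` and `for this session` wordings.
    ("retention overrides", "retention_pending"),
    ("tags of one or more sessions", "tags_unreadable"),
)


def classify_local_session_503(message: str) -> Optional[str]:
    """Hypothetical helper: return the matching label, or None if none match."""
    for fragment, label in LOCAL_SESSION_503_MARKERS:
        if fragment in message:
            return label
    return None
```

Because messages might be reworded over time, the sketch returns `None` for an unrecognized message rather than guessing, so your code can log it and fall back to generic 503 handling.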

**Fix:** Handle each body as follows:

* For the two `Try again shortly.` bodies, retry with exponential backoff and do not advance your `page` cursor, because the failed request returned no data.
* If the `Captured content` body keeps recurring on the messages endpoint for an organization that uses a customer-managed key, treat it as persistent: stop walking that organization’s transcripts and check the key’s status in your key management service. Transcripts in other linked organizations are unaffected, and so is session metadata in every organization. If you retry on a later run, restart each session’s walk without `page`, because messages page cursors expire 24 hours after the walk’s first page.
* For the `Try again later.` body, do not hold a walk open waiting for it to clear:
  * On the list endpoint, either retry later by restarting without the `page` parameter, or narrow the `created_at` window until the request succeeds and export the skipped range separately on a later run. A list page token older than 24 hours is still accepted but is re-evaluated against the current retention boundary, so a parked walk can skip sessions.
  * On the retrieve and messages endpoints, skip that session ID, continue with the rest of your export, and retry the session on a later run. Messages page cursors expire 24 hours after the walk’s first page, so restart that session’s walk without `page` when you return to it.
* For the `tags of one or more sessions` body, retry with exponential backoff, waiting at least the number of seconds in the `retry-after` header. Do not advance your `page` cursor.
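
The retry rules above can be sketched as a wrapper around a single page request. The `fetch` callable (assumed to return the status code, the response headers, and the parsed JSON body), the `Deferred` exception, and the attempt and delay values are all hypothetical.

```python
import time


class Deferred(Exception):
    """Hypothetical: restart this walk without `page` on a later run."""


def fetch_page(fetch, page, max_attempts=5, base_delay=1.0, sleep=time.sleep):
    """Request one page, retrying 503s with the same `page` cursor."""
    for attempt in range(max_attempts):
        # Assumption: fetch(page) returns (status, headers, parsed JSON body).
        status, headers, body = fetch(page)
        if status != 503:
            return status, body

        # HTTP header names are case-insensitive.
        headers = {name.lower(): value for name, value in headers.items()}
        message = body["error"]["message"]

        # Defer at once on the `Try again later.` body, or when attempts run out.
        if "retention overrides" in message or attempt == max_attempts - 1:
            raise Deferred(f"{message} (request-id: {headers.get('request-id')})")

        # Exponential backoff, but never shorter than retry-after (in seconds).
        delay = base_delay * 2 ** attempt
        if "retry-after" in headers:
            delay = max(delay, float(headers["retry-after"]))
        sleep(delay)
```

The wrapper never changes `page`, so the caller advances the cursor only after a successful response. The attempt limit keeps a persistent `Captured content` error from stalling the export.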

If any of the four conditions recurs across runs, contact your Anthropic representative and include the `request-id` response header. For the customer-managed key case, do this only if the error continues while that key is usable.

For service-wide incidents, check [status.anthropic.com](https://status.anthropic.com).
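
When the list endpoint returns the `Try again later.` body, one possible way to narrow the `created_at` window is bisection: split a failing window in half and set aside the smallest pieces that still fail. Bisection is this sketch's choice, not a requirement of the API. The `export_window` callable, the `RetentionPending` exception, the one-hour minimum width, and the half-open windows are assumptions.

```python
from datetime import timedelta


class RetentionPending(Exception):
    """Hypothetical: raised when a window returns the `retention overrides` 503."""


def export_by_bisection(export_window, start, end, min_width=timedelta(hours=1)):
    """Export [start, end) and return the windows to retry on a later run."""
    skipped = []
    pending = [(start, end)]
    while pending:
        lo, hi = pending.pop()
        try:
            # Assumption: export_window walks every page of [lo, hi),
            # starting without a `page` parameter.
            export_window(lo, hi)
        except RetentionPending:
            if hi - lo <= min_width:
                skipped.append((lo, hi))
            else:
                mid = lo + (hi - lo) / 2
                # Push the later half first so the earlier half runs next.
                pending.append((mid, hi))
                pending.append((lo, mid))
    return skipped
```

A window can fail after some of its pages were exported, so the narrower windows can return the same sessions again; deduplicate by session ID. A larger `min_width` makes fewer requests but sets aside more sessions.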

### Delete not run

**Type:** `overloaded_error`

**Error code:** `deletion_not_run`, returned in `error.details.error_code`

```text wrap
The delete was not run, and nothing was deleted.
```

**Cause:** One of these deletes could not run:

* `DELETE /v1/compliance/apps/projects/{project_id}` on a project in the [new projects experience](https://platform.claude.com/docs/en/manage-claude/compliance-content-data#the-new-projects-experience)
* `DELETE /v1/compliance/apps/chats/files/{claude_file_id}` on a file in such a project

This request deleted nothing, but an earlier request for the same project might have deleted some of its sessions.

These endpoints can also return a 503 with the error code `organization_data_location_unknown` and this body:

```text wrap
Anthropic cannot establish where an organization's data is stored, so nothing was deleted.
```

**Fix:** Check the `x-should-retry` response header:

* If it is `true`, retry with exponential backoff. The condition might not clear quickly.
* If it is `false`, do not retry, because a retry returns the same response. The header is always `false` for `organization_data_location_unknown`.
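
The header check above can be sketched as a small retry loop. The `send_delete` callable (assumed to return the status code and the response headers) and the attempt and delay values are hypothetical, and the sketch assumes that a 503 without the header is retryable.

```python
import time


def delete_with_retry(send_delete, max_attempts=5, base_delay=1.0, sleep=time.sleep):
    """Hypothetical helper: return the final status and its request-id."""
    for attempt in range(max_attempts):
        # Assumption: send_delete() returns (status, headers).
        status, headers = send_delete()
        # HTTP header names are case-insensitive.
        headers = {name.lower(): value for name, value in headers.items()}

        # Assumption: a 503 with no x-should-retry header is retryable.
        retryable = status == 503 and headers.get("x-should-retry") != "false"
        if not retryable or attempt == max_attempts - 1:
            return status, headers.get("request-id")

        # Exponential backoff before the next attempt.
        sleep(base_delay * 2 ** attempt)
```

Returning the `request-id` of the last attempt keeps it available if you need to escalate.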

An earlier call might already have deleted the project. To check, see [Delete a project or file in the new projects experience](https://platform.claude.com/docs/en/manage-claude/compliance-content-data#delete-a-project-or-file-in-the-new-projects-experience). If you still need the content deleted, contact your Anthropic representative and include the `request-id` response header.

## Next steps

<CardGroup cols={2}>
  <Card title="Compliance API FAQ" href="https://platform.claude.com/docs/en/manage-claude/compliance-faq">
    Common questions about access, scopes, retention, and integration.
  </Card>

  <Card title="Claude API errors" href="https://platform.claude.com/docs/en/api/errors">
    The platform-wide error catalog and retry semantics.
  </Card>
</CardGroup>
