---
title: Compliance API FAQ
url: https://platform.claude.com/docs/en/manage-claude/compliance-faq
description: Answers to common questions about Compliance API access, scopes, retention, and integration.
---

<Note>
  To enable the Compliance API, see [Set up the Compliance API](https://platform.claude.com/docs/en/manage-claude/compliance-api-access).
</Note>

## Access and scopes

<AccordionGroup>
  <Accordion title="Who can enable the Compliance API?">
    For Claude Enterprise, the primary owner enables it for every linked organization at once. Under [Centralized Management](https://support.claude.com/en/articles/18232924-get-started-with-centralized-management), a parent organization owner enables it. For an eligible standalone Claude Console organization, an organization admin enables it. For other organizations, including those with Enterprise Frontier Safeguards, see [Set up the Compliance API](https://platform.claude.com/docs/en/manage-claude/compliance-api-access#set-up-the-compliance-api).
  </Accordion>

  <Accordion title="Can I turn the Compliance API off after enabling it in Claude Console?">
    Yes, in a standalone Claude Console organization without [Enterprise Frontier Safeguards](https://platform.claude.com/docs/en/manage-claude/enterprise-frontier-safeguards/overview): an organization admin can turn off the **Compliance API** toggle. Activity that isn’t recorded while the Compliance API is off can’t be recovered later. See [Turn off the Compliance API](https://platform.claude.com/docs/en/manage-claude/compliance-api-access#turn-off-the-compliance-api).
  </Accordion>

  <Accordion title="Does turning the Compliance API off delete events that were already captured?">
    No. Events that were already recorded aren’t deleted, and recording resumes when the Compliance API is turned back on. See [Turn off the Compliance API](https://platform.claude.com/docs/en/manage-claude/compliance-api-access#turn-off-the-compliance-api).
  </Accordion>

  <Accordion title="Is turning the Compliance API off in Claude Console recorded anywhere?">
    Yes. When the Compliance API is turned off (or back on) in Claude Console, the change is recorded as an `org_compliance_api_settings_updated` activity in the [Activity Feed](https://platform.claude.com/docs/en/manage-claude/compliance-activity-feed), so your audit trail shows who changed the setting and when. This activity is an exception to the rule that activity is not recorded while the Compliance API is off. Access Transparency events are also an exception.
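
    As a minimal sketch, you can pull these changes out of activities you have already fetched to build a who-and-when log. The `settingChangeLog` helper is hypothetical; check the Activity Feed reference for the full record shape.

    ```typescript
    // Partial record shape: see the reference for the remaining fields.
    interface ComplianceActivity {
      id: string;
      type: string;
      created_at: string; // date-time string
      actor: { user_id?: string; email_address?: string };
    }

    const SETTINGS_UPDATED = "org_compliance_api_settings_updated";

    // Hypothetical helper: one "<timestamp> <actor>" line per change, oldest first.
    function settingChangeLog(activities: ComplianceActivity[]): string[] {
      return activities
        .filter((a) => a.type === SETTINGS_UPDATED)
        .sort((a, b) => Date.parse(a.created_at) - Date.parse(b.created_at))
        .map((a) => {
          // Prefer the email address, then fall back to the user ID.
          const who = a.actor.email_address ?? a.actor.user_id ?? "unknown actor";
          return `${a.created_at} ${who}`;
        });
    }
    ```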
  </Accordion>

  <Accordion title="Why doesn’t my parent organization appear in Claude Console when creating an Admin API key?">
    This is expected. A Claude Enterprise parent organization centralizes identity across all linked organizations; it does not carry workloads, and it does not appear in Claude Console at all. Claude Console only ever shows the Claude Console organizations linked beneath the parent.

    To call the Compliance API, you create one of two key types instead:

    * **For full Compliance API access ([Activity Feed](https://platform.claude.com/docs/en/manage-claude/compliance-activity-feed) plus chats, files, projects, sessions, users, organization metadata, and organization settings),** the primary owner or an organization owner creates a [Compliance Access Key](https://platform.claude.com/docs/en/manage-claude/compliance-api-access#set-up-the-compliance-api) in claude.ai.
    * **For Activity Feed access,** an organization admin creates a [Console Admin API key](https://platform.claude.com/docs/en/manage-claude/compliance-api-access#create-an-admin-api-key) in Claude Console. The key carries the `read:compliance_activities` scope only if the admin creates it while the Compliance API is enabled for the organization. For what else the key reaches, see [Which key do you need?](https://platform.claude.com/docs/en/manage-claude/compliance-api-access#which-key-do-you-need) on the Compliance API setup page.
  </Accordion>

  <Accordion title="Can I use my regular Claude API key with the Compliance API?">
    No. A Claude API key (`sk-ant-api03-...`) authenticates calls to Claude models on the Claude API, not calls to `/v1/compliance/*`. Instead, use a Compliance Access Key (`sk-ant-api01-...`) or an Admin API key (`sk-ant-admin01-...`). See [Which key do you need?](https://platform.claude.com/docs/en/manage-claude/compliance-api-access#which-key-do-you-need) for the full mapping.

    On [Claude Models on Google Cloud (Anthropic managed)](https://platform.claude.com/docs/en/build-with-claude/claude-models-on-google-cloud/anthropic-managed) and [Claude Platform on AWS](https://platform.claude.com/docs/en/build-with-claude/claude-platform-on-aws), use the platform’s credentials instead of a key. See [How the Compliance API works](https://platform.claude.com/docs/en/manage-claude/compliance-api#how-the-compliance-api-works).
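
    Because each key type has a distinct prefix, an integration can catch the wrong key at startup instead of on its first request. This is a minimal sketch using the prefixes listed in this answer; the helper names are hypothetical, and it assumes the prefixes stay as shown. It does not apply to platforms that use their own credentials.

    ```typescript
    type KeyKind = "claude_api" | "compliance_access" | "admin" | "unknown";

    // Hypothetical helper: identifies the key type from its prefix only.
    function classifyKey(key: string): KeyKind {
      if (key.startsWith("sk-ant-api03-")) return "claude_api";
      if (key.startsWith("sk-ant-api01-")) return "compliance_access";
      if (key.startsWith("sk-ant-admin01-")) return "admin";
      return "unknown";
    }

    // Hypothetical helper: throws unless the key type can call /v1/compliance/*.
    function assertComplianceKey(key: string): void {
      const kind = classifyKey(key);
      if (kind !== "compliance_access" && kind !== "admin") {
        // Report the kind, never the secret itself.
        throw new Error(`Key type "${kind}" cannot call the Compliance API`);
      }
    }
    ```

    A matching prefix tells you only the key type. It doesn’t tell you whether the key is valid or which scopes it carries.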
  </Accordion>

  <Accordion title="Why does my Admin API key return 403 on chat or file endpoints?">
    These endpoints require a scope that only a Compliance Access Key created in claude.ai can carry. Calling a content or directory endpoint with a Console Admin API key returns a 403 naming the scope that endpoint family requires:

    | Scope | Endpoint families |
    | ----- | ----- |
    | `read:compliance_user_data` | Chats, files, projects, project attachments, sessions, users, and group members |
    | `read:compliance_org_data` | Organizations, roles, groups, and effective organization settings |

    For example, listing chats with a Console Admin API key returns the following response:

    ```json Response
    {
      "error": {
        "type": "permission_error",
        "message": "Missing required scopes. Got: ['api:admin', 'read:compliance_activities'] Needed one of: ['read:compliance_user_data', 'read:org_audit']"
      }
    }
    ```

    To access content endpoints, [create a Compliance Access Key](https://platform.claude.com/docs/en/manage-claude/compliance-api-access#set-up-the-compliance-api) with `read:compliance_user_data` (and `delete:compliance_user_data` for deletes), or `read:compliance_org_data` for organization, role, group, and effective-settings endpoints. A standalone Claude Console organization (one with no parent organization) cannot create a Compliance Access Key, so the content endpoints are not available to it. See [Handle Compliance API errors](https://platform.claude.com/docs/en/manage-claude/compliance-errors#403-forbidden) for the full per-endpoint catalog.
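
    To surface a clearer error in your own logs, you can extract the granted and required scopes from the 403 body. This is a minimal sketch that assumes the message keeps the wording of the example response; the `parseMissingScopes` helper is hypothetical.

    ```typescript
    interface ApiErrorBody {
      error: { type: string; message: string };
    }

    // Turns "'a', 'b'" into ["a", "b"].
    function splitScopes(list: string): string[] {
      return list
        .split(",")
        .map((s) => s.trim().replace(/^'|'$/g, ""))
        .filter((s) => s.length > 0);
    }

    // Hypothetical helper. Assumption: the message wording matches the example.
    // Returns null for other error types or if the wording differs.
    function parseMissingScopes(
      body: ApiErrorBody,
    ): { got: string[]; neededOneOf: string[] } | null {
      if (body.error.type !== "permission_error") return null;
      const match = /Got: \[(.*?)\] Needed one of: \[(.*?)\]/.exec(body.error.message);
      if (match === null) return null;
      return { got: splitScopes(match[1]), neededOneOf: splitScopes(match[2]) };
    }
    ```

    Use the parsed scopes for diagnostics only, and branch on the status code and `error.type`, because message text can change.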
  </Accordion>
</AccordionGroup>

## Data coverage and retention

<AccordionGroup>
  <Accordion title="How far back does the Activity Feed go?">
    The Activity Feed retains 6 years of organization activity, and new events are queryable within 1 minute of occurring. The feed reaches back no further than the point when the Compliance API was first enabled for your organization: recording is not retroactive, and activity from before enablement is not backfilled.

    Access Transparency events are an exception. If your organization is enrolled in [Access Transparency](https://platform.claude.com/docs/en/manage-claude/access-transparency), these events are recorded even while the Compliance API is off, so the feed can include Access Transparency events from before the Compliance API was first enabled.

    Activity Feed retention is independent of your organization’s content retention policy: chat, file, and project content follows the retention rules configured for your organization (indefinite by default), unless a user deletes it sooner.
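
    Putting the feed limits together, the range you can expect to query starts at the later of “6 years ago” and first enablement, and ends about 1 minute before now. The following sketch uses calendar-year arithmetic in UTC; the `expectedFeedWindow` helper and the sample dates are hypothetical.

    ```typescript
    const RETENTION_YEARS = 6;
    const QUERYABLE_DELAY_MS = 60 * 1000;

    // Hypothetical helper. Ignores Access Transparency events (which can be
    // older) and any gaps from periods when the Compliance API was off.
    function expectedFeedWindow(
      now: Date,
      firstEnabledAt: Date,
    ): { start: Date; end: Date } {
      // This helper subtracts calendar years, in UTC.
      const retentionStart = new Date(now.getTime());
      retentionStart.setUTCFullYear(now.getUTCFullYear() - RETENTION_YEARS);

      // Recording is not retroactive, so the later bound wins.
      const startMs = Math.max(retentionStart.getTime(), firstEnabledAt.getTime());
      return {
        start: new Date(startMs),
        end: new Date(now.getTime() - QUERYABLE_DELAY_MS),
      };
    }

    const feedWindow = expectedFeedWindow(
      new Date("2026-06-01T12:00:00Z"),
      new Date("2024-03-15T00:00:00Z"),
    );
    console.log(feedWindow.start.toISOString()); // 2024-03-15T00:00:00.000Z
    console.log(feedWindow.end.toISOString()); // 2026-06-01T11:59:00.000Z
    ```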
  </Accordion>

  <Accordion title="Does the Activity Feed include prompt or message content?">
    No. The Activity Feed records who did what and when (authentication, chat creation, file uploads, project changes, administrative actions, and similar resource events), but it does not capture the prompt text or model responses inside chats or messages.

    To retrieve content, use a Compliance Access Key carrying `read:compliance_user_data` with the following endpoints:

    * **Message bodies and file contents:** The chat, message, and file endpoints.
    * **Transcripts of sessions on users’ machines (such as Cowork and Claude Code sessions):** The [local session endpoints](https://platform.claude.com/docs/en/manage-claude/compliance-sessions#retrieve-local-sessions).
    * **Transcripts of Cowork and Claude Tag sessions in the cloud, and of sessions in the new projects experience:** The [remote session endpoints](https://platform.claude.com/docs/en/manage-claude/compliance-sessions#retrieve-remote-sessions).

    These endpoints serve Claude Enterprise content only. Claude Console workloads, and Claude API workloads authenticated with an API key, expose administrative and resource events through the Activity Feed but do not expose prompt text or model responses through the Compliance API. The exception is a [flagged message](https://platform.claude.com/docs/en/manage-claude/enterprise-frontier-safeguards/safety-cases-api#read-a-message) that the Safety Cases API returns.
  </Accordion>

  <Accordion title="Do sessions in Cowork, Claude Code, and other Claude apps and add-ins appear in the Compliance API?">
    Yes, with some exceptions. Two endpoint families return them:

    * **Local sessions:** The [local session endpoints](https://platform.claude.com/docs/en/manage-claude/compliance-sessions#retrieve-local-sessions) return Cowork, Claude Code, and other sessions that users run on their machines or in Claude add-ins while signed in with their Claude Enterprise account.
    * **Remote sessions:** The [remote session endpoints](https://platform.claude.com/docs/en/manage-claude/compliance-sessions#retrieve-remote-sessions) return Cowork sessions that run in the cloud and Claude Tag sessions started in Slack. They also return sessions in the [new projects experience](https://platform.claude.com/docs/en/manage-claude/compliance-content-data#the-new-projects-experience).

    Both families use your existing Compliance Access Key with `read:compliance_user_data`.

    Neither family returns [Claude Code cloud sessions](https://code.claude.com/docs/en/claude-code-on-the-web), unless they belong to a project in the new projects experience. For the products that each family covers and the other sessions that neither returns, see [Endpoint families and coverage](https://platform.claude.com/docs/en/manage-claude/compliance-sessions#endpoint-families-and-coverage).

    The local and remote session endpoints are stable for Cowork, Claude Code, and Claude for Microsoft 365 sessions. Coverage of sessions in Claude Science, the Claude add-ins for Google Docs, Google Sheets, and Google Slides, Claude in Chrome, Claude Tag, and the new projects experience is in beta.
  </Accordion>

  <Accordion title="Do scheduled tasks that run in the cloud appear in the Compliance API?">
    It depends on the product:

    * **Cowork:** Runs appear as [remote sessions](https://platform.claude.com/docs/en/manage-claude/compliance-sessions#retrieve-remote-sessions) with the same owner as the task. A session’s `scheduled_task_id` field identifies the task whose run started the session.
    * **Claude Code:** Each run of a [cloud scheduled task](https://code.claude.com/docs/en/routines) is a Claude Code cloud session, so the session endpoints usually don’t return it. They can return a run that belongs to a project in the [new projects experience](https://platform.claude.com/docs/en/manage-claude/compliance-content-data#the-new-projects-experience) (see the [`project_ids[]` filter](https://platform.claude.com/docs/en/manage-claude/compliance-sessions#list-a-projects-sessions)).

    See [Limits for scheduled tasks](https://platform.claude.com/docs/en/manage-claude/compliance-sessions#limits-for-scheduled-tasks).
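
    For Cowork, grouping remote sessions by `scheduled_task_id` gives you the sessions that each task’s runs started. The field is `null` when no task is recorded, even if a task started or ran in the session; the `groupRunsByTask` helper is hypothetical.

    ```typescript
    // Partial shape: only the fields this sketch reads.
    interface RemoteSession {
      id: string;
      scheduled_task_id: string | null;
    }

    // Hypothetical helper: maps each task ID to the IDs of the sessions it started.
    function groupRunsByTask(sessions: RemoteSession[]): Map<string, string[]> {
      const runs = new Map<string, string[]>();
      for (const session of sessions) {
        const taskId = session.scheduled_task_id;
        // null means no task is recorded for the session.
        if (taskId === null) continue;
        const ids = runs.get(taskId) ?? [];
        ids.push(session.id);
        runs.set(taskId, ids);
      }
      return runs;
    }
    ```

    The result covers only tasks recorded on at least one retrievable session, and a run that continues an existing session does not change that session’s `scheduled_task_id`, so it is not a full inventory of scheduled tasks or their runs.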
  </Accordion>

  <Accordion title="What do session transcripts include?">
    Local and remote session transcripts both carry user prompts, assistant responses, and tool calls and results. For local sessions (on users’ machines), the transcript records what Claude was asked to do and what it returned, not what occurred on the device.

    | Data | Local sessions (on users’ machines) | Remote sessions (in the cloud) |
    | ----- | ----- | ----- |
    | User prompts | Yes; returned as `text` blocks. | Yes; returned as `text` blocks. |
    | Assistant responses | Yes; text output only. | Yes; text output only. |
    | Tool calls and results | Yes; each `tool_use` input and each `text` entry in a `tool_result` is truncated to 10,000 bytes by default (up to about 1 MiB each on request). | Yes; each `tool_use` input and each `text` entry in a `tool_result` is truncated to 10,000 bytes by default (up to about 1 MiB each on request). |
    | File contents and file names | Yes; text that Claude reads through tools appears in the transcript, subject to the same truncation. Images, PDFs, and other binary or structured content appear only as placeholder `text` blocks. File names appear in tool-call inputs and outputs. | Yes; file contents and file names appear in the transcript through tool-call inputs and outputs (text only; other content is omitted). |
    | Artifacts | Yes; generated content appears inside tool-call inputs in the transcript. | Yes; generated content appears inside tool-call inputs in the transcript. |
    | Skills | Yes; skill content appears when the client sends it as message content, and it is not distinguished from other user text. | Yes; skill content appears in the transcript. |
    | Session metadata | Yes; owner (`user.id` and email address), organization, workspace, `product_surface`, `created_at`, and `updated_at`, from the list and retrieve endpoints. Local sessions carry no `status`. | Yes; owner, organization, status, timestamps, `product_surface`, and `scheduled_task_id`, from the list endpoint. |
    | Thinking blocks | No. | No. |
    | Images and other non-text content | No; each image, PDF, or other binary or structured block appears as a placeholder `text` block (for example, `[image content not shown]`) with `truncated` set to `true`. Raw file bytes are never returned. | No; non-text blocks are omitted, and raw file bytes are never returned. |
    | Token usage, cost, and latency | No; token usage and cost are available through the [Claude Enterprise Analytics API](https://platform.claude.com/docs/en/manage-claude/analytics-api#get-access-to-the-claude-enterprise-analytics-api). | No; token usage and cost are available through the [Claude Enterprise Analytics API](https://platform.claude.com/docs/en/manage-claude/analytics-api#get-access-to-the-claude-enterprise-analytics-api). |

    Remote session transcripts do not include every message that Claude received, and not every `user` message is from a person. See [What remote session transcripts leave out](https://platform.claude.com/docs/en/manage-claude/compliance-sessions#remote-transcript-gaps).
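
    When you export a local transcript, the `truncated` flag lets you keep placeholder blocks from being read as real text. This is a minimal sketch; the simplified block shape and the `reviewBlocks` helper are assumptions for illustration.

    ```typescript
    // Assumed, simplified shape of one content block in a transcript message.
    interface TranscriptBlock {
      type: string;
      text?: string;
      truncated?: boolean;
    }

    // Hypothetical helper: collects unflagged text and the positions of
    // blocks marked as truncated.
    function reviewBlocks(blocks: TranscriptBlock[]): {
      text: string[];
      truncatedIndexes: number[];
    } {
      const text: string[] = [];
      const truncatedIndexes: number[] = [];
      blocks.forEach((block, index) => {
        if (block.truncated === true) {
          // For example, the "[image content not shown]" placeholder.
          truncatedIndexes.push(index);
        } else if (block.type === "text" && block.text !== undefined) {
          text.push(block.text);
        }
      });
      return { text, truncatedIndexes };
    }
    ```

    Remote transcripts omit non-text blocks rather than replacing them with placeholders, so an empty `truncatedIndexes` list doesn’t prove that a remote transcript is complete.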

    See [Sessions on users’ machines](https://platform.claude.com/docs/en/manage-claude/compliance-sessions#retrieve-local-sessions) and [Sessions in the cloud](https://platform.claude.com/docs/en/manage-claude/compliance-sessions#retrieve-remote-sessions) for the endpoints and parameters.
  </Accordion>

  <Accordion title="How does session coverage compare with OpenTelemetry logging (OTEL) for Cowork and Claude Code?">
    [Cowork’s OpenTelemetry logging](https://support.claude.com/en/articles/14477985-monitor-claude-cowork-activity-with-opentelemetry) and [Claude Code monitoring](https://code.claude.com/docs/en/monitoring-usage) overlap with the session endpoints but answer different needs: OTEL streams per-event telemetry to infrastructure you run as activity occurs, whereas the Compliance API lets you retrieve retained per-session transcripts from Anthropic after the fact. OTEL can also capture prompts and responses, but Anthropic recommends the Compliance API for retrieving the content of Cowork and Claude Code sessions. For a table comparing local sessions, remote sessions, and OTEL, see the introduction to [Retrieve session transcripts](https://platform.claude.com/docs/en/manage-claude/compliance-sessions).

    OTEL events and Compliance API records share organization and user identifiers, so you can join them.
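
    One way to do that is a hash join on the organization and user pair. This sketch assumes you have already normalized both sources to common `orgId` and `userId` fields; those names, the record shapes, and the `joinByOrgAndUser` helper are hypothetical, not the actual OTEL attribute or API field names.

    ```typescript
    // Hypothetical normalized shapes; map the real fields onto these first.
    interface Identified {
      orgId: string;
      userId: string;
    }
    interface TelemetryRecord extends Identified {
      eventName: string;
    }
    interface SessionRecord extends Identified {
      sessionId: string;
    }

    // JSON encoding keeps ("a", "bc") and ("ab", "c") from colliding.
    const joinKey = (r: Identified): string => JSON.stringify([r.orgId, r.userId]);

    // Hypothetical helper: pairs each session with that user's telemetry.
    function joinByOrgAndUser(
      sessions: SessionRecord[],
      telemetry: TelemetryRecord[],
    ): Array<{ session: SessionRecord; events: TelemetryRecord[] }> {
      const byKey = new Map<string, TelemetryRecord[]>();
      for (const record of telemetry) {
        const bucket = byKey.get(joinKey(record)) ?? [];
        bucket.push(record);
        byKey.set(joinKey(record), bucket);
      }
      return sessions.map((session) => ({
        session,
        events: byKey.get(joinKey(session)) ?? [],
      }));
    }
    ```

    This join works at the user level. To narrow the events to a single session, also filter by the session’s timestamps.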
  </Accordion>

  <Accordion title="Is deleted content recoverable through the Compliance API?">
    No. You cannot recover content deleted through the Compliance API, chat content deleted by users in claude.ai, or deleted remote sessions. Export anything you need to retain before it’s deleted. See [Plan content retention](https://platform.claude.com/docs/en/manage-claude/compliance-integration-patterns#plan-content-retention).
  </Accordion>

  <Accordion title="What does the Compliance API not capture?">
    The Compliance API has known coverage boundaries:

    * The Activity Feed records resource events but not prompt or response text.
    * Claude Console and Claude API workloads authenticated with an API key expose no message content apart from [flagged messages](https://platform.claude.com/docs/en/manage-claude/enterprise-frontier-safeguards/safety-cases-api#read-a-message) that the Safety Cases API returns.
    * Content removed by your retention policy, deleted by a user in claude.ai, or hard-deleted through the Compliance API is not recoverable.

    For the full coverage boundaries and delivery contract, see [Delivery guarantees and completeness](https://platform.claude.com/docs/en/manage-claude/compliance-integration-patterns#delivery-guarantees-and-completeness).

    Session transcripts have boundaries of their own:

    * Local sessions are captured only as their requests reach the Claude API, so on-device activity that never reaches the API is not captured.
    * Claude Code sessions authenticated with a Claude Console Developer API key are not captured.
    * Claude Code sessions run through a third-party cloud platform (Amazon Bedrock, Google Cloud, or Microsoft Foundry) are not captured.
    * [Claude Code cloud sessions](https://code.claude.com/docs/en/claude-code-on-the-web) (including Claude Code cloud scheduled tasks, formerly routines), which run on cloud infrastructure instead of the user’s machine, are not captured unless the session belongs to a project in the [new projects experience](https://platform.claude.com/docs/en/manage-claude/compliance-content-data#the-new-projects-experience).
    * Organizations with HIPAA readiness enabled get local session data for Cowork and Claude Code only, stored for 30 days.
    * Sessions for which zero data retention is in effect are excluded.
    * No session transcript, local or remote, includes thinking blocks or tool definitions.

    Organizations that use [customer-managed encryption keys](https://platform.claude.com/docs/en/manage-claude/cmek) receive local session transcripts as usual. While the key cannot be used, the messages endpoint returns [503 Service Unavailable](https://platform.claude.com/docs/en/manage-claude/compliance-errors#local-sessions-temporarily-unavailable) instead of transcript content, but session metadata is still listed.

    No Compliance API endpoint lists an organization’s Cowork scheduled tasks or Claude Code cloud scheduled tasks. The Activity Feed does not record when a user creates, edits, or deletes one. Deleting a task also deletes the sessions that its runs started. See [Limits for scheduled tasks](https://platform.claude.com/docs/en/manage-claude/compliance-sessions#limits-for-scheduled-tasks).
  </Accordion>
</AccordionGroup>

## Integration and pagination

<AccordionGroup>
  <Accordion title="How do I correlate Compliance API records with my SIEM?">
    Join `Activity` records to your SIEM on `actor.user_id`, `actor.email_address`, `actor.ip_address`, `actor.user_agent`, and `created_at`. See [Design your compliance integration](https://platform.claude.com/docs/en/manage-claude/compliance-integration-patterns#correlate-with-your-siem) for the join-key table and consumption patterns.
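
    Timestamps from two systems rarely match exactly, so a correlation usually combines identity keys with a time tolerance. This minimal sketch uses three of the join keys; the `SiemEvent` shape, the `correlate` helper, and the 5-minute default are assumptions to adapt to your SIEM.

    ```typescript
    interface ActivityRecord {
      created_at: string; // date-time string
      actor: { user_id?: string; ip_address?: string };
    }

    // Hypothetical shape; substitute your SIEM's field names.
    interface SiemEvent {
      userId: string;
      ip: string;
      timestamp: string;
    }

    // Hypothetical helper: returns SIEM events from the same user, from the same
    // IP address when the activity has one, within the time tolerance.
    function correlate(
      activity: ActivityRecord,
      events: SiemEvent[],
      toleranceMs: number = 5 * 60 * 1000, // assumed default
    ): SiemEvent[] {
      const userId = activity.actor.user_id;
      if (userId === undefined) return [];
      const ip = activity.actor.ip_address;
      const at = Date.parse(activity.created_at);
      return events.filter(
        (e) =>
          e.userId === userId &&
          (ip === undefined || e.ip === ip) &&
          Math.abs(Date.parse(e.timestamp) - at) <= toleranceMs,
      );
    }
    ```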
  </Accordion>

  <Accordion title="Can one customer have multiple organizations under one parent?">
    Yes. A Claude Enterprise parent organization can have many linked claude.ai and Claude Console organizations, such as separate ones for production and staging. They share identity, SSO, and SCIM, and each one keeps its own billing, members, projects, and API keys. To list them with one key, see [List organizations](https://platform.claude.com/docs/en/manage-claude/compliance-org-data#list-organizations).
  </Accordion>

  <Accordion title="Are activities returned in order, and how do I detect when I have caught up to real time?">
    Activities are returned newest first, with ties in `created_at` broken by activity ID. To catch up, page toward newer activity with `before_id` until `has_more` is `false`. At that point you have reached the present, and the final response’s `first_id` is your new cursor. The full loop, including initial backfill and the safety conditions on cursor persistence, is in [Cursor-driven incremental reads](https://platform.claude.com/docs/en/manage-claude/compliance-integration-patterns#cursor-driven-incremental-reads).
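
    The catch-up portion can be sketched as follows. Each page holds its records in a `data` array, and passing a page’s `first_id` as the next `before_id` returns the next newer page. The `catchUp`, `fetchPage`, and `handle` names are hypothetical.

    ```typescript
    // Partial page shape: only the fields this sketch reads.
    interface ActivityPage<T> {
      data: T[]; // newest first
      has_more: boolean;
      first_id: string | null;
    }

    // Hypothetical helper: processes everything newer than `cursor` and
    // returns the cursor to use for the next poll.
    async function catchUp<T>(
      cursor: string,
      fetchPage: (beforeId: string) => Promise<ActivityPage<T>>,
      handle: (activity: T) => Promise<void>,
    ): Promise<string> {
      let current = cursor;
      while (true) {
        const page = await fetchPage(current);
        // Reverse a copy so activities are handled oldest first.
        for (const activity of page.data.slice().reverse()) {
          await handle(activity);
        }
        // When `first_id` is null, keep the previous cursor.
        if (page.first_id !== null) current = page.first_id;
        if (!page.has_more) return current;
      }
    }
    ```

    The cursor advances only after every activity on a page is handled. If you persist the returned cursor, a failed run replays activities rather than skipping them, so make `handle` idempotent.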
  </Accordion>

  <Accordion title="How do I get a sandbox to test the Compliance API?">
    To test only the [Activity Feed](https://platform.claude.com/docs/en/manage-claude/compliance-activity-feed), you do not need a Claude Enterprise organization: an organization admin can [enable the Compliance API](https://platform.claude.com/docs/en/manage-claude/compliance-api-access#set-up-the-compliance-api) on an eligible standalone Claude Console test organization and query the feed with an Admin API key created after enablement. If that organization’s [Compliance](https://platform.claude.com/data-controls/compliance) page (`platform.claude.com/data-controls/compliance`) in Claude Console shows a page-not-found error or doesn’t show the **Compliance API** section, the organization is not eligible for self-service enablement.
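
    A single request is enough to check that the key reaches the feed. This minimal sketch uses the `https://api.anthropic.com/v1/compliance/activities` URL, the `limit` query parameter, and the `x-api-key` and `anthropic-version` headers, and needs a runtime with a global `fetch`. The helper names are hypothetical.

    ```typescript
    const FEED_URL = "https://api.anthropic.com/v1/compliance/activities?limit=1";

    // Hypothetical helper: turns an HTTP status code into a setup hint.
    function describeStatus(code: number): string {
      if (code >= 200 && code < 300) return "ok";
      if (code === 401) return "check that the key is valid";
      if (code === 403) {
        return "check that the key was created while the Compliance API was enabled";
      }
      return `unexpected status ${code}`;
    }

    // Hypothetical helper: sends one request and reports the result.
    async function smokeTestFeed(adminApiKey: string): Promise<string> {
      const response = await fetch(FEED_URL, {
        headers: { "x-api-key": adminApiKey, "anthropic-version": "2026-10-21" },
      });
      return describeStatus(response.status);
    }
    ```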

    To test every endpoint, set up a Claude Enterprise sandbox organization linked to a Claude Console organization under the same parent. This lets the sandbox exercise both the Activity Feed (through an Admin API key) and the chat, file, project, and session endpoints (through a Compliance Access Key).

    1. **Provision the Claude Enterprise organization.** Contact your Anthropic representative to set up a Claude Enterprise sandbox organization. On an existing Claude Enterprise organization, the primary owner can [enable the Compliance API directly in claude.ai](https://platform.claude.com/docs/en/manage-claude/compliance-api-access#set-up-the-compliance-api).
    2. **Create the Claude Console organization.** Create a Claude Console organization yourself at `platform.claude.com` using the same email address.
    3. **Link the two organizations.** Sign in as the primary owner of the Claude Enterprise organization and go to the [Organization and access](https://claude.ai/admin-settings/organization) page under **Organization settings** in claude.ai. Use the **Merge organizations** section to link the two under a shared parent. The section appears only when your organization has a parent organization and a verified domain. To verify a domain, follow the **Verify your domain(s)** step in [Set up single sign-on (SSO)](https://support.claude.com/en/articles/13132885-set-up-single-sign-on-sso). The section is hidden if your organization is a hybrid deployment or your parent organization is enrolled in [Centralized Management](https://support.claude.com/en/articles/18232924-get-started-with-centralized-management).

    Once linked, follow [Set up the Compliance API](https://platform.claude.com/docs/en/manage-claude/compliance-api-access) to create keys and start querying. Test organizations use the same enablement process as production organizations.
  </Accordion>
</AccordionGroup>
